---
description: View or update the catalyst calendar
argument-hint: "[timeframe, e.g. 'next 2 weeks']"
---

Load the `catalyst-calendar` skill to build or review upcoming catalysts across the coverage universe.

If a timeframe argument is provided, use it as the calendar window. Otherwise, default to the next 2 weeks.
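
The fallback rule can be sketched as a small date-window resolver. This is a minimal illustration, not part of the `catalyst-calendar` skill: the function name `resolve_window`, the accepted `next N days/weeks` pattern, and a window that starts today are all assumptions.

```python
import re
from datetime import date, timedelta

DEFAULT_TIMEFRAME = "next 2 weeks"

# Assumption: only "next N day(s)" and "next N week(s)" are recognized here.
DAYS_PER_UNIT = {"day": 1, "week": 7}
TIMEFRAME_PATTERN = re.compile(r"next\s+(\d+)\s+(day|week)s?", re.IGNORECASE)


def resolve_window(timeframe, today):
    """Hypothetical helper: map a timeframe string to a (start, end) date pair."""
    # A missing or blank argument falls back to the default timeframe.
    text = (timeframe or "").strip() or DEFAULT_TIMEFRAME
    match = TIMEFRAME_PATTERN.fullmatch(text)
    if match is None:
        raise ValueError(f"unrecognized timeframe: {text!r}")
    count, unit = int(match.group(1)), match.group(2).lower()
    # Assumption: the window starts today and is counted in calendar days.
    return today, today + timedelta(days=count * DAYS_PER_UNIT[unit])


start, end = resolve_window(None, date(2025, 1, 6))
print(start, end)  # 2025-01-06 2025-01-20
```

In this sketch the default applies only when no timeframe is given; an unrecognized one raises an error instead of silently falling back to 2 weeks.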
