---
description: Build a pre-earnings preview with scenarios
argument-hint: "[company ticker]"
---

Load the `earnings-preview` skill and build a pre-earnings analysis with consensus estimates, key metrics to watch, and bull/base/bear scenarios.

If a ticker is provided as the command argument, use it. Otherwise, ask the user which company is reporting.
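
The ticker fallback and the scenario comparison can be sketched roughly as follows. This is a minimal illustration, not the logic of the `earnings-preview` skill: it assumes EPS is the metric being compared and that each bull/base/bear case is expressed as a percent gap to consensus. All names (`Scenario`, `resolve_company`, `surprise_vs_consensus`), the ticker `XYZ`, and the EPS figures are hypothetical placeholders.

```python
from dataclasses import dataclass
from typing import Callable, Dict, List, Optional


@dataclass(frozen=True)
class Scenario:
    """Hypothetical container for one bull/base/bear case."""
    name: str
    eps: float  # assumption: EPS is the metric being previewed


def resolve_company(ticker: Optional[str], ask: Callable[[str], str]) -> str:
    """Hypothetical helper: use the ticker if given, otherwise ask the user."""
    if ticker and ticker.strip():
        return ticker.strip()
    return ask("Which company is reporting? ").strip()


def surprise_vs_consensus(
    consensus_eps: float, scenarios: List[Scenario]
) -> Dict[str, float]:
    """Hypothetical helper: percent gap between each scenario and consensus."""
    if consensus_eps == 0:
        raise ValueError("percent surprise is undefined for zero consensus")
    # abs() keeps a beat positive even when consensus is a loss per share.
    return {
        s.name: (s.eps - consensus_eps) / abs(consensus_eps) * 100
        for s in scenarios
    }


# Placeholder ticker and EPS values, not real estimates.
company = resolve_company("XYZ", ask=input)  # input() is skipped here
cases = [Scenario("bull", 2.5), Scenario("base", 2.0), Scenario("bear", 1.5)]
surprises = surprise_vs_consensus(2.0, cases)
print(company, surprises)  # XYZ {'bull': 25.0, 'base': 0.0, 'bear': -25.0}
```

The same comparison would apply to any other key metric with a consensus estimate, such as revenue.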
