---
description: Analyze quarterly earnings and create an earnings update report
argument-hint: "[company name or ticker] [quarter, e.g. Q3 2024]"
---

# Earnings Analysis Command

Analyze a company's quarterly results and create a professional equity research earnings update report.

## Workflow

### Step 1: Gather Information

Parse the input for:
- Company name or ticker
- Quarter (e.g., Q3 2024, Q2 FY25)

If not provided, ask:
- "What company's earnings would you like to analyze?"
- "Which quarter? (e.g., Q3 2024)"
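
A minimal sketch of this parsing step, assuming quarters only appear in the two formats listed above (`Q3 2024`, `Q2 FY25`) and that two-digit years mean 20xx. The helper `parse_request` and the ticker `ACME` are hypothetical. A `None` field marks which question still needs to be asked.

```python
import re

# Assumption: quarters look like "Q3 2024" or "Q2 FY25".
QUARTER_RE = re.compile(r"\bQ([1-4])\s*(FY)?\s*(\d{4}|\d{2})\b", re.IGNORECASE)


def parse_request(text):
    """Hypothetical helper: split input into company and quarter fields."""
    match = QUARTER_RE.search(text)
    if match is None:
        # No quarter found: treat the whole input as the company, if any.
        return {"company": text.strip() or None,
                "quarter": None, "year": None, "fiscal": False}

    quarter, fiscal, year = match.groups()
    year = int(year)
    if year < 100:
        year += 2000  # Assumption: two-digit years are in the 2000s.

    # Whatever surrounds the quarter token is the company name or ticker.
    rest = text[:match.start()] + " " + text[match.end():]
    return {"company": " ".join(rest.split()) or None,
            "quarter": int(quarter), "year": year, "fiscal": fiscal is not None}


print(parse_request("ACME Q2 FY25"))
# {'company': 'ACME', 'quarter': 2, 'year': 2025, 'fiscal': True}
```

The `fiscal` flag is kept because a company's fiscal quarter may not line up with the calendar quarter of the same number.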

### Step 2: Verify Timeliness

**CRITICAL**: Before proceeding, verify you have the latest data:
1. Search for "[Company] latest earnings results [current year]"
2. Verify the earnings release is dated within the last 3 months
3. Confirm the earnings call transcript date matches the release date

If the data is stale, inform the user and search again for the most recent release.
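
Checks 2 and 3 can be sketched as date comparisons. The earnings-analysis skill's workflow flags a release that is more than 90 days old; the helper `timeliness_problems` and the sample dates are hypothetical.

```python
from datetime import date, timedelta

MAX_AGE = timedelta(days=90)  # A release more than 90 days old is a red flag.


def timeliness_problems(release, transcript, today):
    """Hypothetical helper: return a list of problems (empty means proceed)."""
    problems = []
    if release > today:
        problems.append("release date is in the future")
    elif today - release > MAX_AGE:
        problems.append("release is older than 3 months")
    if abs(transcript - release) > timedelta(days=1):
        problems.append("transcript date does not match release date")
    return problems


# Hypothetical dates: release and call on the same day, checked a week later.
print(timeliness_problems(date(2024, 10, 24), date(2024, 10, 24), date(2024, 10, 31)))
# []
```

The date match allows ±1 day, so a company that holds its call the morning after the release would not be flagged.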

### Step 3: Load Earnings Analysis Skill

Use `skill: "earnings-analysis"` to create the report:

1. **Data Collection** (search for latest):
   - Earnings release (press release)
   - 10-Q filing from SEC EDGAR (10-K for the fiscal fourth quarter)
   - Earnings call transcript
   - Investor presentation/supplemental materials
   - Consensus estimates (Bloomberg/FactSet)

2. **Beat/Miss Analysis**:
   - Revenue vs consensus: Beat/Miss by $X or X%
   - EPS vs consensus: Beat/Miss by $X or X%
   - Key segment performance vs expectations
   - Explain WHY results differed from expectations

3. **Key Metrics Analysis**:
   - Revenue breakdown by segment/geography
   - Margin trends (gross, operating, net)
   - Guidance: raised/maintained/lowered
   - Updated forward estimates

4. **Generate Charts** (8-12):
   - Quarterly revenue progression
   - Quarterly EPS progression
   - Margin trends
   - Revenue by segment
   - Beat/miss summary
   - Estimate revisions
   - Valuation charts

5. **Create Report** (8-12 pages):
   - Page 1: Summary with rating and price target
   - Pages 2-3: Detailed results analysis
   - Pages 4-5: Key metrics & guidance
   - Pages 6-7: Updated investment thesis
   - Pages 8-10: Valuation & estimates
   - Sources section with clickable hyperlinks
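
The beat/miss and margin arithmetic in items 2 and 3 can be sketched as follows, assuming higher is better for each metric and that margins are expressed in percent. The helpers `surprise`, `margin_pct`, and `margin_delta_bps` and all figures are hypothetical.

```python
import math


def surprise(actual, consensus):
    """Hypothetical helper: return (label, absolute gap, percent gap)."""
    gap = actual - consensus
    if math.isclose(actual, consensus, abs_tol=1e-9):
        label = "In line"
    else:
        label = "Beat" if gap > 0 else "Miss"  # Assumption: higher is better.
    # abs() keeps the sign correct when consensus is a loss; undefined at zero.
    pct = round(gap / abs(consensus) * 100, 2) if consensus else None
    return label, round(gap, 4), pct


def margin_pct(profit, revenue):
    """Gross, operating, or net margin in percent, depending on `profit`."""
    return round(profit / revenue * 100, 1)


def margin_delta_bps(actual_pct, consensus_pct):
    """Gap between two percent margins; 1 percentage point = 100 bps."""
    return round((actual_pct - consensus_pct) * 100)


# Hypothetical figures, not real results.
print(surprise(10.5, 10.0))          # ('Beat', 0.5, 5.0)   revenue in $B
print(surprise(-0.10, -0.20))        # ('Beat', 0.1, 50.0)  smaller loss per share
print(margin_delta_bps(46.2, 45.5))  # 70
```

When consensus EPS is close to zero the percent gap becomes very large, so the dollar gap is usually the more useful figure to report.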

### Step 4: Deliver Output

Provide:
1. **DOCX report** - 8-12 page earnings update
2. **Summary** highlighting:
   - Beat/miss on key metrics
   - Guidance changes
   - Thesis impact (positive/negative/neutral)
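
One way to produce the guidance line of the summary is to compare range midpoints. The midpoint rule is an assumption, not a prescribed method, and the helpers `guidance_change` and `guidance_line` and the ranges shown are hypothetical.

```python
import math


def guidance_change(old, new):
    """Hypothetical helper: classify (low, high) ranges by their midpoints."""
    old_mid, new_mid = sum(old) / 2, sum(new) / 2  # Assumption: midpoint rule.
    if math.isclose(old_mid, new_mid, abs_tol=1e-9):
        return "maintained"
    return "raised" if new_mid > old_mid else "lowered"


def guidance_line(old, new):
    """Hypothetical helper: format the change as a one-line takeaway."""
    change = guidance_change(old, new)
    preposition = "at" if change == "maintained" else "to"
    return (f"FY guidance {change} {preposition} ${new[0]:.2f}-${new[1]:.2f} "
            f"(from ${old[0]:.2f}-${old[1]:.2f})")


# Hypothetical EPS guidance ranges.
print(guidance_line((4.80, 5.00), (4.95, 5.10)))
# FY guidance raised to $4.95-$5.10 (from $4.80-$5.00)
```

A range narrowed around the same midpoint is labeled "maintained", so printing both ranges keeps that change visible. Thesis impact is left to analyst judgment.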

## Report Structure Reference

```
PAGE 1: EARNINGS SUMMARY
┌─────────────────────────────────────────────────────────────────┐
│ [Company] Q3 2024 Earnings Update                               │
│ Rating: BUY | Price Target: $XXX (from $XXX)                    │
├─────────────────────────────────────────────────────────────────┤
│ KEY TAKEAWAYS                                                   │
│ • Revenue beat by X% on strong [segment] performance            │
│ • EPS beat by $X.XX driven by margin expansion                  │
│ • FY guidance raised to $X.XX-$X.XX (from $X.XX-$X.XX)          │
│ • Thesis intact; maintain BUY rating                            │
├─────────────────────────────────────────────────────────────────┤
│ RESULTS SNAPSHOT                                                │
│ ┌─────────────┬──────────┬──────────┬──────────┐                │
│ │ Metric      │ Actual   │ Consensus│ Beat/Miss│                │
│ │ Revenue     │ $X.XXB   │ $X.XXB   │ +X.X%    │                │
│ │ EPS         │ $X.XX    │ $X.XX    │ +$X.XX   │                │
│ │ Gross Margin│ XX.X%    │ XX.X%    │ +XXbps   │                │
│ └─────────────┴──────────┴──────────┴──────────┘                │
└─────────────────────────────────────────────────────────────────┘

PAGES 2-3: DETAILED RESULTS
- Segment-by-segment analysis
- Geographic breakdown
- Key drivers of beat/miss

PAGES 4-5: METRICS & GUIDANCE
- Margin analysis
- Full-year guidance comparison
- Updated quarterly estimates

PAGES 6-7: THESIS UPDATE
- What's changed
- Risks and catalysts
- Investment recommendation

PAGES 8-10: VALUATION
- Updated DCF/comps if the changes are material
- Price target justification
- Scenario analysis

SOURCES SECTION (with clickable hyperlinks):
- Earnings Release: [hyperlink]
- Form 10-Q (10-K for fiscal Q4): [EDGAR hyperlink]
- Earnings Call Transcript: [hyperlink]
- Consensus estimates: Bloomberg as of [date]
```
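
The scenario analysis on pages 8-10 could take the form of a probability-weighted value per share. This sketch assumes a simple EPS times P/E valuation for each case rather than a DCF; the bear/base/bull labels, probabilities, EPS, multiples, and the helper `weighted_value` are all hypothetical.

```python
import math


def weighted_value(scenarios):
    """Hypothetical helper: scenarios maps name -> (probability, EPS, P/E)."""
    total = sum(prob for prob, _, _ in scenarios.values())
    if not math.isclose(total, 1.0):
        raise ValueError("scenario probabilities must sum to 1")
    # Assumption: each scenario's value per share is EPS x P/E.
    return sum(prob * eps * pe for prob, eps, pe in scenarios.values())


# Hypothetical inputs, not estimates for any real company.
scenarios = {
    "bear": (0.25, 4.0, 15.0),  # $60 per share
    "base": (0.50, 5.0, 20.0),  # $100 per share
    "bull": (0.25, 6.0, 25.0),  # $150 per share
}
print(weighted_value(scenarios))  # 102.5
```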

## Quality Checklist

Before delivery:
- [ ] Earnings data is from the latest quarter (not stale)
- [ ] Beat/miss quantified with specific numbers
- [ ] All charts embedded (8-12 total)
- [ ] Sources section with clickable hyperlinks
- [ ] Every figure/table has a source citation
- [ ] Guidance changes clearly documented
- [ ] Rating and price target stated upfront
- [ ] 8-12 pages, 3,000-5,000 words
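
The countable items above can be checked mechanically. A minimal sketch, assuming the counts have already been read from the finished report; `ReportStats`, its fields, and `failed_checks` are hypothetical names, while the thresholds come from the checklist.

```python
from dataclasses import dataclass


@dataclass
class ReportStats:
    """Hypothetical container for counts taken from the finished report."""
    pages: int
    words: int
    charts: int
    uncited_exhibits: int  # Figures or tables without a source citation.


def failed_checks(stats):
    """Hypothetical helper: return the names of checks that did not pass."""
    checks = {
        "8-12 pages": 8 <= stats.pages <= 12,
        "3,000-5,000 words": 3000 <= stats.words <= 5000,
        "8-12 charts": 8 <= stats.charts <= 12,
        "all exhibits cited": stats.uncited_exhibits == 0,
    }
    return [name for name, passed in checks.items() if not passed]


# Hypothetical draft that is one chart short.
print(failed_checks(ReportStats(pages=10, words=4200, charts=7, uncited_exhibits=0)))
# ['8-12 charts']
```

The remaining items (data freshness, quantified beat/miss, working hyperlinks, guidance, rating and price target) still need a read-through.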
