---
description: Create an initiating coverage report
argument-hint: "[company ticker]"
---

Load the `initiating-coverage` skill and begin its 5-task workflow to create an institutional-quality initiating coverage report.

If a ticker is provided, use it. Otherwise, ask the user which company to initiate coverage on.
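
The ticker rule above can be sketched as follows. This is a minimal illustration, not part of the skill: `resolve_company`, the `ask_user` callback, and the prompt wording are hypothetical.

```python
from typing import Callable, Optional


def resolve_company(ticker: Optional[str], ask_user: Callable[[str], str]) -> str:
    """Hypothetical helper: pick the company to initiate coverage on."""
    if ticker is not None:
        return ticker
    # No ticker was given, so ask the user (hypothetical callback and wording).
    return ask_user("Which company should I initiate coverage on?").strip()
```

In this sketch the user is asked only when the argument is missing, so a supplied ticker never triggers a follow-up question.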
