---
description: Update a financial model with new data
argument-hint: "[company ticker]"
---

Load the `model-update` skill and use it to update the financial model with new earnings, guidance, or revised assumptions.

If a ticker is provided, use it to identify the model to update. Otherwise, ask the user which model to update and what changed.
