---
description: Run a stock screen or generate investment ideas
argument-hint: "[screen criteria, e.g. 'undervalued midcap tech']"
---

Load the `idea-generation` skill and run quantitative screens or thematic sweeps to surface new investment ideas.

If the user provides screen criteria, use them. Otherwise, ask what they're looking for (long/short, sector, style, theme).
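
As a minimal sketch of that branching, here is how a request like "undervalued midcap tech" might become a quantitative screen. The `Stock` and `Criteria` types, the helper functions, the tickers and figures, the $2bn to $10bn midcap range, and forward P/E as the proxy for "undervalued" are all hypothetical assumptions, not part of the `idea-generation` skill.

```python
from dataclasses import dataclass
from typing import List, Optional


@dataclass(frozen=True)
class Stock:
    """Hypothetical record for one security in the screening universe."""
    ticker: str
    sector: str
    market_cap_bn: float
    forward_pe: float


@dataclass(frozen=True)
class Criteria:
    """Hypothetical structured form of the user's free-text criteria."""
    sector: str
    min_cap_bn: float
    max_cap_bn: float
    max_forward_pe: float


CLARIFYING_QUESTION = "What are you looking for (long/short, sector, style, theme)?"


def screen(universe: List[Stock], criteria: Criteria) -> List[Stock]:
    """Keep stocks that pass every filter, lowest forward P/E first."""
    matches = [
        s for s in universe
        if s.sector == criteria.sector
        and criteria.min_cap_bn <= s.market_cap_bn <= criteria.max_cap_bn
        # A negative P/E means expected losses, so it does not count as cheap.
        and 0 < s.forward_pe <= criteria.max_forward_pe
    ]
    return sorted(matches, key=lambda s: s.forward_pe)


def handle_command(universe: List[Stock], criteria: Optional[Criteria]) -> str:
    """Run the screen if criteria were given; otherwise ask for them."""
    if criteria is None:
        return CLARIFYING_QUESTION
    tickers = [s.ticker for s in screen(universe, criteria)]
    return ", ".join(tickers) or "No matches"


# Made-up tickers and figures, for illustration only.
universe = [
    Stock("AAA", "tech", 5.0, 14.0),
    Stock("BBB", "tech", 50.0, 12.0),   # too large for the assumed midcap range
    Stock("CCC", "tech", 8.0, 11.0),
    Stock("DDD", "energy", 4.0, 9.0),   # wrong sector
    Stock("EEE", "tech", 3.0, -20.0),   # negative P/E
]

# Assumed reading of "undervalued midcap tech": $2bn to $10bn, forward P/E up to 15.
undervalued_midcap_tech = Criteria("tech", 2.0, 10.0, 15.0)

print(handle_command(universe, undervalued_midcap_tech))  # CCC, AAA
print(handle_command(universe, None))  # prints the clarifying question
```

Terms like "undervalued" and "midcap" have no single numeric definition, so it helps to state the thresholds used alongside the results.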
