---
description: Create or update an investment thesis
argument-hint: "[company ticker]"
---

Load the `thesis-tracker` skill to create a new thesis or update an existing one with new data points.

If a ticker is provided as the command argument, use it. Otherwise, ask the user which position to review.
