---
name: catalyst-calendar
description: Build and maintain a calendar of upcoming catalysts across a coverage universe — earnings dates, conferences, product launches, regulatory decisions, and macro events. Helps prioritize attention and position ahead of events. Triggers on "catalyst calendar", "upcoming events", "what's coming up", "earnings calendar", "event calendar", or "catalyst tracker".
---

# Catalyst Calendar

## Workflow

### Step 1: Define Coverage Universe

Confirm these inputs before gathering events:

- Companies to track (tickers or names)
- Sector / industry focus
- Whether to include macro events (Fed meetings, economic data, regulatory deadlines)
- Time horizon (next 2 weeks, month, or quarter)
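
These four inputs act as a filter on every candidate event. A minimal sketch, assuming hypothetical names (`Coverage`, `in_scope`), placeholder tickers, and horizons approximated as fixed calendar-day counts:

```python
from dataclasses import dataclass
from datetime import date, timedelta
from typing import FrozenSet, Optional

# Assumption: each horizon is approximated as a fixed number of calendar days.
HORIZON_DAYS = {"2w": 14, "month": 30, "quarter": 91}


@dataclass(frozen=True)
class Coverage:
    """Hypothetical container for the coverage inputs."""
    tickers: FrozenSet[str]
    sectors: FrozenSet[str]
    include_macro: bool
    horizon: str  # one of the HORIZON_DAYS keys


def in_scope(cov: Coverage, as_of: date, when: date, subject: Optional[str]) -> bool:
    """Return True if an event belongs on the calendar.

    Assumption: subject is a ticker or sector name, or None for a macro event.
    """
    end = as_of + timedelta(days=HORIZON_DAYS[cov.horizon])
    if not as_of <= when <= end:  # window is inclusive on both ends
        return False
    if subject is None:
        return cov.include_macro
    return subject in cov.tickers or subject in cov.sectors


# Placeholder tickers and sector, for illustration only.
cov = Coverage(frozenset({"AAA", "BBB"}), frozenset({"Retail"}), True, "2w")
print(in_scope(cov, date(2025, 1, 6), date(2025, 1, 15), "AAA"))
```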

### Step 2: Gather Catalysts

For each company, identify upcoming events:

**Earnings & Financial Events**
- Quarterly earnings date and time (pre-market or post-market)
- Annual shareholder meeting
- Investor day / analyst day
- Capital markets day
- Debt maturity / refinancing dates

**Corporate Events**
- Product launches or announcements
- FDA approvals / regulatory decisions
- Contract renewals or expirations
- M&A milestones (close dates, regulatory approvals)
- Management transitions
- Insider trading windows and lockup expirations

**Industry Events**
- Major conferences (dates and which companies are presenting)
- Trade shows and expos
- Regulatory comment periods or rulings
- Industry data releases (monthly sales, traffic, etc.)

**Macro Events**
- Fed meetings (FOMC dates)
- Jobs report, CPI, GDP releases
- Other central bank decisions (ECB, BOJ, etc.)
- Geopolitical events with market impact
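
The same event can appear in more than one source with different dates, so it helps to normalize everything into one record per event. A minimal sketch using the four categories above; the `Catalyst` fields, the `merge_sources` helper, the rule that a confirmed date beats an estimate, and the sample rows are all assumptions:

```python
from dataclasses import dataclass
from datetime import date
from enum import Enum
from typing import Dict, Iterable, List, Tuple


class CatalystType(Enum):
    EARNINGS = "Earnings"
    CORPORATE = "Corporate"
    INDUSTRY = "Industry"
    MACRO = "Macro"


@dataclass(frozen=True)
class Catalyst:
    """Hypothetical record for one upcoming event."""
    subject: str      # ticker, sector, or macro label
    event: str
    kind: CatalystType
    when: date
    confirmed: bool   # True if the company or agency has published the date


def merge_sources(*sources: Iterable[Catalyst]) -> List[Catalyst]:
    """Keep one record per (subject, event) pair, sorted by date."""
    merged: Dict[Tuple[str, str], Catalyst] = {}
    for source in sources:
        for item in source:
            key = (item.subject, item.event)
            current = merged.get(key)
            # Assumption: a confirmed date replaces an estimate;
            # otherwise the earlier source wins.
            if current is None or (item.confirmed and not current.confirmed):
                merged[key] = item
    return sorted(merged.values(), key=lambda c: (c.when, c.subject))


# Placeholder rows, for illustration only.
vendor = [Catalyst("AAA", "Q4 earnings", CatalystType.EARNINGS, date(2025, 1, 28), False)]
ir_page = [Catalyst("AAA", "Q4 earnings", CatalystType.EARNINGS, date(2025, 1, 30), True)]
catalysts = merge_sources(vendor, ir_page)
```

Matching on the event label assumes every source uses the same wording, so normalize labels before merging.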

### Step 3: Calendar View

| Date | Event | Company/Sector | Type | Impact (H/M/L) | Our Positioning | Notes |
|------|-------|----------------|------|----------------|-----------------|-------|
| | | | Earnings/Corporate/Industry/Macro | | Long/Short/Neutral | |
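
One way to fill this table programmatically is sketched here. The `render_calendar` helper, the sort order (date first, then high impact before low), and the sample rows are assumptions; the column names come from the table above:

```python
from datetime import date
from typing import Dict, List

COLUMNS = ["Date", "Event", "Company/Sector", "Type",
           "Impact (H/M/L)", "Our Positioning", "Notes"]
IMPACT_RANK = {"H": 0, "M": 1, "L": 2}  # assumption: high impact sorts first


def render_calendar(rows: List[Dict[str, object]]) -> str:
    """Hypothetical helper: render rows as a markdown table."""
    ordered = sorted(rows, key=lambda r: (r["Date"], IMPACT_RANK[r["Impact (H/M/L)"]]))
    lines = ["| " + " | ".join(COLUMNS) + " |",
             "|" + "|".join("---" for _ in COLUMNS) + "|"]
    for row in ordered:
        # Missing fields render empty; pipes are escaped so cells stay intact.
        cells = [str(row.get(col, "")).replace("|", "\\|") for col in COLUMNS]
        lines.append("| " + " | ".join(cells) + " |")
    return "\n".join(lines)


# Placeholder rows, for illustration only.
rows = [
    {"Date": date(2025, 1, 15), "Event": "Trade show", "Company/Sector": "Retail",
     "Type": "Industry", "Impact (H/M/L)": "L", "Our Positioning": "Neutral"},
    {"Date": date(2025, 1, 15), "Event": "Q4 earnings", "Company/Sector": "AAA",
     "Type": "Earnings", "Impact (H/M/L)": "H", "Our Positioning": "Long"},
]
table = render_calendar(rows)
print(table)
```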

### Step 4: Weekly Preview

Each week, generate a forward-looking summary:

**This Week's Key Events:**
1. [Day]: [Company] Q[X] earnings; consensus EPS [$X], our EPS estimate [$X], key focus: [metric]
2. [Day]: [Event]; why it matters for [stocks]
3. [Day]: [Macro release]; expectations and positioning

**Next Week Preview:**
- Early heads-up on next week's important events

**Position Implications:**
- Events that could move specific positions
- Recommended pre-positioning, if any
- Risk management ahead of binary events
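
The three preview sections can be drafted by bucketing events by week. A minimal sketch, assuming Monday-to-Sunday weeks, a hypothetical `weekly_preview` helper with its own field names, and a simple rule that flags high-impact events where we hold a long or short view:

```python
from datetime import date, timedelta
from typing import Dict, List


def weekly_preview(events: List[dict], as_of: date) -> Dict[str, List[dict]]:
    """Hypothetical helper: split events into the preview's three sections."""
    monday = as_of - timedelta(days=as_of.weekday())  # weekday(): Monday is 0
    next_monday = monday + timedelta(days=7)
    cutoff = next_monday + timedelta(days=7)

    ordered = sorted(events, key=lambda e: e["date"])
    this_week = [e for e in ordered if monday <= e["date"] < next_monday]
    next_week = [e for e in ordered if next_monday <= e["date"] < cutoff]
    # Assumption: flag high-impact events on any non-neutral position.
    implications = [e for e in this_week + next_week
                    if e["impact"] == "H" and e["position"] != "Neutral"]
    return {"this_week": this_week, "next_week": next_week,
            "implications": implications}


# Placeholder events, for illustration only.
events = [
    {"date": date(2025, 1, 14), "event": "BBB regulatory decision",
     "impact": "H", "position": "Short"},
    {"date": date(2025, 1, 9), "event": "AAA Q4 earnings",
     "impact": "H", "position": "Neutral"},
]
preview = weekly_preview(events, as_of=date(2025, 1, 8))
for e in preview["this_week"]:
    print(f"{e['date']:%A}: {e['event']}")
```

The flagged list is only a starting point; the pre-positioning and risk commentary still need analyst judgment.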

### Step 5: Output

- Excel workbook with calendar view and sortable columns
- Weekly preview email/note (markdown)
- Optional: integration with Google Calendar
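
For the calendar option, one low-dependency route is to export an iCalendar (`.ics`) file, which Google Calendar can import, instead of calling its API. A minimal sketch for all-day events; the `to_ics` helper, the `PRODID` string, the UID scheme, and the sample event are assumptions, and folding of lines longer than 75 octets is omitted:

```python
import uuid
from datetime import date, datetime, timedelta, timezone
from typing import List, Tuple


def escape_text(value: str) -> str:
    """Escape backslashes, semicolons, commas, and newlines for iCalendar TEXT."""
    return (value.replace("\\", "\\\\").replace(";", "\\;")
            .replace(",", "\\,").replace("\n", "\\n"))


def to_ics(events: List[Tuple[date, str]]) -> str:
    """Hypothetical helper: render (date, title) pairs as all-day events."""
    stamp = datetime.now(timezone.utc).strftime("%Y%m%dT%H%M%SZ")
    lines = ["BEGIN:VCALENDAR", "VERSION:2.0",
             "PRODID:-//example//catalyst-calendar//EN"]  # placeholder PRODID
    for when, title in events:
        # Assumption: titles are unique, so the UID survives a date change.
        uid = uuid.uuid5(uuid.NAMESPACE_URL, title)
        lines += [
            "BEGIN:VEVENT",
            f"UID:{uid}",
            f"DTSTAMP:{stamp}",
            f"DTSTART;VALUE=DATE:{when:%Y%m%d}",
            # DTEND is exclusive, so a one-day event ends the next day.
            f"DTEND;VALUE=DATE:{when + timedelta(days=1):%Y%m%d}",
            f"SUMMARY:{escape_text(title)}",
            "END:VEVENT",
        ]
    lines.append("END:VCALENDAR")
    return "\r\n".join(lines) + "\r\n"  # iCalendar lines end with CRLF


# Placeholder event, for illustration only.
ics = to_ics([(date(2025, 1, 31), "AAA Q4 earnings, pre-market")])
```

Deriving the UID from the title rather than the date keeps it stable when an event is rescheduled; whether a re-import updates or duplicates the entry depends on the calendar client, so test that first.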

## Important Notes

- Earnings dates shift, so re-verify them against company IR pages and Bloomberg/FactSet as the date approaches
- Pre-announcement risk: track companies with a history of pre-announcing results (positive or negative)
- Check conference attendance lists to see which companies are presenting and which are conspicuously absent
- Some catalysts recur (e.g., monthly industry data), so build a template and auto-populate them
- Color-code by impact level: Red = high (H), Yellow = moderate (M), Green = routine (L)
- Archive past catalysts with their actual outcomes to build pattern recognition over time
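
The notes on recurring catalysts and color-coding can be combined into a small template generator. A minimal sketch, assuming a hypothetical release that lands on the third Tuesday of each month and hypothetical helpers `nth_weekday` and `recurring`; holidays are ignored:

```python
from datetime import date, timedelta
from typing import List

IMPACT_COLOR = {"H": "Red", "M": "Yellow", "L": "Green"}


def nth_weekday(year: int, month: int, weekday: int, n: int) -> date:
    """Return the nth given weekday of a month (Monday=0, n starts at 1)."""
    first = date(year, month, 1)
    offset = (weekday - first.weekday()) % 7  # days until the first occurrence
    result = first + timedelta(days=offset + 7 * (n - 1))
    if result.month != month:
        raise ValueError("month has no such weekday occurrence")
    return result


def recurring(event: str, impact: str, year: int, month: int, count: int,
              weekday: int, n: int) -> List[dict]:
    """Hypothetical helper: one color-coded row per month for `count` months."""
    rows = []
    for i in range(count):
        # Zero-based month arithmetic handles the December to January rollover.
        years_ahead, month_index = divmod(month - 1 + i, 12)
        when = nth_weekday(year + years_ahead, month_index + 1, weekday, n)
        rows.append({"date": when, "event": event, "impact": impact,
                     "color": IMPACT_COLOR[impact], "confirmed": False})
    return rows


# Assumption: a placeholder release on the third Tuesday (weekday=1, n=3).
template = recurring("Monthly industry data", "L", 2024, 12, 3, weekday=1, n=3)
```

Generated rows start as unconfirmed because publishers can deviate from their usual pattern; check each one against the official release schedule.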
