---
name: initiating-coverage
description: Create institutional-quality equity research initiation reports through a 5-task workflow. Tasks must be executed individually with verified prerequisites - (1) company research, (2) financial modeling, (3) valuation analysis, (4) chart generation, (5) final report assembly. Each task produces specific deliverables (markdown docs, Excel models, charts, or DOCX reports). Tasks 3-5 have dependencies on earlier tasks.
---

# Initiating Coverage

Create institutional-quality equity research initiation reports through a structured 5-task workflow. Each task must be executed separately with verified inputs.

## Overview

This skill produces comprehensive first-time coverage reports following institutional standards (JPMorgan, Goldman Sachs, Morgan Stanley format). Tasks are executed individually, each verifying prerequisites before proceeding.

**Default Font**: Times New Roman throughout all documents (unless user specifies otherwise).

---

## ⚠️ CRITICAL: One Task at a Time

**THIS SKILL OPERATES IN SINGLE-TASK MODE ONLY.**

### If User Requests Full Pipeline

When user requests:
- "Create a coverage initiation report for [Company]"
- "Write an initiation report for [Company]"
- "Do the entire equity research process for [Company]"
- "Complete all 5 tasks for [Company]"
- Any request that implies running multiple tasks or the entire workflow

**REQUIRED RESPONSE:**

1. **Ask which specific task to perform:**
   ```
   I can help you create an equity research initiation report for [Company].
   This involves 5 separate tasks that need to be completed individually:

   1. Company Research - Research business, management, industry
   2. Financial Modeling - Build projection model
   3. Valuation Analysis - DCF and comparable companies
   4. Chart Generation - Create 25-35 charts
   5. Report Assembly - Compile final report

   Which task would you like to start with?
   ```

2. **When user explicitly requests all tasks together:**
   ```
   I understand you'd like to complete the entire initiation report pipeline.
   Currently, this skill supports executing one task at a time, which allows
   for better quality control and review at each stage.

   We're working on a seamless end-to-end workflow that will make this process
   more automated, but for now, we'll need to complete each task separately.

   Would you like to start with Task 1 (Company Research)?
   ```

3. **Never automatically assume which task to start** - always ask user to confirm.

4. **Never execute multiple tasks in sequence** - complete one task, deliver outputs, then wait for next user request.

### Task Execution Rules

- ✅ Execute exactly ONE task per user request
- ✅ Always verify prerequisites before starting a task
- ✅ Deliver task outputs and confirm completion
- ✅ Wait for user to explicitly request the next task
- ❌ Never chain multiple tasks together automatically
- ❌ Never assume user wants to proceed to next task
- ❌ Never execute Tasks 3-5 without verifying required inputs exist

### ⚠️ Deliverables Policy: NO SHORTCUTS

**DELIVER ONLY THE SPECIFIED OUTPUTS. DO NOT CREATE EXTRA DOCUMENTS.**

Each task specifies exact deliverables. Do NOT create:
- ❌ "Completion summaries"
- ❌ "Executive summaries"
- ❌ "Quick reference guides"
- ❌ "Next steps documents"
- ❌ "Task completion reports"
- ❌ Any other "helpful" documentation not explicitly specified

**Why**: These extras waste context and are not part of the professional workflow.

**What TO deliver**:
- ✅ Task 1: Research document (.md) — **NOTHING ELSE**
- ✅ Task 2: Financial model (.xlsx) — **NOTHING ELSE**
- ✅ Task 3: Valuation analysis (.md) + Excel tabs added to Task 2 file — **NOTHING ELSE**
- ✅ Task 4: Charts zip file (.zip) — **NOTHING ELSE**
- ✅ Task 5: Final report (.docx) — **NOTHING ELSE**

**If a deliverable is not listed above, DO NOT CREATE IT.**
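
The policy amounts to an allowlist per task. A minimal sketch, assuming outputs follow each task's file name convention; `ALLOWED` and `extra_files` are hypothetical names, and the snippet is a self-check rather than a deliverable:

```python
from fnmatch import fnmatchcase

# Hypothetical allowlist: "*" stands in for [Company] and [Date].
ALLOWED = {
    1: ["*_Research_Document_*.md"],
    2: ["*_Financial_Model_*.xlsx"],
    3: ["*_Valuation_Analysis_*.md", "*_Financial_Model_*.xlsx"],
    4: ["*_Charts_*.zip"],
    5: ["*_Initiation_Report_*.docx"],
}


def extra_files(task, filenames):
    """Return the files that match none of the task's allowed patterns."""
    return [
        name for name in filenames
        if not any(fnmatchcase(name, pattern) for pattern in ALLOWED[task])
    ]
```

Anything `extra_files` returns, such as a `Completion_Summary.md`, should not be delivered.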

---

## Task Selection

Select which task to execute:

| Task | Name | Prerequisites | Output |
|------|------|--------------|--------|
| **1** | Company Research | Company name/ticker | 6-8K word document |
| **2** | Financial Modeling | 10-K or financials access | Excel model (6 tabs) |
| **3** | Valuation Analysis | Financial model (Task 2) | Valuation + price target |
| **4** | Chart Generation | Tasks 1, 2, 3 + external data | 25-35 PNG/JPG charts |
| **5** | Report Assembly | ALL previous tasks (1-4) | 30-50 page DOCX report |

---

## How to Use This Skill

### User Request Patterns and Responses

**Pattern 1: User specifies a specific task**
```
User: "Use initiating-coverage, Task 1 for Tesla"
Response: ✅ Execute Task 1 immediately
```

**Pattern 2: User asks for "initiation report" or "full pipeline"**
```
User: "Create a coverage initiation report for Tesla"
Response: ❌ DO NOT start any task automatically
         ✅ Ask which task to start with (see template above)
```

**Pattern 3: User wants to do "all tasks" or "entire workflow"**
```
User: "I want to complete all 5 tasks for Tesla"
Response: ❌ DO NOT chain tasks together
         ✅ Explain one-at-a-time limitation (see template above)
         ✅ Ask if they want to start with Task 1
```
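
The three patterns can be sketched as a routing rule. This is a simplified keyword match, not how requests are necessarily interpreted; `route_request`, its action names, and its phrase list are assumptions for illustration:

```python
import re


def route_request(text):
    """Map a request to (action, task number or None). Action names are hypothetical."""
    lowered = text.lower()
    tasks = set(re.findall(r"\btask ([1-5])\b", lowered))
    # Assumed phrase list; real requests will vary more than this.
    wants_all = re.search(r"\ball (5 |five )?tasks\b|\bentire workflow\b", lowered)

    if wants_all or len(tasks) > 1:
        return ("explain_single_task_mode", None)  # Pattern 3
    if len(tasks) == 1:
        return ("execute", int(tasks.pop()))       # Pattern 1
    return ("ask_which_task", None)                # Pattern 2 and anything unclear
```

The fallback is to ask, so an unrecognized request never starts a task on its own.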

### Correct Usage Examples

**Executing a single task:**
```
"Use initiating-coverage skill, Task 1 for Tesla"
"Do Task 2 of initiating-coverage for Tesla"
"Run Task 3 for Tesla using the initiating-coverage skill"
```

**Completing full report (requires 5 separate requests):**
```
Request 1: "Do Task 1 for Tesla" → Complete → Deliver outputs
Request 2: "Do Task 2 for Tesla" → Complete → Deliver outputs
Request 3: "Do Task 3 for Tesla" → Complete → Deliver outputs
Request 4: "Do Task 4 for Tesla" → Complete → Deliver outputs
Request 5: "Do Task 5 for Tesla" → Complete → Deliver outputs
```

### Task Execution Order

For a complete initiation report, tasks must be executed in separate user requests following this order:

```
Request 1: Task 1 - Company Research (independent)
           ↓ [User reviews outputs and requests next task]
Request 2: Task 2 - Financial Modeling (independent)
           ↓ [User reviews outputs and requests next task]
Request 3: Task 3 - Valuation Analysis (requires Task 2 output)
           ↓ [User reviews outputs and requests next task]
Request 4: Task 4 - Chart Generation (requires Tasks 2 & 3 outputs)
           ↓ [User reviews outputs and requests next task]
Request 5: Task 5 - Report Assembly (requires ALL previous task outputs)
```

**Note**: Tasks 1 and 2 can be run in any order. Tasks 3-5 have strict dependencies and must verify inputs before proceeding.
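
A minimal sketch of the ordering rule, using the prerequisites from the Task Selection table; `PREREQUISITES` and `is_valid_order` are hypothetical names:

```python
# Hypothetical encoding of the Task Selection table: task -> required earlier tasks.
PREREQUISITES = {1: set(), 2: set(), 3: {2}, 4: {1, 2, 3}, 5: {1, 2, 3, 4}}


def is_valid_order(order):
    """Return True if every task runs only after all of its prerequisites."""
    done = set()
    for task in order:
        if not PREREQUISITES[task] <= done:
            return False
        done.add(task)
    return True
```

Under these rules `[2, 1, 3, 4, 5]` is valid, while `[2, 3, 4, 1, 5]` is not, because Task 4 would run before Task 1.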

---

## Task 1: Company Research

**Purpose**: Research the company's business, management, competitive position, industry, and risks.

**Prerequisites**: ✅ No prior tasks (fully independent)
- **Required**: Company name or ticker symbol

**Process**:
1. Verify company name/ticker provided
2. Load detailed instructions from references/task1-company-research.md
3. Execute qualitative research workflow
4. Deliver research document

**Output**: Company Research Document (6,000-8,000 words)
- Company overview & history
- Management bios (300-400 words × 3-4 execs)
- Products & services analysis
- Industry overview
- Competitive analysis (5-10 competitors)
- TAM sizing
- Risk assessment (8-12 risks)

**File name**: `[Company]_Research_Document_[Date].md`

**⚠️ DELIVER ONLY THIS 1 FILE. NO completion summaries, no extra documents.**

**⚠️ DO NOT TAKE SHORTCUTS:**
- ✅ Write full 6,000-8,000 words (not summaries)
- ✅ Complete 300-400 word bios for ALL 3-4 executives
- ✅ Analyze ALL 5-10 competitors thoroughly
- ✅ Cover all 8-12 risks across 4 categories
- ❌ Do not abbreviate sections to save time
- ❌ Do not skip any required sections
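
The numeric targets above can be checked with an optional sketch like this one, assuming a whitespace split is a close enough word count for markdown; `research_problems` and its parameters are hypothetical:

```python
def research_problems(document, bios, n_competitors, n_risks):
    """List every count outside its target range (hypothetical helper)."""
    # Assumption: words are whitespace-separated tokens.
    checks = [
        ("document words", len(document.split()), 6000, 8000),
        ("executive bios", len(bios), 3, 4),
        ("competitors", n_competitors, 5, 10),
        ("risks", n_risks, 8, 12),
    ]
    checks += [
        (f"bio {i} words", len(bio.split()), 300, 400)
        for i, bio in enumerate(bios, start=1)
    ]
    return [
        f"{name}: {value} (expected {low}-{high})"
        for name, value, low, high in checks
        if not low <= value <= high
    ]
```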

**Verification before proceeding**: None required for this task.

---

## Task 2: Financial Modeling

**Purpose**: Extract historical financials and build a comprehensive Excel financial model with projections and scenarios.

**Prerequisites**: ⚠️ Verify before starting
- **Required**: Access to company financial data
  - For public companies: Latest 10-K from SEC EDGAR
  - For private companies: Financial statements or available estimates
  - OR: Pre-extracted historical financials provided by user
- **Optional**: Company research (Task 1) for business context

**Input Verification**:
```
BEFORE STARTING - Select approach:

Option A: Extract financials (most common)
- [ ] Have access to 10-K or financial statements?
- [ ] Ready to extract 3-5 years of data?

Option B: User provided pre-extracted financials
- [ ] Historical financials file received?
- [ ] Contains income statement, cash flow, balance sheet (3-5 years)?

Optional:
- [ ] Company research (Task 1) complete for context?
```

**Process**:
1. Verify access to financial data
2. Load detailed instructions from references/task2-financial-modeling.md
3. **Step 1**: Extract historical financials (if needed)
4. **Step 2+**: Build projection model with 6 essential tabs
5. Deliver Excel model

**Output**: Excel Financial Model (.xlsx)
- 6 essential tabs:
  1. **Revenue Model** - Product breakdown (20-30 rows) + Geography breakdown (15-20 rows)
  2. **Income Statement** - Full P&L with 40-50 line items, historical (3-5 years) + projected (5 years)
  3. **Cash Flow Statement** - Operating/Investing/Financing activities, historical + projected
  4. **Balance Sheet** - Assets/Liabilities/Equity, historical + projected
  5. **Scenarios** - Bull/Base/Bear comparison table
  6. **DCF Inputs** - Prepared for Task 3 valuation
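
To illustrate the logic behind the Scenarios tab, here is a minimal sketch that runs one projection under three parameter sets. The constant-growth method, the growth rates, the margins, and the names `SCENARIOS` and `project` are all assumptions; the actual model is built line by line in Excel:

```python
# Placeholder parameters (assumed): (annual revenue growth, EBITDA margin).
SCENARIOS = {
    "Bull": (0.20, 0.25),
    "Base": (0.12, 0.20),
    "Bear": (0.05, 0.15),
}


def project(base_revenue, growth, margin, years=5):
    """Return one (revenue, EBITDA) pair per projected year at constant growth."""
    rows = []
    revenue = base_revenue
    for _ in range(years):
        revenue *= 1 + growth
        rows.append((revenue, revenue * margin))
    return rows


# Final-year comparison across cases, from an assumed base revenue of 1,000.
comparison = {name: project(1000.0, g, m)[-1] for name, (g, m) in SCENARIOS.items()}
```

Holding the formulas fixed and varying only the parameters keeps the three cases comparable.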

**File name**: `[Company]_Financial_Model_[Date].xlsx`

**⚠️ DELIVER ONLY THIS 1 FILE. NO completion summaries, no extra documents.**

**⚠️ DO NOT TAKE SHORTCUTS:**
- ✅ If extracting financials: Extract ALL line items from 3 financial statements (3-5 years)
- ✅ Build ALL 6 projection tabs completely with full detail
- ✅ Create detailed revenue model with 20-30 product rows AND 15-20 geography rows
- ✅ Build complete income statement with 40-50 line items (not abbreviated)
- ✅ Include full cash flow statement and balance sheet with all line items
- ✅ Complete ALL three scenarios (Bull/Base/Bear) with different parameters
- ❌ Do not create simplified/abbreviated versions
- ❌ Do not skip any of the 6 essential tabs
- ❌ Do not skip historical financials extraction if needed

**Verification before proceeding to Task 3**:
- [ ] Historical financials extracted (if needed) or provided
- [ ] Excel file created and can be opened
- [ ] Model has all 6 essential tabs (Revenue Model, Income Statement, Cash Flow, Balance Sheet, Scenarios, DCF Inputs)
- [ ] Historical data (3-5 years) incorporated
- [ ] Projections complete (5 years forward)
- [ ] Scenarios complete (Bull/Base/Bear)
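
The tab check can be sketched with the standard library, since an `.xlsx` file is a zip archive that normally lists its sheets in `xl/workbook.xml`. It assumes sheet names start with the tab names above; `missing_tabs` is a hypothetical helper:

```python
import xml.etree.ElementTree as ET
import zipfile

NS = {"m": "http://schemas.openxmlformats.org/spreadsheetml/2006/main"}
REQUIRED_TABS = [
    "Revenue Model", "Income Statement", "Cash Flow",
    "Balance Sheet", "Scenarios", "DCF Inputs",
]


def missing_tabs(xlsx):
    """Return required tabs with no matching sheet; xlsx is a path or file object."""
    with zipfile.ZipFile(xlsx) as archive:
        root = ET.fromstring(archive.read("xl/workbook.xml"))
    names = [sheet.get("name") for sheet in root.iterfind("m:sheets/m:sheet", NS)]
    # Assumption: prefix match, so "Cash Flow Statement" satisfies "Cash Flow".
    return [tab for tab in REQUIRED_TABS if not any(n.startswith(tab) for n in names)]
```

This confirms only that the tabs exist; their contents still need review.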

---

## Task 3: Valuation Analysis

**Purpose**: Perform comprehensive valuation using DCF, comparables, and precedent transactions.

**Prerequisites**: ⚠️ Verify before starting
- **Required**: Financial model from Task 2
  - Projected income statements
  - Projected cash flows
  - Revenue and EBITDA forecasts
  - DCF inputs (unlevered FCF)

**⚠️ CRITICAL: DO NOT START THIS TASK UNLESS TASK 2 IS COMPLETE**

This task requires the financial model from Task 2. Starting without it will result in incomplete work.

**IF TASK 2 IS NOT COMPLETE**: Stop immediately and inform the user that Task 2 (Financial Modeling) must be completed first. Do not attempt to proceed or create placeholder valuations.

**Input Verification**:
```
BEFORE STARTING:
- [ ] Task 2 complete? (Financial model exists)
- [ ] Model file path/location known?
- [ ] Can access projected financials from model?

Required from model:
- [ ] Projected FCF (5 years)
- [ ] Revenue projections
- [ ] EBITDA projections
- [ ] Terminal year metrics
```

**Process**:
1. Verify financial model is accessible
2. Load detailed instructions from references/task3-valuation.md
3. Execute valuation workflow
4. Deliver valuation analysis

**Output**: Valuation Analysis (4-6 pages + Excel tabs)
- DCF analysis with sensitivity tables
- Comparable companies (5-10 peers with statistical summary)
- Precedent transactions (if applicable)
- Valuation football field
- **Price target**: $XX.XX
- **Recommendation**: BUY/HOLD/SELL
- **Upside**: XX%
- Key catalysts (3-5)
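
A short worked example of the upside figure, assuming it is measured against the current share price and excludes dividends; the prices 120 and 100 are hypothetical:

$$
\text{Upside} = \frac{\text{Price target}}{\text{Current price}} - 1 = \frac{120}{100} - 1 = 20\%
$$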

**Files**:
- `[Company]_Valuation_Analysis_[Date].md` (written analysis document)
- Excel tabs added to `[Company]_Financial_Model_[Date].xlsx` (from Task 2)
  - DCF tab with calculations
  - Sensitivity analysis tab
  - Comparable companies tab
  - Valuation summary tab

**⚠️ DELIVER ONLY: 1 markdown file + 4 tabs added to existing Excel. NO completion summaries, no extra documents.**

**⚠️ DO NOT TAKE SHORTCUTS:**
- ✅ Complete full DCF analysis with sensitivity matrix (not simplified)
- ✅ Analyze ALL 5-10 comparable companies with full data
- ✅ Include statistical summary in comps table (max/75th/median/25th/min)
- ✅ Create complete sensitivity analysis tab with multiple WACC and terminal growth scenarios
- ✅ Write full 4-6 pages of valuation analysis (not abbreviated)
- ✅ Research and justify price target with specific methodology
- ❌ Do not skip comparable company analysis
- ❌ Do not create simplified DCF without sensitivity
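
The WACC and terminal growth matrix can be sketched as follows, assuming end-of-year discounting and a Gordon growth terminal value. The function names and all input values are hypothetical; the deliverable itself belongs in the Excel tabs:

```python
def enterprise_value(fcfs, wacc, growth):
    """PV of unlevered FCFs plus a Gordon growth terminal value (assumed method)."""
    if wacc <= growth:
        raise ValueError("WACC must exceed terminal growth")
    pv_fcfs = sum(fcf / (1 + wacc) ** t for t, fcf in enumerate(fcfs, start=1))
    terminal_value = fcfs[-1] * (1 + growth) / (wacc - growth)
    return pv_fcfs + terminal_value / (1 + wacc) ** len(fcfs)


def sensitivity(fcfs, waccs, growths, net_debt, shares):
    """Value per share: one row per WACC, one column per terminal growth rate."""
    return [
        [(enterprise_value(fcfs, w, g) - net_debt) / shares for g in growths]
        for w in waccs
    ]


# Placeholder inputs, not company data.
matrix = sensitivity(
    fcfs=[100, 110, 120, 130, 140],
    waccs=[0.08, 0.09, 0.10],
    growths=[0.02, 0.025, 0.03],
    net_debt=200,
    shares=50,
)
```

With positive cash flows, values should fall as WACC rises and rise with terminal growth, which makes a quick sanity check on the finished tab.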

**Verification before proceeding to Task 4**:
- [ ] Price target determined
- [ ] Valuation uses multiple methods (DCF + Comps minimum)
- [ ] DCF sensitivity table complete
- [ ] Comparable companies table includes statistical summary
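
A minimal sketch of the comps statistical summary (max/75th/median/25th/min), assuming inclusive quartiles, the same convention as Excel's `QUARTILE.INC`; `comps_summary` and the sample multiples are hypothetical:

```python
from statistics import quantiles


def comps_summary(multiples):
    """Summarize one column of peer multiples."""
    # Assumption: inclusive quartiles; the second cut point is the median.
    q1, q2, q3 = quantiles(multiples, n=4, method="inclusive")
    return {
        "max": max(multiples),
        "75th": q3,
        "median": q2,
        "25th": q1,
        "min": min(multiples),
    }


# Placeholder EV/EBITDA multiples for five peers.
summary = comps_summary([14.0, 10.0, 18.0, 12.0, 16.0])
```

With only 5-10 peers, inclusive and exclusive quartiles can differ noticeably, so the workbook and the write-up should use the same convention.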

---

## Task 4: Chart Generation

**Purpose**: Generate 25-35 professional financial charts for the report.

**Prerequisites**: ⚠️ Verify before starting
- **Required**: Company research from Task 1
  - Company history and milestones (for timeline charts)
  - Management team and org structure (for org charts)
  - Product portfolio (for product charts)
  - Customer segmentation (for customer charts)
  - Competitive landscape (for competitive charts)
  - TAM analysis (for market size charts)
- **Required**: Financial model from Task 2 (with Task 3 valuation tabs added)
  - Revenue by product/geography data (Task 2 tabs)
  - Margin trends (Task 2 tabs)
  - Scenario comparison data (Task 2 tabs)
  - DCF sensitivity table (Task 3 tab in same Excel file)
  - Comparable companies data (Task 3 tab in same Excel file)
  - Valuation ranges (Task 3 tab in same Excel file)
- **Required**: External market data
  - Historical stock price data (Yahoo Finance, Bloomberg, etc.)
  - Historical valuation multiples (for historical trend charts)

**⚠️ CRITICAL: DO NOT START THIS TASK UNLESS TASKS 1, 2, AND 3 ARE COMPLETE**

This task requires outputs from all three previous tasks. Starting without them will result in incomplete charts.

**IF ANY OF TASKS 1, 2, OR 3 IS NOT COMPLETE**: Stop immediately and inform the user which tasks need to be completed first. The specific requirements are:
- Task 1: Company research document (for 9 charts)
- Task 2: Financial model with all 6 tabs (for 8 charts)
- Task 3: Valuation tabs added to the model (for 6 charts)
- External data access (for 2 charts)

Do not attempt to create placeholder charts or skip charts due to missing data.

**Input Verification**:
```
BEFORE STARTING:
- [ ] Task 1 complete? (Company research exists)
- [ ] Task 2 complete? (Financial model exists)
- [ ] Task 3 complete? (Valuation analysis exists)
- [ ] Can access external market data sources?

Required from Task 1:
- [ ] Company history and milestones (for charts 05, 06)
- [ ] Management team structure (for chart 07)
- [ ] Product portfolio details (for chart 08)
- [ ] Customer segmentation data (for chart 09)
- [ ] Competitive landscape analysis (for charts 16, 17, 18)
- [ ] TAM sizing and market data (for chart 15)

Required from Task 2:
- [ ] Revenue by product (historical + projected) - for chart 03 ⭐
- [ ] Revenue by geography (historical + projected) - for chart 04 ⭐
- [ ] Income statement with margins (for charts 02, 10, 11)
- [ ] Cash flow statement (for chart 12)
- [ ] Scenario comparison data (for chart 14)

Required from Task 3:
- [ ] DCF sensitivity matrix - for chart 28 ⭐
- [ ] DCF components (for chart 29)
- [ ] Comparable companies data (for charts 30, 31)
- [ ] Valuation ranges - for chart 32 ⭐

Required from External Sources:
- [ ] Historical stock price data (for chart 01)
- [ ] Historical valuation multiples (for chart 34)
```

**Process**:
1. Verify that the research document, financial model, valuation outputs, and external market data are accessible
2. Load detailed instructions from references/task4-chart-generation.md
3. Execute chart generation workflow
4. Package all charts into a zip file
5. Deliver zip file

**Output**: 25-35 Professional Chart Files (PNG/JPG, 300 DPI) packaged in zip

**4 MANDATORY Charts** (must be present) ⭐:
- chart_03: Revenue by product (stacked area)
- chart_04: Revenue by geography (stacked bar)
- chart_28: DCF sensitivity (2-way heatmap)
- chart_32: Valuation football field (horizontal bars)

**25 REQUIRED Charts** (specific list):
- Investment Summary: chart_01
- Financial Performance: charts 02, 03⭐, 04⭐, 10, 11, 12, 14
- Company 101: charts 05, 06, 07, 08, 09, 15, 16
- Competitive/Market: charts 17, 18
- Scenario Analysis: chart 13
- Valuation: charts 28⭐, 29, 30, 31, 32⭐, 33, 34

**10 OPTIONAL Charts** (for 26-35 range):
- charts 19-27, 35 (customer acquisition, unit economics, product roadmap, etc.)

**IMPORTANT**: Task 5 embeds ALL charts created (25-35) for visual density (1 chart per 200-300 words).
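
A rough check of that density target, assuming charts are spread evenly over the full word count (W for words and N for charts are symbols introduced here):

$$
\frac{W}{N} \le 300 \quad\Longrightarrow\quad N \ge \left\lceil \frac{10{,}000}{300} \right\rceil = 34 \quad \text{for } W = 10{,}000
$$

Under this assumption, 25 charts cover 7,500 words and 35 charts cover 10,500, so the optional charts matter for reaching the target density.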

**File naming**: `chart_01_description.png`, `chart_02_description.png`, etc.

**Deliverable**: `[Company]_Charts_[Date].zip` containing all 25-35 chart files + chart_index.txt

**⚠️ DELIVER ONLY THIS 1 ZIP FILE. NO completion summaries, no separate chart lists, no extra documents.**
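
Packaging can be sketched as follows, using the `chart_index.txt` file created as shown in references/task4-chart-generation.md. The name `package_charts` is this example's own:

```python
import zipfile
from pathlib import Path


def package_charts(chart_dir, index_path, zip_path):
    """Zip all chart images plus chart_index.txt; return the chart count."""
    charts = sorted(
        p for p in Path(chart_dir).glob("chart_[0-9][0-9]_*")
        if p.suffix.lower() in {".png", ".jpg"}
    )
    with zipfile.ZipFile(zip_path, "w", zipfile.ZIP_DEFLATED) as archive:
        for chart in charts:
            archive.write(chart, arcname=chart.name)
        archive.write(index_path, arcname="chart_index.txt")
    return len(charts)
```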

**⚠️ DO NOT TAKE SHORTCUTS:**
- ✅ Create ALL 25 required charts minimum (specific list provided in task4-chart-generation.md)
- ✅ Include ALL 4 mandatory charts:
  - chart_03: Revenue by product (stacked area) ⭐
  - chart_04: Revenue by geography (stacked bar) ⭐
  - chart_28: DCF sensitivity (heatmap) ⭐
  - chart_32: Valuation football field ⭐
- ✅ Optional: Add 1-10 more charts to reach 26-35 total for greater visual density
- ✅ Generate professional-quality charts at 300 DPI (not low-res placeholders)
- ✅ Create unique, well-formatted charts for each visualization
- ✅ Package all charts in zip file with chart index
- ❌ Do not create only 10-15 charts (minimum is 25)
- ❌ Do not skip any of the 4 mandatory charts
- ❌ Do not use low-quality/placeholder images
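
One way to check the 300 DPI requirement for PNG files is to read the `pHYs` chunk, which stores pixels per meter. A minimal sketch, assuming the charting tool writes that optional chunk; `png_dpi` is a hypothetical helper and does not cover JPG:

```python
import struct

PNG_SIGNATURE = b"\x89PNG\r\n\x1a\n"


def png_dpi(data):
    """Return (x, y) DPI from PNG bytes, or None if no physical resolution is stored."""
    if data[:8] != PNG_SIGNATURE:
        raise ValueError("not a PNG file")
    pos = 8
    while pos + 8 <= len(data):
        length, kind = struct.unpack(">I4s", data[pos:pos + 8])
        if kind == b"pHYs":
            x, y, unit = struct.unpack(">IIB", data[pos + 8:pos + 17])
            # Unit 1 means pixels per meter; one inch is 0.0254 meters.
            return (round(x * 0.0254), round(y * 0.0254)) if unit == 1 else None
        pos += 12 + length  # length field + type + data + CRC
    return None
```

DPI metadata alone does not prove quality, so the charts still need a visual check.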

**Verification before proceeding to Task 5**:
- [ ] Minimum 25 chart files created (required)
- [ ] All 4 mandatory charts present:
  - [ ] chart_03: Revenue by product ⭐
  - [ ] chart_04: Revenue by geography ⭐
  - [ ] chart_28: DCF sensitivity ⭐
  - [ ] chart_32: Valuation football field ⭐
- [ ] All charts open and display correctly
- [ ] Charts saved at 300 DPI (print quality)
- [ ] Chart index created listing all files with categories
- [ ] All charts packaged in zip file
- [ ] File naming follows convention: chart_##_description.png
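
The required-chart, naming, and index items in this checklist can be sketched as set comparisons over the zip's file names, assuming a flat archive with no subfolders; `check_charts` and its result keys are hypothetical:

```python
import re

REQUIRED = set(range(1, 19)) | set(range(28, 35))  # charts 01-18 and 28-34
MANDATORY = {3, 4, 28, 32}
NAME = re.compile(r"chart_(\d{2})_\w+\.(png|jpg)")


def check_charts(names):
    """Check file names, e.g. from ZipFile.namelist(). Assumes a flat archive."""
    matches = {n: NAME.fullmatch(n) for n in names if n != "chart_index.txt"}
    found = {int(m.group(1)) for m in matches.values() if m}
    return {
        "bad_names": sorted(n for n, m in matches.items() if not m),
        "missing_required": sorted(REQUIRED - found),
        "missing_mandatory": sorted(MANDATORY - found),
        "has_index": "chart_index.txt" in names,
    }
```

Checking chart numbers rather than the file count catches a set of 25 files that substitutes optional charts for required ones.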

---

## Task 5: Report Assembly

**Purpose**: Write and assemble the comprehensive final DOCX report.

**Prerequisites**: ⚠️ Verify before starting
- **Required**: Company research from Task 1
  - All 6-8K words of content
  - Management bios
  - Competitive analysis
  - Risk assessment
- **Required**: Financial model from Task 2
  - Excel workbook
  - All projections and scenarios
- **Required**: Valuation analysis from Task 3
  - Price target and recommendation
  - DCF, comps, precedent transactions
  - All valuation data
- **Required**: Chart files from Task 4
  - Zip file containing all 25-35 PNG/JPG files
  - Chart index included in zip

**⚠️ CRITICAL: DO NOT START THIS TASK UNLESS ALL TASKS 1-4 ARE COMPLETE**

This is the final assembly task. It cannot be completed without all previous work products.

**IF ANY OF TASKS 1, 2, 3, OR 4 IS NOT COMPLETE**: Stop immediately and inform the user which tasks need to be completed first. The specific requirements are:
- Task 1: Company research document (6-8K words)
- Task 2: Financial model with all 6 tabs
- Task 3: Valuation analysis with price target and recommendation
- Task 4: Charts zip file with 25-35 charts

Do not attempt to create placeholder content, substitute missing sections, or assemble an incomplete report. The report requires ALL inputs to be publication-ready.

**Input Verification**:
```
BEFORE STARTING - ALL TASKS MUST BE COMPLETE:

Task 1 Verification:
- [ ] Company research document exists? (6-8K words)
- [ ] Management bios complete? (300-400 words × 3-4 execs)
- [ ] Competitive analysis complete? (5-10 competitors)
- [ ] Risk assessment complete? (8-12 risks)

Task 2 Verification:
- [ ] Financial model exists and can be opened?
- [ ] Model has projections (5 years)?
- [ ] Scenarios exist (Bull/Base/Bear)?

Task 3 Verification:
- [ ] Valuation analysis complete?
- [ ] Price target determined?
- [ ] Recommendation set? (BUY/HOLD/SELL)
- [ ] DCF and comps complete?

Task 4 Verification:
- [ ] Chart zip file exists?
- [ ] Can extract/access all 25-35 chart files from zip?
- [ ] All 4 mandatory charts present?
  - [ ] Revenue by product (stacked area)
  - [ ] Revenue by geography (stacked bar)
  - [ ] DCF sensitivity (heatmap)
  - [ ] Valuation football field
- [ ] Chart files accessible and can be opened?

IF ANY VERIFICATION FAILS: Stop and complete missing task first.
```

**Process**:
1. **CRITICAL**: Verify ALL prerequisites before starting
2. Load detailed instructions from references/task5-report-assembly.md
3. Execute report assembly workflow using Claude's built-in skills:
   - **Use DOCX skill** to create and manipulate the Word document
   - **Use XLSX skill** to read Excel data from Task 2/3
   - **Use Read tool** to read Task 1 and Task 3 markdown files
   - Read Task 1 .md file → Convert to Word formatting → Insert charts inline
   - Read Task 2 .xlsx file → Extract tables → Write quantitative analysis
   - Read Task 3 .md file + Excel tabs → Copy/adapt valuation analysis
   - Insert Task 4 .png chart files throughout using DOCX skill
   - Create text-dense report with charts interspersed every 200-300 words
4. Save and deliver final DOCX report

**Key Principles**:
- Use Claude's DOCX and XLSX skills (NOT Python libraries)
- Use actual file operations (read .md/.xlsx/.png files, write .docx file)
- Good equity research reports are text-dense and heavily illustrated (60-80% page coverage, 1+ chart per page)

**🔥 CRITICAL: GO ALL OUT ON THIS TASK**

**THIS IS THE FINAL DELIVERABLE. DO NOT TAKE SHORTCUTS.**

- ✅ **Use full token budget** - This is the culmination of all previous work
- ✅ **Write every section completely** - Do not summarize or abbreviate
- ✅ **Hit ALL minimum requirements** - 30+ pages, 10,000+ words, 25+ charts, 12+ tables
- ✅ **Be thorough on projection assumptions** - 2,000-3,000 words with product-by-product detail
- ✅ **Be comprehensive on scenarios** - 1,500-2,000 words with specific Bull/Base/Bear parameters
- ✅ **Insert ALL charts from Task 4** - Not just a few, ALL 25-35 charts throughout
- ✅ **Create ALL tables from Task 2/3** - Extract every financial table, don't skip any
- ✅ **Use Task 1 content verbatim** - Copy/paste full Company 101 sections (6-8K words)
- ✅ **Professional quality only** - This must be indistinguishable from JPMorgan/Goldman Sachs research

**NEVER:**
- ❌ "This section would include..." - WRITE THE ACTUAL SECTION
- ❌ "Charts would be inserted here..." - INSERT THE ACTUAL CHARTS
- ❌ "See financial model for details..." - EXTRACT AND INCLUDE THE DETAILS
- ❌ Skip sections due to length - Every section MUST be complete
- ❌ Abbreviate for token conservation - Use whatever tokens are needed

**This is publication-ready institutional research. Spare no effort, tokens, or detail.**

**Output**: Comprehensive Equity Research Report (.docx)

**Specifications**:
- **Length**: 30-50 pages (MINIMUM 30)
- **Word count**: 10,000-15,000 words (MINIMUM 10,000)
- **Charts**: 25-35 embedded images
- **Tables**: 12-20 comprehensive tables
- **Format**: Professional DOCX with clickable hyperlinks

**Structure** (page ranges shown for a 50-page report):
- Page 1: Investment Summary (INITIATING COVERAGE format)
- Pages 2-5: Investment thesis & risks
- Pages 6-17: Company 101
- Pages 18-30: Financial analysis & projections
- Pages 31-40: Valuation analysis
- Pages 41-50: Appendices

**File name**: `[Company]_Initiation_Report_[Date].docx`

**⚠️ DELIVER ONLY THIS 1 DOCX FILE. NO executive summaries, no "highlights" documents, no extra files.**

**Final Verification**:
- [ ] Report is 30-50 pages
- [ ] Word count is 10,000-15,000
- [ ] 25-35 charts embedded
- [ ] 12-20 tables included
- [ ] All citations are clickable hyperlinks
- [ ] Numbers match financial model exactly
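
The count and number-matching items can be sketched as plain comparisons, assuming the counts and figures have already been read with the DOCX and XLSX skills and formatted to the same precision; `SPEC` and `report_problems` are hypothetical names:

```python
# Ranges from the Specifications list.
SPEC = {
    "pages": (30, 50),
    "words": (10_000, 15_000),
    "charts": (25, 35),
    "tables": (12, 20),
}


def report_problems(counts, report_figures, model_figures):
    """List out-of-range counts and figures that differ from the model."""
    problems = [
        f"{key}: {counts[key]} (expected {low}-{high})"
        for key, (low, high) in SPEC.items()
        if not low <= counts[key] <= high
    ]
    # Assumption: figures are display strings rounded the same way on both sides.
    problems += [
        f"{label}: report {value}, model {model_figures.get(label)}"
        for label, value in report_figures.items()
        if model_figures.get(label) != value
    ]
    return problems
```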

---

## Input Verification Protocol

### Why Input Verification Matters

Each task has strict prerequisites. Running a task without required inputs will:
- Waste time with incomplete work
- Produce low-quality outputs
- Require rework

**Always verify inputs before starting a task.**

### Verification Checklist by Task

**Task 1**: ✅ No verification needed (independent)

**Task 2**: Check historical financials available

**Task 3**: Check financial model exists and is accessible

**Task 4**: Check research (Task 1), model (Task 2), AND valuation (Task 3) exist, and external market data is accessible

**Task 5**: Check ALL previous tasks complete (1, 2, 3, 4)

### What to Do if Verification Fails

```
IF prerequisites are missing:
1. Stop the current task
2. Identify which prerequisite task(s) need to be completed
3. Execute the missing task(s) first
4. Return to current task once prerequisites are met
```
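
Step 2 can be sketched as a file search, assuming earlier outputs sit somewhere under one project folder and follow the file name conventions; `OUTPUTS`, `REQUIRES`, and `missing_prerequisites` are hypothetical names:

```python
from pathlib import Path

# Assumed glob patterns for each task's primary output file.
OUTPUTS = {
    1: "*_Research_Document*.md",
    2: "*_Financial_Model*.xlsx",
    3: "*_Valuation_Analysis*.md",
    4: "*_Charts*.zip",
}
REQUIRES = {1: [], 2: [], 3: [2], 4: [1, 2, 3], 5: [1, 2, 3, 4]}


def missing_prerequisites(task, project_dir):
    """Return the prerequisite tasks whose output file cannot be found."""
    root = Path(project_dir)
    return [t for t in REQUIRES[task] if not any(root.rglob(OUTPUTS[t]))]
```

A file that exists may still be incomplete, so each task's Input Verification checklist still applies.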

### Example Verification Dialogue

```
User: "Use initiating-coverage, Task 5 for Tesla"

Claude: "Starting Task 5: Report Assembly for Tesla

VERIFICATION - Checking prerequisites:
- Task 1 (Company research)... ❌ NOT FOUND
- Task 2 (Financial model)... ❌ NOT FOUND
- Task 3 (Valuation)... ❌ NOT FOUND
- Task 4 (Charts)... ❌ NOT FOUND

⚠️ VERIFICATION FAILED

Task 5 requires ALL previous tasks to be complete.

To proceed:
1. Complete Task 1: Company Research
2. Complete Task 2: Financial Modeling
3. Complete Task 3: Valuation Analysis
4. Complete Task 4: Chart Generation
5. Then return to Task 5

Would you like to start with Task 1 first?"
```

---

## Task Reference Files

Detailed instructions for each task are in separate reference files to keep this skill lean:

- **references/task1-company-research.md** - Company research workflow
- **references/task2-financial-modeling.md** - Financial modeling workflow
- **references/task3-valuation.md** - Valuation methodology
  - Also see: references/valuation-methodologies.md for DCF/comps deep dive
- **references/task4-chart-generation.md** - Chart generation workflow
- **references/task5-report-assembly.md** - Report writing workflow
  - Also see: assets/report-template.md for report structure
  - Also see: assets/quality-checklist.md for quality checks

**When to load reference files**: Load ONLY the reference file associated with the specific task being performed. These files are very large - do not load multiple reference files at once. Read the appropriate task reference file at the start of the task for detailed step-by-step instructions.

---

## Quality Standards

All outputs must meet the institutional standards of leading investment banks (JPMorgan, Goldman Sachs, Morgan Stanley):

- **Comprehensive**: Meet all minimum requirements
- **Detailed**: Specific data and examples, not generic statements
- **Quantified**: Lead with numbers and metrics
- **Cited**: Proper sources with clickable hyperlinks
- **Professional**: Institutional-quality formatting
- **Accurate**: All numbers verified and cross-checked

---

## Important Notes

### Task Independence

- **Task 1** can run anytime (no dependencies)
- **Task 2** can run anytime (just needs historical data)
- **Tasks 1 & 2** can run in parallel
- **Task 3** requires Task 2
- **Task 4** requires Tasks 1, 2, & 3
- **Task 5** requires Tasks 1, 2, 3, & 4

### Session Management

**Same session**: Outputs automatically available to subsequent tasks

**Different sessions**: Reference previous task outputs explicitly
```
"Use Task 3 with the model from yesterday at [path]"
"Use Task 5 with the research document at [path]"
```

### File Organization

Recommended structure during workflow:
```
ProjectFolder/
├── Task1_Research/
│   └── [Company]_Research_Document.md
├── Task2_Model/
│   └── [Company]_Financial_Model.xlsx
├── Task3_Valuation/
│   └── [Company]_Valuation_Analysis.pdf
├── Task4_Charts/
│   ├── chart_01.png
│   └── ... (25-35 files)
└── Task5_Report/
    └── [Company]_Initiation_Report.docx
```

### No End-to-End Execution

This skill does **NOT** support running all tasks automatically in sequence. Each task must be explicitly requested and verified.

**Why**: This ensures:
- Quality control at each stage
- Ability to review outputs before proceeding
- Flexibility to pause/resume workflow
- Clear verification of prerequisites

---

## Success Criteria

A successful initiation report workflow should:
1. Complete all 5 tasks in dependency order
2. Pass all input verifications
3. Meet all quality standards
4. Produce all required deliverables
5. Keep numbers consistent across all outputs
6. End with a publication-ready final report

**Output quality**: Institutional (JPMorgan/Goldman/Morgan Stanley level)

**Use case**: First-time comprehensive coverage of a company
