# Quality Control Checklist for Initiation Reports

Before delivering an initiation report, verify all items below are complete.

## Critical Minimums - Reports Must Meet These

**CRITICAL - DO NOT DELIVER IF:**
- ❌ DOCX report fewer than 30 pages → INCOMPLETE
- ❌ Fewer than 25 embedded charts → INCOMPLETE
- ❌ Fewer than 12 comprehensive tables → INCOMPLETE
- ❌ Fewer than 10,000 words → INCOMPLETE
- ❌ No XLS financial model → MISSING DELIVERABLE
- ❌ Charts are text descriptions, not actual PNG/JPG files → MAJOR FAILURE

## Deliverables Checklist

- [ ] DOCX report file created
- [ ] XLS financial model file created
- [ ] Both files named properly: `[Company]_Initiation_Report_[Date].docx` and `[Company]_Financial_Model_[Date].xlsx`
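
The naming rule can be checked mechanically. This is a minimal sketch that assumes `[Date]` is written as `YYYY-MM-DD` and that both files share the same company and date; the checklist fixes neither. The helper `names_ok` is hypothetical.

```python
import re

# Assumption: [Date] is YYYY-MM-DD. Adjust if the team uses another format.
DATE = r"\d{4}-\d{2}-\d{2}"
REPORT = re.compile(rf"(?P<company>.+)_Initiation_Report_(?P<date>{DATE})\.docx")
MODEL = re.compile(rf"(?P<company>.+)_Financial_Model_(?P<date>{DATE})\.xlsx")


def names_ok(report_name: str, model_name: str) -> bool:
    """Hypothetical helper: both names fit the pattern and agree with each other."""
    report = REPORT.fullmatch(report_name)
    model = MODEL.fullmatch(model_name)
    if report is None or model is None:
        return False
    # Assumption: company and date should be identical in both file names.
    return report.groupdict() == model.groupdict()
```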

## DOCX Report - Length & Content

**Length Verification:**
- [ ] Report is 30-50 pages (count pages in final document)
- [ ] Word count is 10,000-15,000 words
- [ ] If under 30 pages: STOP and add more content
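
A DOCX file is a ZIP archive of XML parts, so a rough length check needs only the standard library. The sketch below (`length_counts` is a hypothetical helper) assumes that splitting on whitespace is close enough to Word's own count and that table text counts toward the total.

```python
import xml.etree.ElementTree as ET
import zipfile

W = "{http://schemas.openxmlformats.org/wordprocessingml/2006/main}"
EP = "{http://schemas.openxmlformats.org/officeDocument/2006/extended-properties}"


def length_counts(docx):
    """Hypothetical helper: return (approximate words, cached page count or None)."""
    pages = None
    with zipfile.ZipFile(docx) as z:
        body = ET.fromstring(z.read("word/document.xml"))
        if "docProps/app.xml" in z.namelist():
            # This value is stored at save time, not computed from the layout.
            cached = ET.fromstring(z.read("docProps/app.xml")).findtext(EP + "Pages")
            pages = int(cached) if cached else None

    words = 0
    for paragraph in body.iter(W + "p"):
        # Join runs first, because a single word can be split across runs.
        text = "".join(t.text or "" for t in paragraph.iter(W + "t"))
        # Assumption: a word is any whitespace-separated token, table cells included.
        words += len(text.split())
    return words, pages
```

The cached page count can be missing or stale when the file was generated by a script, so confirm pages in the rendered document.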

**Visual Elements:**
- [ ] 25-35 charts embedded (count them: _____ charts)
- [ ] All charts are actual PNG/JPG image files (NOT text descriptions)
- [ ] 12-20 comprehensive tables included (count them: _____ tables)
- [ ] Charts and tables interspersed throughout, not grouped at end
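
One way to fill in the chart and table counts is to read them from the document XML. This sketch uses a hypothetical `visual_counts` helper and assumes every embedded PNG/JPG in the body is a chart and every Word table is a data table.

```python
import xml.etree.ElementTree as ET
import zipfile

W = "{http://schemas.openxmlformats.org/wordprocessingml/2006/main}"
A = "{http://schemas.openxmlformats.org/drawingml/2006/main}"
R = "{http://schemas.openxmlformats.org/officeDocument/2006/relationships}"


def visual_counts(docx):
    """Hypothetical helper: return (PNG/JPG image count, row count of each table)."""
    with zipfile.ZipFile(docx) as z:
        body = ET.fromstring(z.read("word/document.xml"))
        rels = ET.fromstring(z.read("word/_rels/document.xml.rels"))

    # Map relationship IDs to the files they point at.
    targets = {rel.get("Id"): rel.get("Target", "") for rel in rels}

    # Assumption: each embedded PNG/JPG placed in the body is a chart.
    images = sum(
        targets.get(blip.get(R + "embed"), "").lower().endswith((".png", ".jpg", ".jpeg"))
        for blip in body.iter(A + "blip")
    )
    # Assumption: each table is a data table; row counts include header rows.
    table_rows = [len(table.findall(W + "tr")) for table in body.iter(W + "tbl")]
    return images, table_rows
```

Logos and layout tables (such as a rating box) inflate both numbers, so subtract them by hand. The per-table row counts also help with the row ranges under Table Requirements.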

**Chart Requirements:**
- [ ] Revenue by product chart: Stacked Area format
- [ ] Revenue by geography chart: Stacked Bar format
- [ ] DCF sensitivity: 2-way Heat Map with color coding
- [ ] Valuation football field: Horizontal Bar chart
- [ ] All other charts are actual image files

**Table Requirements:**
- [ ] Full Income Statement (40-50 rows) with 5 years historical + 5 years projected
- [ ] Full Cash Flow Statement (30-40 rows)
- [ ] Full Balance Sheet (35-45 rows)
- [ ] Revenue by product table (20-30 rows)
- [ ] Revenue by geography table (15-20 rows)
- [ ] Revenue by channel table (10-15 rows)
- [ ] Comparable companies table with statistical summary (max/75th/median/25th/min)
- [ ] DCF calculation table (30-40 rows)
- [ ] WACC calculation table (8-10 rows)
- [ ] Two sensitivity tables
- [ ] 2-3 additional financial/competitive tables

## DOCX Report - Structure

**Page 1 Requirements:**
- [ ] "INITIATING COVERAGE" header present (NOT "Company Update")
- [ ] Thesis-focused title (NOT event-driven like "Strong Q4 Results")
- [ ] Rating box with rating, price, target price, 52-week range, market cap, EV
- [ ] 3-4 paragraph-length bullets with ■ character and bold headers
- [ ] Financial & valuation metrics table with 2-3 years historical, 2 years projected
- [ ] Table shows "A" suffix for actuals, "E" suffix for estimates
- [ ] Source lines on all visuals

**Content Sections:**
- [ ] Table of Contents (Page 2)
- [ ] Investment Thesis & Risks (3-5 pages)
- [ ] Company Overview (6-12 pages) including:
  - [ ] Company description
  - [ ] History and milestones
  - [ ] Management bios (300-400 words EACH for 3-4 executives)
  - [ ] Products/services detail
  - [ ] Competitive landscape
- [ ] Financial Analysis & Projections (10-15 pages)
- [ ] Valuation Analysis (8-12 pages)
- [ ] Assumptions section (2,000-3,000 words documenting ALL projection assumptions)
- [ ] Scenario Analysis (1,500-2,000 words with Bull/Base/Bear parameters)
- [ ] Appendices including Data Sources & References page

## DOCX Report - Formatting

**Figure & Table Formatting:**
- [ ] Every figure has caption above: "Figure X - [Company] [Descriptive Title]"
- [ ] Every figure has source line below: "Source: [Specific sources with dates]"
- [ ] Sequential figure numbering (Figure 1, 2, 3... no gaps)
- [ ] Every table has header row with shading
- [ ] Every table has source line at bottom
- [ ] All years use "A" for actual, "E" for estimate notation
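
The numbering and A/E rules are easy to miss by eye in a long report. A minimal sketch, assuming the paragraph text and table header cells have already been extracted as strings and that years look like `2024` or `FY2024`; both function names are hypothetical.

```python
import re

CAPTION = re.compile(r"Figure (\d+) - ")
# Assumption: years are 20xx with an optional FY prefix. A trailing A or E
# removes the word boundary, so suffixed years do not match.
BARE_YEAR = re.compile(r"\b(?:FY)?20\d{2}\b")


def numbering_problems(paragraphs):
    """Hypothetical helper: (expected, found) pairs where caption order breaks."""
    matches = (CAPTION.match(p.strip()) for p in paragraphs)
    numbers = [int(m.group(1)) for m in matches if m]
    return [
        (expected, found)
        for expected, found in enumerate(numbers, start=1)
        if expected != found
    ]


def unsuffixed_years(header_cells):
    """Hypothetical helper: header cells with a year lacking the A/E suffix."""
    return [cell for cell in header_cells if BARE_YEAR.search(cell)]
```

Run the year check on table headers rather than body text, where plain calendar dates are legitimate.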

**Professional Formatting:**
- [ ] Consistent fonts throughout (Calibri, Arial, or similar)
- [ ] Headers and footers with page numbers
- [ ] Dense layout: 60-80% page coverage, minimal white space
- [ ] Every page has both text AND visuals (charts or tables)
- [ ] Professional business report template used

## Citations & Sources ⭐⭐⭐ CRITICAL

**Source Attribution:**
- [ ] Every figure has specific source with document name and date
- [ ] Every table has specific source with document reference
- [ ] Key statistics throughout text have footnotes with sources
- [ ] Sources are specific, NOT a generic label such as "Company data"

**Hyperlinks:** ⭐⭐⭐ MANDATORY
- [ ] ALL URLs are CLICKABLE HYPERLINKS (not plain text)
- [ ] SEC filings hyperlinked to EDGAR viewer
- [ ] Earnings transcripts hyperlinked (Seeking Alpha or company IR)
- [ ] Press releases hyperlinked to company IR page
- [ ] Presentations hyperlinked to PDF URLs
- [ ] Industry reports hyperlinked (if publicly available)
- [ ] Subscription data (Bloomberg, FactSet) noted as "(subscription required)"
- [ ] No raw URLs displayed anywhere; every URL is formatted as a hyperlink
- [ ] Test 3-5 sample hyperlinks to ensure they work (Ctrl+Click)
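
Plain-text URLs can be found by looking for URL-like text outside hyperlink elements. This is a sketch with a hypothetical `plain_text_urls` helper; it assumes links are stored as `w:hyperlink` elements and that only the body and footnotes need scanning.

```python
import re
import xml.etree.ElementTree as ET
import zipfile

W = "{http://schemas.openxmlformats.org/wordprocessingml/2006/main}"
URL = re.compile(r"(?:https?://|www\.)\S+")
# Assumption: sources appear only in the body and the footnotes.
PARTS = ("word/document.xml", "word/footnotes.xml")


def plain_text_urls(docx):
    """Hypothetical helper: URLs that appear outside any w:hyperlink element."""
    found = []
    with zipfile.ZipFile(docx) as z:
        for part in PARTS:
            if part not in z.namelist():
                continue
            root = ET.fromstring(z.read(part))
            # Collect every text node that sits inside a hyperlink.
            linked = {t for h in root.iter(W + "hyperlink") for t in h.iter(W + "t")}
            for paragraph in root.iter(W + "p"):
                # Replace linked text with a space so only unlinked text is searched.
                text = "".join(
                    " " if t in linked else (t.text or "")
                    for t in paragraph.iter(W + "t")
                )
                found.extend(URL.findall(text))
    return found
```

Links stored as `HYPERLINK` field codes may show up as false positives, and the scan says nothing about whether a target resolves, so the Ctrl+Click test still applies.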

**Reference Page:**
- [ ] "Data Sources & References" page at end of report
- [ ] Lists ALL sources used in report
- [ ] Sources organized by category (SEC Filings, Earnings Transcripts, etc.)
- [ ] Every source has date
- [ ] Every source has clickable hyperlink (where applicable)

## XLS Financial Model - Structure

**File Structure:**
- [ ] 15+ tabs in Excel workbook
- [ ] Tabs include: Executive Summary, Assumptions, Historical Financials, Revenue Model, Operating Expenses, Income Statement, Balance Sheet, Cash Flow, Supporting Schedules, DCF Valuation, Comps Analysis, Precedent Transactions, Scenarios, Sensitivity Analysis, Charts
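
The required tab list can be compared with the sheet names stored in the workbook. A minimal sketch for `.xlsx` files, assuming tabs use these exact names apart from case and surrounding spaces; `missing_tabs` is a hypothetical helper.

```python
import xml.etree.ElementTree as ET
import zipfile

S = "{http://schemas.openxmlformats.org/spreadsheetml/2006/main}"
REQUIRED_TABS = [
    "Executive Summary", "Assumptions", "Historical Financials", "Revenue Model",
    "Operating Expenses", "Income Statement", "Balance Sheet", "Cash Flow",
    "Supporting Schedules", "DCF Valuation", "Comps Analysis",
    "Precedent Transactions", "Scenarios", "Sensitivity Analysis", "Charts",
]


def missing_tabs(xlsx):
    """Hypothetical helper: required tab names that the workbook lacks."""
    with zipfile.ZipFile(xlsx) as z:
        workbook = ET.fromstring(z.read("xl/workbook.xml"))
    # Assumption: names match exactly once case and outer whitespace are ignored.
    present = {s.get("name", "").strip().lower() for s in workbook.iter(S + "sheet")}
    return [name for name in REQUIRED_TABS if name.lower() not in present]
```

The list has 15 entries, so an empty result also satisfies the 15+ tab minimum.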

**Formatting:**
- [ ] Blue text for hardcoded inputs
- [ ] Black text for formulas
- [ ] Green text for links to other sheets
- [ ] Professional formatting with borders and shading
- [ ] Clear section headers and labels
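
The color convention amounts to a small decision rule based on cell content. The sketch below (hypothetical `expected_font_color`) assumes formulas arrive as strings starting with `=`, that any formula referencing another sheet counts as a link, and that text labels are exempt.

```python
import re

STRING_LITERAL = re.compile(r'"[^"]*"')
# Matches 'Sheet Name'! or SheetName! but not error values such as #REF!
SHEET_REF = re.compile(r"(?:'[^']+'|(?<![#\w])[A-Za-z_][\w.]*)!")


def expected_font_color(value):
    """Hypothetical helper: 'blue', 'black', 'green', or None for exempt cells."""
    if isinstance(value, str) and value.startswith("="):
        # Drop quoted text so a "!" inside a string is not read as a sheet reference.
        formula = STRING_LITERAL.sub("", value)
        # Assumption: any cross-sheet reference makes the whole cell a green link.
        return "green" if SHEET_REF.search(formula) else "black"
    if isinstance(value, (int, float)):
        return "blue"  # hardcoded numeric input
    return None  # assumption: labels and empty cells have no required color
```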

**Model Functionality:**
- [ ] All numbers flow through formulas (change an assumption → entire model updates)
- [ ] DCF links to assumptions and projections
- [ ] No circular references or formula errors (e.g., `#REF!`, `#DIV/0!`)
- [ ] All important cells/ranges are named
- [ ] Sensitivity tables work dynamically
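
Cells whose last calculated value was an error are marked with `t="e"` in the sheet XML, which allows a quick scan across all tabs. This sketch (hypothetical `error_cells`) assumes the workbook was recalculated and saved in Excel, so the cached values are current.

```python
import xml.etree.ElementTree as ET
import zipfile

S = "{http://schemas.openxmlformats.org/spreadsheetml/2006/main}"


def error_cells(xlsx):
    """Hypothetical helper: (sheet part, cell reference, error text) per error cell."""
    errors = []
    with zipfile.ZipFile(xlsx) as z:
        for part in sorted(z.namelist()):
            if not (part.startswith("xl/worksheets/") and part.endswith(".xml")):
                continue
            sheet = ET.fromstring(z.read(part))
            for cell in sheet.iter(S + "c"):
                # Assumption: cached values are fresh; t="e" marks an error result.
                if cell.get("t") == "e":
                    errors.append((part, cell.get("r"), cell.findtext(S + "v")))
    return errors
```

The scan does not detect circular references or confirm that links update, so test those by changing an assumption in Excel.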

## XLS Financial Model - Content

**Projections:**
- [ ] 3-5 years of historical data
- [ ] 5 years of forward projections (FY+1 through FY+5)
- [ ] Revenue broken down by product, geography, channel
- [ ] Full P&L with 40-50 line items
- [ ] Full cash flow with 30-40 line items
- [ ] Full balance sheet with 35-45 line items

**Valuation:**
- [ ] Complete DCF model with all calculations shown
- [ ] WACC calculation with all components
- [ ] Terminal value calculation
- [ ] Comparable companies analysis (5-10 companies)
- [ ] Precedent transactions analysis (5-10 deals)
- [ ] Scenario analysis (Bull/Base/Bear)
- [ ] Two sensitivity tables
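
Recomputing WACC, terminal value, and enterprise value outside the workbook is one way to confirm the DCF tab. This sketch assumes a debt-and-equity capital structure, a Gordon growth terminal value, and end-of-year discounting; the model under review may use other conventions (exit multiple, mid-year discounting). All function names are hypothetical.

```python
def wacc(equity, debt, cost_of_equity, cost_of_debt, tax_rate):
    """Assumption: only debt and equity, weighted by market value."""
    total = equity + debt
    return (equity / total) * cost_of_equity + (debt / total) * cost_of_debt * (1 - tax_rate)


def terminal_value(final_fcf, discount_rate, growth):
    """Assumption: Gordon growth, valued as of the final projected year."""
    if discount_rate <= growth:
        raise ValueError("discount rate must exceed terminal growth")
    return final_fcf * (1 + growth) / (discount_rate - growth)


def enterprise_value(fcfs, discount_rate, growth):
    """Assumption: cash flows arrive at year end (FY+1 is discounted one year)."""
    explicit = sum(
        fcf / (1 + discount_rate) ** year for year, fcf in enumerate(fcfs, start=1)
    )
    terminal = terminal_value(fcfs[-1], discount_rate, growth)
    return explicit + terminal / (1 + discount_rate) ** len(fcfs)
```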

## Cross-File Consistency

**CRITICAL**: Numbers must match EXACTLY between DOCX and XLS

- [ ] Revenue numbers match across both files
- [ ] EPS numbers match across both files
- [ ] Margin percentages match across both files
- [ ] Valuation numbers match across both files
- [ ] Price target matches across both files
- [ ] Figures for all projected years match across both files

**Verification Method**: Spot check 10-15 key numbers between DOCX report and XLS model.
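
The report shows rounded figures while the model holds full precision, so one reading of "match EXACTLY" is that the model value, rounded to the report's displayed precision, equals the printed number. A minimal sketch of that reading; the `matches` helper, the unit suffixes, and model values in whole units (percentages as fractions) are assumptions.

```python
import re
from decimal import ROUND_HALF_UP, Decimal

# Assumption: the report uses these suffixes and the model stores whole units.
SCALE = {
    "": Decimal(1),
    "x": Decimal(1),
    "%": Decimal("0.01"),
    "M": Decimal(10) ** 6,
    "B": Decimal(10) ** 9,
}
SHOWN = re.compile(r"(-?)\$?([\d,]+(?:\.\d+)?)([MB%x]?)")


def matches(shown: str, model_value) -> bool:
    """Hypothetical helper: does the model value round to the printed figure?"""
    parsed = SHOWN.fullmatch(shown.strip())
    if parsed is None:
        raise ValueError(f"unrecognized figure: {shown!r}")
    sign, digits, unit = parsed.groups()
    printed = Decimal(sign + digits.replace(",", ""))
    scaled = Decimal(str(model_value)) / SCALE[unit]
    # quantize() rounds to as many decimal places as the printed figure has.
    return scaled.quantize(printed, rounding=ROUND_HALF_UP) == printed
```

For example, `$1.2B` agrees with a model value of 1,234,000,000, while `$2.45` does not agree with 2.44. Negatives written in parentheses are not handled.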

## Content Quality

**Investment Thesis:**
- [ ] 3-5 clear thesis pillars
- [ ] Each pillar supported with specific data and quantification
- [ ] Financial impact quantified for each pillar
- [ ] Catalysts identified with timelines

**Analysis Depth:**
- [ ] Comprehensive business model analysis
- [ ] Detailed competitive assessment
- [ ] 3-5 year financial trends analyzed
- [ ] 8-12 risks identified and quantified
- [ ] Management team analyzed (300-400 words per executive)

**Assumptions:**
- [ ] 2,000-3,000 words documenting ALL assumptions
- [ ] Revenue growth assumptions by category/geography
- [ ] Margin assumptions with bridge showing drivers
- [ ] Working capital assumptions
- [ ] CapEx assumptions
- [ ] Each assumption has specific quantification

**Scenarios:**
- [ ] 1,500-2,000 words on scenario analysis
- [ ] Bull case with specific parameters and catalysts
- [ ] Base case with detailed rationale
- [ ] Bear case with specific triggers
- [ ] Probability assessments for each scenario
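
The scenario probabilities can be sanity-checked before they go into the report. This sketch assumes the three cases are exhaustive (probabilities sum to 100%) and that each has a per-share value; `weighted_value` is a hypothetical helper.

```python
import math


def weighted_value(scenarios):
    """Hypothetical helper. scenarios maps case name to (probability, value per share)."""
    # Assumption: Bull, Base, and Bear together cover all outcomes.
    total = sum(probability for probability, _ in scenarios.values())
    if not math.isclose(total, 1.0, abs_tol=1e-9):
        raise ValueError(f"probabilities sum to {total:.1%}, not 100%")
    if not scenarios["Bull"][1] > scenarios["Base"][1] > scenarios["Bear"][1]:
        raise ValueError("expected Bull > Base > Bear")
    return sum(probability * value for probability, value in scenarios.values())
```

With illustrative inputs of 25% at $150, 50% at $120, and 25% at $80, the weighted value is $117.50.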

## Writing Quality

**Style:**
- [ ] Lead with numbers ("Revenue grew 15% to $1.2B" not "Strong revenue")
- [ ] Use "vs." not "versus"
- [ ] Be direct and concise
- [ ] Professional institutional tone throughout
- [ ] No informal language

**Accuracy:**
- [ ] No typos in ticker symbol
- [ ] No typos in company name
- [ ] All dates accurate
- [ ] All calculations verified
- [ ] Charts match text descriptions
- [ ] All numbers properly formatted ($ signs, % signs, commas)

## Pre-Delivery Final Check

Run through this quick final review:

1. **Deliverables**: Both DOCX and XLS files created ✓
2. **Length**: DOCX is 30-50 pages ✓
3. **Charts**: 25-35 actual PNG/JPG files embedded ✓
4. **Tables**: 12-20 comprehensive tables included ✓
5. **Words**: 10,000-15,000 words ✓
6. **Hyperlinks**: Test 3-5 hyperlinks - all work ✓
7. **Cross-check**: Spot check 10 numbers match between DOCX and XLS ✓
8. **Page 1**: "INITIATING COVERAGE" header present ✓

If ANY item fails, DO NOT DELIVER. Go back and fix.

## Actual Count Verification

**Before delivery, fill in actual counts:**

DOCX Report:
- Page count: _____ pages (MUST BE 30-50)
- Chart count: _____ charts (MUST BE 25-35)
- Table count: _____ tables (MUST BE 12-20)
- Word count: _____ words (MUST BE 10,000-15,000)

XLS Model:
- Tab count: _____ tabs (SHOULD BE 15+)
- Model years: _____ historical + _____ projected (SHOULD BE 3-5 historical + 5 projected)

If any count is below its minimum, STOP and add content before delivery.
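
Once the counts are filled in, the limits can be applied as a single gate. A minimal sketch using the ranges from this section; the `count_failures` helper and the dictionary keys are hypothetical, and flagging counts above the maximum is an assumption based on the "MUST BE" ranges.

```python
# (minimum, maximum) from this section; None means no upper limit.
# The keys are hypothetical labels.
LIMITS = {
    "pages": (30, 50),
    "charts": (25, 35),
    "tables": (12, 20),
    "words": (10_000, 15_000),
    "tabs": (15, None),
}


def count_failures(counts):
    """Hypothetical helper: one message per count that is missing or out of range."""
    failures = []
    for name, (low, high) in LIMITS.items():
        value = counts.get(name)
        if value is None:
            failures.append(f"{name}: not counted")
        elif value < low:
            failures.append(f"{name}: {value} is below the minimum of {low}")
        elif high is not None and value > high:
            # Assumption: exceeding the range also needs attention.
            failures.append(f"{name}: {value} is above the maximum of {high}")
    return failures
```

An empty list means the counts pass; it does not replace the rest of the checklist.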
