# Equity Research Initiation Report Template

This template provides the structure for creating a comprehensive equity research initiation report. Use this as a guide when constructing the final report document.

**NOTE:** The actual report MUST be created using the DOCX skill. DO NOT generate markdown content.

**CRITICAL REQUIREMENTS:**
1. **Generate 20-30+ chart images** using Python (matplotlib/plotly) BEFORE creating the Word document
2. **Use DOCX skill**: Create a professional report with proper styles, headers/footers, and formatting
3. **Embed actual chart images**: Insert the generated PNG/JPG chart files into the Word document at appropriate locations
4. **NO MARKDOWN**: Do not generate markdown content. Use the DOCX skill to create a .docx file.

**CRITICAL FORMATTING GUIDANCE:**
- **MAXIMUM DENSITY**: Every page should be packed with information. Intersperse text, charts, and tables throughout.
- **NO ORPHANED SECTIONS**: Never have a section header alone or a single chart on its own page.
- **20-30+ ACTUAL CHART IMAGES**: Generate charts as image files, then embed within text sections using DOCX skill.

---

## PAGE 1: INVESTMENT UPDATE (MOST IMPORTANT PAGE)

**CRITICAL**: Page 1 is NOT a traditional executive summary. It is an **Investment Update** with a specific institutional format used by professional equity research firms.

**IMPORTANT STRUCTURAL NOTES:**
- This is an "Investment Update" or "Company Update" page, not "Executive Summary"
- Uses a rating box in the top left corner
- Features the stock price performance chart (Figure 1) prominently
- Contains 3-4 detailed bullet points marked with the ■ character
- Each bullet has a **bold topic header** followed by a 3-5 sentence explanation
- The bottom section holds the financial and valuation metrics table
- All charts must have figure numbers (Figure 1, Figure 2, etc.) and source lines

### Layout Structure

**TOP LEFT - RATING BOX:**
```
Rating:             [OUTPERFORM / NEUTRAL / UNDERWEIGHT / etc.]
Price ([Date]):     $[XX.XX]
Target Price:       $[XX.XX]
52-Week Range:      $[XX.XX] - $[XX.XX]
Market Cap:         $[XX.X]B
Enterprise Value:   $[XX.X]B
```

**TOP LEFT - RESEARCH ANALYSTS:**
```
[Name], [Credentials (Ph.D., CFA, M.D., etc.)]
[Email] | [Phone]

[Name 2], [Credentials]
[Email] | [Phone]
```

**TOP RIGHT - STOCK PRICE PERFORMANCE:**
```
Figure 1 - [Company Name] Stock Price Performance
[Line chart showing stock price over 12-24 months with benchmark comparison]
Source: Company data, [Firm Name] estimates.
```
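
A stock and its benchmark trade at very different price levels, so one common way to plot them on a single axis is to rebase both series to 100 at the start date. A minimal sketch; the `rebase` helper and all prices are hypothetical.

```python
def rebase(prices: list[float], base: float = 100.0) -> list[float]:
    """Rescale a series so its first observation equals `base` (hypothetical helper)."""
    return [base * p / prices[0] for p in prices]


# Hypothetical closing levels sampled on the same dates
stock = [40.0, 44.0, 42.0, 50.0]
benchmark = [5000.0, 5100.0, 5250.0, 5500.0]

stock_idx = rebase(stock)
bench_idx = rebase(benchmark)

# Gap between the two rebased lines at the end of the window
relative = stock_idx[-1] - bench_idx[-1]
print(f"Relative performance: {relative:+.1f} pts")  # Relative performance: +15.0 pts
```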

**MAIN CONTENT - GRAY HEADER BAR:**
```
[OUTPERFORM / NEUTRAL / etc.] RECOMMENDATION / COMPANY UPDATE
```

**MAIN CONTENT - DETAILED BULLETS (3-4 bullets):**

Use ■ character for bullets. Each bullet follows this format:
```
■ **[Bold Topic Header capturing main point].** Regular text explanation providing 3-5 sentences of detail with specific numbers, comparisons, and analysis. Lead with numbers and quantification where possible. Use "vs." not "versus". Be specific and concrete.

■ **[Second Topic Header].** [3-5 sentences of detailed explanation...]

■ **[Third Topic Header].** [3-5 sentences of detailed explanation...]

■ **[Fourth Topic Header - Optional].** [3-5 sentences of detailed explanation...]
```

**EXAMPLE BULLET FORMAT:**
```
■ **Vertical SaaS leadership and regulatory moat should enable $50bn+ TAM by 2030.**
Deep domain expertise in healthcare IT, strong customer retention (95%+ net revenue retention),
and cross-sell capabilities have driven Acme Health's market expansion. With the healthcare IT
market expected to reach $50bn+ by 2030, Acme Health is well-positioned to capture share given
its regulatory moat and high switching costs. Management has indicated that 70% of current
revenue comes from enterprise hospital systems, suggesting strong product-market fit.
```

**BOTTOM SECTION - FINANCIAL AND VALUATION METRICS TABLE:**
```
                            [Year-3]A   [Year-2]A   [Year-1]A   [Year]E    [Year+1]E
Revenue ($M)                [X]         [X]         [X]         [X]        [X]
Revenue Growth (%)          X.X%        X.X%        X.X%        X.X%       X.X%
Gross Margin (%)            X.X%        X.X%        X.X%        X.X%       X.X%
EBITDA ($M)                 [X]         [X]         [X]         [X]        [X]
EBITDA Margin (%)           X.X%        X.X%        X.X%        X.X%       X.X%
EPS ($)                     X.XX        X.XX        X.XX        X.XX       X.XX
P/E (x)                     XX.Xx       XX.Xx       XX.Xx       XX.Xx      XX.Xx
EV/Revenue (x)              X.Xx        X.Xx        X.Xx        X.Xx       X.Xx
EV/EBITDA (x)               XX.Xx       XX.Xx       XX.Xx       XX.Xx      XX.Xx

Note: Use "A" suffix for actual/historical years, "E" suffix for estimated/projected years
Source: Company data, [Firm Name] estimates.
```
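
The ratio rows in this table can be derived from a few inputs, as in the sketch below for one column. It assumes a simplified enterprise value (market cap + debt - cash, ignoring preferred stock and minority interest) and prints "NM" when a denominator is not positive. The `multiple` helper and all figures are hypothetical.

```python
def multiple(numerator: float, denominator: float) -> str:
    """Format a valuation multiple; 'NM' (not meaningful) if the denominator is <= 0."""
    return f"{numerator / denominator:.1f}x" if denominator > 0 else "NM"


# Hypothetical inputs ($M except per-share values)
price, shares, debt, cash = 50.0, 100.0, 700.0, 200.0
revenue, prior_revenue, gross_profit, ebitda, eps = 1100.0, 1000.0, 770.0, 275.0, 2.00

ev = price * shares + debt - cash  # assumption: simplified EV definition

column = {
    "Revenue Growth (%)": f"{revenue / prior_revenue - 1:.1%}",  # 10.0%
    "Gross Margin (%)": f"{gross_profit / revenue:.1%}",         # 70.0%
    "EBITDA Margin (%)": f"{ebitda / revenue:.1%}",              # 25.0%
    "P/E (x)": multiple(price, eps),                             # 25.0x
    "EV/Revenue (x)": multiple(ev, revenue),                     # 5.0x
    "EV/EBITDA (x)": multiple(ev, ebitda),                       # 20.0x
}
for label, value in column.items():
    print(f"{label:<20}{value}")
```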

---

## FIGURE NUMBERING AND FORMATTING STANDARDS

**CRITICAL**: All charts, graphs, and tables must follow strict figure numbering conventions used in professional equity research.

### Figure Numbering Format

**Every chart/table must have:**
1. **Sequential numbering**: Figure 1, Figure 2, Figure 3, etc. (continue the sequence throughout the entire report)
2. **Descriptive title**: "Figure X - [Company] [Specific Metric] [Type of Chart/Analysis]"
3. **Source line** (always at bottom): "Source: Company data, [Firm Name] estimates."

**Examples:**
- Figure 1 - [Company] Stock Price Performance
- Figure 2 - [Company] Historical and Projected Revenue Mix by Product
- Figure 3 - [Company] Revenue by Geographic Region
- Figure 4 - [Product Name] Revenue and Price per Patient per Year
- Figure 5 - [Company] Gross Margin Evolution
- Figure 6 - DCF Sensitivity Analysis ($/share)
- Figure 7 - Valuation Football Field

### Caption Format

```
Figure X - [Descriptive Title]
[Chart/Table/Graph content]
Source: Company data, [Firm Name] estimates.
```

For tables with multiple data sources:
```
Figure X - [Descriptive Title]
[Table content]
Source: Company filings, FactSet, [Firm Name] estimates.
```

### Placement Guidelines

- Figures should be numbered in order of appearance in the report
- First figure (Figure 1) is typically the stock price chart or revenue growth trajectory on Page 1
- Each figure must have its caption directly below the visual
- Source line should be in smaller font, italicized, at the very bottom of the figure
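
With 20-30+ figures, hand-numbering is easy to get wrong. One option is to issue every title and source line from a single counter, called in order of appearance. A minimal sketch; `FigureRegistry` and the firm and company names are hypothetical.

```python
from dataclasses import dataclass, field


@dataclass
class FigureRegistry:
    """Hypothetical helper that hands out sequential figure captions."""
    firm: str
    titles: list[str] = field(default_factory=list)

    def add(self, title: str, sources: str = "Company data") -> tuple[str, str]:
        # The next number is always one more than the count issued so far
        numbered = f"Figure {len(self.titles) + 1} - {title}"
        self.titles.append(numbered)
        return numbered, f"Source: {sources}, {self.firm} estimates."


figures = FigureRegistry(firm="Example Research")  # hypothetical firm name
first = figures.add("Acme Health Stock Price Performance")
second = figures.add("Comparable Companies Analysis", sources="Company filings, FactSet")
print(second[0])  # Figure 2 - Comparable Companies Analysis
print(second[1])  # Source: Company filings, FactSet, Example Research estimates.
```

Because it returns plain strings, the same counter can serve both chart images and tables built directly in Word.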

---

## PAGE 2: TABLE OF CONTENTS

```
Executive Summary....................................................1
Investment Thesis & Risks..........................................3
Company Overview.......................................................6
  Business Description & History................................6
  Management & Ownership..........................................8
  Products & Technology...........................................9
  Customers & Go-to-Market......................................11
Growth Outlook & Drivers...........................................13
Financial Analysis & Performance.................................16
  Historical Performance........................................16
  Financial Projections.........................................19
Industry Overview & Competitive Landscape.....................21
  Market Size & TAM..............................................21
  Competitive Analysis..........................................23
  Industry Trends................................................25
Valuation Analysis..................................................27
Appendices & Disclosures...........................................31
```

---

## PAGES 3-5: INVESTMENT THESIS & RISKS

**LAYOUT PRINCIPLE**: Intersperse text with 2-3 charts in this section. Each page should have both text AND graphics. Never have pages with text only or charts only.

### Investment Thesis

**[Thesis Pillar 1]: [Title - e.g., "Large and Growing TAM"]**

[Opening sentence with key statistic]

[Paragraph 1: Market opportunity quantification]
- Current market size
- Growth drivers
- Company's positioning

[Paragraph 2: Why company will capture share]
- Competitive advantages
- Go-to-market strategy
- Early traction/proof points

[Paragraph 3: Financial impact]
- Revenue opportunity
- Margin profile
- Timeline

**[EMBED CHART: TAM Growth Chart]** - Stacked area chart showing market size evolution and company's opportunity

**[Thesis Pillar 2]: [Title - e.g., "Differentiated Technology/Product"]**

[Similar structure - 3 paragraphs covering the opportunity, competitive positioning, and financial impact]

**[EMBED CHART: Competitive Positioning Matrix]** - 2×2 chart showing company vs. competitors on key dimensions

**[Thesis Pillar 3]: [Title - e.g., "Strong Execution and Management"]**

[Similar structure]

**[Add 2-3 more pillars as needed]**

**[EMBED CHART: Margin Expansion Pathway]** - Waterfall or line chart showing path to margin improvement

### Investment Risks

**Company-Specific Risks**

**[Risk 1]: [Title - e.g., "Customer Concentration"]**
[Description of risk, quantification if possible, mitigating factors. 2-3 sentences.]

**[Risk 2]: [Title - e.g., "Execution Risk on Product Roadmap"]**
[Description. 2-3 sentences.]

**[Risk 3-5]: [Additional company-specific risks]**
[Continue with 3-5 total company risks]

**Industry/Market Risks**

**[Risk 1]: [Title - e.g., "Regulatory Uncertainty"]**
[Description. 2-3 sentences.]

**[Risk 2]: [Title - e.g., "Intense Competition"]**
[Description. 2-3 sentences.]

**[Risk 3-4]: [Additional industry/market risks]**
[Continue with 2-4 total industry risks]

---

## PAGES 8-19: COMPANY 101

### Company Description (1 page)

**Overview**
[3-4 paragraphs describing:
- What the company does (in plain English)
- How it makes money
- Who its customers are
- Geographic presence
- Scale/size metrics]

**Business Model Diagram/Visual**
[Insert visual showing how the company creates value]

### Company History (2-3 pages)

**The Early Days: [Founding Story Title]**

[Paragraph on founding: who, when, why, initial vision]

**Timeline of Key Milestones**

```
[Year]: [Founding event, initial funding]
[Year]: [Product launch, key milestone]
[Year]: [Major partnership, funding round]
[Year]: [Geographic expansion, new product]
[Year]: [Recent achievement]
```

**[Major Turning Point or Pivot]**
[If applicable, describe any major strategic shifts]

**[Company Name] Today: [Current State Title]**
[Paragraphs describing current position, recent developments, current strategy]

### Management & Ownership (2 pages)

**Key Executives**

For each executive:
```
[Name] - [Title]
[Bio paragraph including:
- Current role and responsibilities
- Prior experience and track record
- Key accomplishments at company
- Education/credentials]
```

**Corporate Structure & Governance**
- Entity type (C-Corp, PBC, etc.)
- Board composition
- Special governance features
- [Include governance diagram if applicable]

**Ownership Structure** [if disclosed]
- Major shareholders and ownership %
- Strategic investors
- Employee ownership
- Insider ownership trends

### Core Technology/Products (2-3 pages)

**Technology Overview**
[Description of core technology/platform]

**Product Portfolio**

For each major product:
```
[Product Name]

Description:
[What it does, key features]

Target Customers:
[Who uses it, use cases]

Pricing Model:
[How it's priced, typical contract values]

Competitive Positioning:
[How it compares to alternatives]

Traction:
[Customers, revenue, growth metrics]
```

**Product Roadmap**
[Future products/features in development]

### Customers & Distribution (2-3 pages)

**Customer Base**
- Total customers: [number]
- Customer segments (Enterprise, Mid-Market, SMB)
- Geographic breakdown
- Customer case studies/testimonials

**Go-to-Market Strategy**
- Sales channels (direct, partner, etc.)
- Sales cycle and CAC
- Key partnerships for distribution
- Marketing strategy

**Customer Economics**
- LTV/CAC ratio
- Net retention rate
- Churn rates
- Expansion rates
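
Companies define these metrics differently, so state the definition used. The sketch below assumes one common simplification for LTV (annual gross profit per customer divided by annual churn, undiscounted) and measures net retention on a fixed starting cohort. Function names and inputs are hypothetical.

```python
def ltv(annual_revenue_per_customer: float, gross_margin: float, annual_churn: float) -> float:
    """Assumption: simple undiscounted LTV with constant churn."""
    return annual_revenue_per_customer * gross_margin / annual_churn


def net_retention(start: float, expansion: float, contraction: float, churned: float) -> float:
    """Revenue today from last year's cohort / that cohort's revenue a year ago."""
    return (start + expansion - contraction - churned) / start


# Hypothetical inputs
cac = 30_000.0
ltv_cac = ltv(12_000.0, 0.75, 0.10) / cac
nrr = net_retention(start=100.0, expansion=18.0, contraction=3.0, churned=5.0)

print(f"LTV/CAC: {ltv_cac:.1f}x")   # LTV/CAC: 3.0x
print(f"Net retention: {nrr:.0%}")  # Net retention: 110%
```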

---

## PAGES 20-22: GROWTH OUTLOOK

### Growth Framework Overview

**Short-term Growth Drivers (1-2 years)**
1. [Driver 1]
2. [Driver 2]
3. [Driver 3]

**Medium-term Growth Drivers (3-5 years)**
1. [Driver 1]
2. [Driver 2]

### Detailed Growth Driver Analysis

**[Growth Driver 1]: [Title]**

*Current State:*
[Baseline metrics, current performance]

*Opportunity:*
[Market size, company positioning, growth potential]

*Timeline & Milestones:*
- Near-term (1-2 years): [Expected progress]
- Medium-term (3-5 years): [Expected progress]

*Risks & Challenges:*
[What could prevent realization of this opportunity]

**[Repeat for each major growth driver]**

### Financial Projections

**Revenue Build-up**
[Visual showing how revenue grows from current to projected]

**Scenario Analysis**
[Table or chart showing Bear/Base/Bull case projections]
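
One simple way to build the scenario table is to compound the same base-year revenue at three sets of growth rates. A minimal sketch; the `project` helper, base revenue, and growth rates are all hypothetical.

```python
def project(base_revenue: float, growth_rates: list[float]) -> list[float]:
    """Compound revenue forward one year per growth rate (hypothetical helper)."""
    path = []
    for growth in growth_rates:
        base_revenue *= 1 + growth
        path.append(base_revenue)
    return path


# Hypothetical growth assumptions per scenario, three forecast years
scenarios = {"Bear": [0.05] * 3, "Base": [0.10] * 3, "Bull": [0.15] * 3}
table = {name: project(1000.0, rates) for name, rates in scenarios.items()}

for name, path in table.items():
    print(f"{name:<6}" + "".join(f"{value:>10,.1f}" for value in path))
```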

---

## PAGES 21-24: FINANCIAL ANALYSIS & PERFORMANCE

**LAYOUT PRINCIPLE**: This section should be VERY DENSE with 5-7 charts interspersed with financial tables. Each page should have multiple elements (table + 1-2 charts).

### Historical Financial Analysis

**Income Statement Highlights (3-5 Year History)**
```
                    2021    2022    2023    2024    LTM
Revenue ($M)        [X]     [X]     [X]     [X]     [X]
  Growth %          -       X%      X%      X%      X%
Gross Profit ($M)   [X]     [X]     [X]     [X]     [X]
  Margin %          X%      X%      X%      X%      X%
EBITDA ($M)         [X]     [X]     [X]     [X]     [X]
  Margin %          X%      X%      X%      X%      X%
Net Income ($M)     [X]     [X]     [X]     [X]     [X]
  Margin %          X%      X%      X%      X%      X%
FCF ($M)            [X]     [X]     [X]     [X]     [X]
```

**[CHART 1: Revenue Growth Trajectory]**
Line chart showing historical revenue with annotations for key milestones. Include growth % labels on chart.

**[CHART 2: REVENUE BY PRODUCT/SEGMENT]** ⭐ CRITICAL
Stacked area chart showing revenue composition by product line or business segment over time. This shows mix shift and which products are driving growth.
```
Example segments:
- Product A Revenue
- Product B Revenue
- Product C Revenue
- Services Revenue
```

**[CHART 3: REVENUE BY GEOGRAPHY]** ⭐ CRITICAL
Stacked bar chart showing revenue breakdown by geographic region over time.
```
Example regions:
- North America
- Europe
- Asia-Pacific
- Rest of World
```
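
Charts 2 and 3 could be generated with matplotlib roughly as follows. The revenue figures and file names are hypothetical; the check at the end reflects that both cuts should sum to the same total revenue each year.

```python
import matplotlib
matplotlib.use("Agg")  # render to files without a display
import matplotlib.pyplot as plt

years = [2021, 2022, 2023, 2024]
# Hypothetical revenue in $M
segments = {"Product A": [50, 60, 70, 80], "Product B": [30, 40, 55, 70],
            "Product C": [10, 15, 20, 30], "Services": [10, 10, 15, 20]}
regions = {"North America": [60, 70, 85, 100], "Europe": [20, 28, 38, 50],
           "Asia-Pacific": [15, 20, 27, 36], "Rest of World": [5, 7, 10, 14]}

# Chart 2: stacked area by segment
fig, ax = plt.subplots(figsize=(7, 4))
ax.stackplot(years, *segments.values(), labels=list(segments))
ax.set_xticks(years)
ax.set_ylabel("Revenue ($M)")
ax.legend(loc="upper left")
fig.savefig("revenue_by_segment.png", dpi=200)
plt.close(fig)

# Chart 3: stacked bar by region; each region starts where the previous one ended
fig, ax = plt.subplots(figsize=(7, 4))
region_totals = [0] * len(years)
for name, values in regions.items():
    ax.bar(years, values, bottom=region_totals, label=name)
    region_totals = [b + v for b, v in zip(region_totals, values)]
ax.set_xticks(years)
ax.set_ylabel("Revenue ($M)")
ax.legend(loc="upper left")
fig.savefig("revenue_by_region.png", dpi=200)
plt.close(fig)

# Segment and region views should reconcile year by year
segment_totals = [sum(year) for year in zip(*segments.values())]
print(segment_totals == region_totals)  # True
```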

### Financial Performance Analysis

**[CHART 4: Gross Margin Evolution]**
Line chart with annotations explaining margin drivers (scale, pricing, mix, etc.)

**[CHART 5: Operating Margin Progression]**
Waterfall chart showing path from gross margin to operating margin, or line chart showing EBITDA margin trend

**[CHART 6: Free Cash Flow Generation]**
Bar + line combo chart: Bars = FCF, Line = FCF margin %
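
Because dollars and percentages need separate scales, a secondary y-axis is one way to draw this combo. A minimal matplotlib sketch with hypothetical data and file name:

```python
import matplotlib
matplotlib.use("Agg")  # render to a file without a display
import matplotlib.pyplot as plt
from matplotlib.ticker import PercentFormatter

# Hypothetical data in $M
years = [2021, 2022, 2023, 2024]
revenue = [100.0, 125.0, 160.0, 200.0]
fcf = [8.0, 12.5, 24.0, 36.0]
fcf_margin = [f / r for f, r in zip(fcf, revenue)]

fig, ax_bars = plt.subplots(figsize=(7, 4))
ax_bars.bar(years, fcf, color="#1f3b73")
ax_bars.set_xticks(years)
ax_bars.set_ylabel("FCF ($M)")

# Second y-axis sharing the same x-axis, formatted as a percentage
ax_line = ax_bars.twinx()
ax_line.plot(years, fcf_margin, color="#e07b00", marker="o")
ax_line.yaxis.set_major_formatter(PercentFormatter(xmax=1.0))
ax_line.set_ylabel("FCF margin")

fig.tight_layout()
fig.savefig("fcf_combo.png", dpi=200)
plt.close(fig)
```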

**[CHART 7: Key Operating Metrics Dashboard]**
Multi-panel chart showing 3-4 key metrics:
- Customer count or user growth
- ARPU (Average Revenue Per User) or ACV (Annual Contract Value)
- Customer cohort retention or net revenue retention
- LTV/CAC or magic number or other unit economic metric

### Forward Projections (3-5 Years)

**Projected Financial Model**
```
                    2025E   2026E   2027E   2028E   2029E
Revenue ($M)        [X]     [X]     [X]     [X]     [X]
  Growth %          X%      X%      X%      X%      X%
Gross Profit ($M)   [X]     [X]     [X]     [X]     [X]
  Margin %          X%      X%      X%      X%      X%
EBITDA ($M)         [X]     [X]     [X]     [X]     [X]
  Margin %          X%      X%      X%      X%      X%
FCF ($M)            [X]     [X]     [X]     [X]     [X]
  FCF Margin %      X%      X%      X%      X%      X%
```

**Key Assumptions**
- Revenue growth drivers and assumptions
- Margin progression assumptions
- CapEx as % of revenue
- Working capital assumptions
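
The assumptions above can be wired into the projection table as in this sketch. It assumes unlevered FCF (EBITDA less cash taxes, CapEx, and the increase in net working capital), with D&A and a tax rate added as extra inputs the list does not mention. All names and percentages are hypothetical.

```python
def project_year(prior_revenue: float, growth: float, gross_margin: float,
                 ebitda_margin: float, capex_pct: float = 0.06, nwc_pct: float = 0.10,
                 da_pct: float = 0.05, tax_rate: float = 0.20) -> dict[str, float]:
    """One forecast column; default percentages are hypothetical placeholders."""
    revenue = prior_revenue * (1 + growth)
    ebitda = revenue * ebitda_margin
    taxes = tax_rate * max(ebitda - revenue * da_pct, 0.0)  # tax on EBIT, floored at zero
    delta_nwc = nwc_pct * (revenue - prior_revenue)         # NWC scales with revenue
    fcf = ebitda - taxes - revenue * capex_pct - delta_nwc
    return {"revenue": revenue, "gross_profit": revenue * gross_margin,
            "ebitda": ebitda, "fcf": fcf, "fcf_margin": fcf / revenue}


# Hypothetical (growth, gross margin, EBITDA margin) per forecast year
assumptions = [(0.10, 0.70, 0.25), (0.09, 0.71, 0.26), (0.08, 0.72, 0.27)]

model, last_revenue = [], 1000.0
for growth, gross_margin, ebitda_margin in assumptions:
    year = project_year(last_revenue, growth, gross_margin, ebitda_margin)
    model.append(year)
    last_revenue = year["revenue"]  # each year builds on the previous one

print(f"Year 1 FCF: ${model[0]['fcf']:.0f}M")  # Year 1 FCF: $155M
```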

**Charts:**
- Revenue bridge showing growth drivers
- Margin waterfall showing path to profitability/margin expansion
- Free cash flow trajectory
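
Bridge and waterfall charts can be drawn as floating bars, where the main work is computing each bar's base and height. A minimal sketch, assuming the running total stays positive; `bridge_bars` and the drivers are hypothetical.

```python
def bridge_bars(start: float, steps: list[tuple[str, float]]) -> list[tuple[str, float, float]]:
    """Return (label, bottom, height) per bar; assumes the running total stays positive."""
    bars = [("Start", 0.0, start)]
    level = start
    for label, delta in steps:
        # A decrease hangs down from the prior level, so its bottom is the new, lower level
        bars.append((label, min(level, level + delta), abs(delta)))
        level += delta
    bars.append(("End", 0.0, level))
    return bars


# Hypothetical revenue drivers in $M
bars = bridge_bars(1000.0, [("Volume", 120.0), ("Pricing", 50.0), ("Churn", -40.0)])
print(bars[-1])  # ('End', 0.0, 1130.0)
```

The bottoms and heights map onto the `bottom` and `height` arguments of matplotlib's `ax.bar`.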

### Fundraising & Valuation [For Private Companies]

**Fundraising History**
```
Round    Date      Amount    Valuation    Lead Investor(s)
Seed     [Date]    $XM       $XM          [Investor]
Series A [Date]    $XM       $XM          [Investor]
Series B [Date]    $XM       $XM          [Investor]
[etc.]
```

**Valuation Evolution Chart**
[Visual showing valuation progression over time]

**Current Valuation Metrics**
- Latest valuation: $XXbn
- Implied valuation multiple: XX.Xx
- Comparison to public peers

---

## PAGES 26-31: INDUSTRY OVERVIEW

### Industry Definition & Market Size

**Industry Overview**
[2-3 paragraphs on:
- Industry definition and scope
- Current market size
- Historical growth rates
- Key trends and drivers]

**Market Size Chart**
[Visual showing market growth from historical through projected]

### Competitive Landscape

**Competitive Positioning Matrix**
[2x2 chart showing company vs. competitors on key dimensions]

**Competitive Comparison Table**
```
Metric              [Company]  Comp A   Comp B   Comp C   Comp D
Revenue ($B)        [X]        [X]      [X]      [X]      [X]
Growth %            X%         X%       X%       X%       X%
Market Share        X%         X%       X%       X%       X%
Gross Margin        X%         X%       X%       X%       X%
Key Differentiator  [X]        [X]      [X]      [X]      [X]
```

**Competitive Analysis Narrative**
[2-3 paragraphs analyzing:
- Competitive strengths and weaknesses
- Market positioning
- Share gains/losses
- Competitive moats]

### Total Addressable Market

**TAM Calculation**
```
Current TAM (2025):              $XXbn
Projected TAM (2030):            $XXbn
CAGR:                            XX%

Segmentation:
- [Segment A]:                   $XXbn
- [Segment B]:                   $XXbn
- [Segment C]:                   $XXbn
```

**TAM Growth Chart**
[Visual showing TAM expansion over time by segment]

**Company's Market Opportunity**
```
Total TAM (2030):                $XXbn
Serviceable TAM:                 $XXbn
Company's Realistic Share:       XX%
Implied Revenue Potential:       $XXbn
```
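
The TAM blocks reduce to two calculations, sketched here with hypothetical figures. The sketch assumes the realistic share applies to the serviceable portion, not the total TAM; note that 2025 to 2030 spans five compounding periods.

```python
def cagr(start: float, end: float, periods: int) -> float:
    """Compound annual growth rate over `periods` years."""
    return (end / start) ** (1 / periods) - 1


# Hypothetical inputs in $bn
tam_2025, tam_2030 = 40.0, 80.0
serviceable_2030 = 40.0
realistic_share = 0.10  # assumption: share of the serviceable market

tam_cagr = cagr(tam_2025, tam_2030, periods=2030 - 2025)
implied_revenue = serviceable_2030 * realistic_share

print(f"CAGR: {tam_cagr:.1%}")                       # CAGR: 14.9%
print(f"Implied revenue: ${implied_revenue:.1f}bn")  # Implied revenue: $4.0bn
```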

### Industry Dynamics

**Porter's Five Forces Analysis**
- Threat of new entrants: [High/Medium/Low] - [Explanation]
- Bargaining power of suppliers: [High/Medium/Low] - [Explanation]
- Bargaining power of buyers: [High/Medium/Low] - [Explanation]
- Threat of substitutes: [High/Medium/Low] - [Explanation]
- Industry rivalry: [High/Medium/Low] - [Explanation]

**Key Industry Trends**
1. [Trend 1]: [Description and impact]
2. [Trend 2]: [Description and impact]
3. [Trend 3]: [Description and impact]

---

## PAGES 32-34: VALUATION ANALYSIS

### Valuation Methodology Summary

```
Valuation Method            Weight    Implied Value    Weighted Value
DCF Analysis                50%       $XX - $YY        $ZZ
Trading Comparables         30%       $XX - $YY        $ZZ
Precedent Transactions      20%       $XX - $YY        $ZZ
                            ──────    ─────────────    ──────────────
Weighted Average Price Target         $AA - $BB        $CC
```
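
One way to fill in this table is sketched below, using the template's weights and the sample ranges from the football field section. Treating each method's point estimate as the midpoint of its range is an assumption, not something the table specifies.

```python
# method: (weight, low $/share, high $/share); ranges are sample values only
methods = {
    "DCF Analysis": (0.50, 42.0, 58.0),
    "Trading Comparables": (0.30, 45.0, 55.0),
    "Precedent Transactions": (0.20, 48.0, 60.0),
}
assert abs(sum(w for w, _, _ in methods.values()) - 1.0) < 1e-9  # weights must sum to 100%

low = sum(w * lo for w, lo, _ in methods.values())
high = sum(w * hi for w, _, hi in methods.values())
# Assumption: each method's point estimate is the midpoint of its range
target = sum(w * (lo + hi) / 2 for w, lo, hi in methods.values())

print(f"${low:.2f} - ${high:.2f}, target ${target:.2f}")  # $44.10 - $57.50, target $50.80
```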

### DCF Analysis

**Key Assumptions**
```
Revenue Growth (2025-2029):         XX% CAGR
Terminal Growth Rate:               X.X%
WACC:                               X.X%
Terminal Year EBITDA Margin:        XX%
```

**Figure X - DCF Sensitivity Analysis ($/share)**

CRITICAL FORMAT: DCF sensitivity must be shown as a two-way (WACC vs. terminal growth rate) heat map table with color coding.

```
                        Terminal Growth Rate
WACC        2.0%      2.5%      3.0%      3.5%      4.0%
8.0%        $52       $55       $58       $62       $66
9.0%        $48       $51       $54       $57       $61
10.0%       $45       $47       $50       $53       $56
11.0%       $42       $44       $47       $49       $52
12.0%       $39       $41       $44       $46       $49

Color coding: Green (higher values) → Yellow (mid) → Red (lower values)
Source: [Firm Name] estimates.
```
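
A grid of this shape can be produced by re-running the DCF for each WACC and terminal growth pair. This sketch assumes end-of-year discounting and a Gordon growth terminal value; the cash flows, net debt, share count, and file name are hypothetical, so it will not reproduce the sample prices above.

```python
import matplotlib
matplotlib.use("Agg")  # render to a file without a display
import matplotlib.pyplot as plt


def price_per_share(fcf: list[float], wacc: float, g: float,
                    net_debt: float, shares: float) -> float:
    """End-of-year DCF with a Gordon growth terminal value (requires wacc > g)."""
    pv_fcf = sum(cf / (1 + wacc) ** t for t, cf in enumerate(fcf, start=1))
    terminal_value = fcf[-1] * (1 + g) / (wacc - g)
    enterprise_value = pv_fcf + terminal_value / (1 + wacc) ** len(fcf)
    return (enterprise_value - net_debt) / shares


fcf = [250.0, 290.0, 330.0, 370.0, 410.0]  # hypothetical unlevered FCF, $M
waccs = [0.08, 0.09, 0.10, 0.11, 0.12]
growths = [0.020, 0.025, 0.030, 0.035, 0.040]
grid = [[price_per_share(fcf, w, g, net_debt=500.0, shares=100.0) for g in growths]
        for w in waccs]

fig, ax = plt.subplots(figsize=(6, 4))
ax.imshow(grid, cmap="RdYlGn", aspect="auto")  # low = red, mid = yellow, high = green
ax.set_xticks(range(len(growths)))
ax.set_xticklabels([f"{g:.1%}" for g in growths])
ax.set_yticks(range(len(waccs)))
ax.set_yticklabels([f"{w:.1%}" for w in waccs])
ax.set_xlabel("Terminal Growth Rate")
ax.set_ylabel("WACC")
for row, prices in enumerate(grid):
    for col, price in enumerate(prices):
        ax.text(col, row, f"${price:.0f}", ha="center", va="center")  # label each cell
fig.tight_layout()
fig.savefig("dcf_sensitivity.png", dpi=200)
plt.close(fig)
```

As a sanity check, with positive cash flows prices should rise left to right and fall top to bottom.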

**Scenario Analysis**
```
Scenario      Enterprise Value    Equity Value    Price/Share
Bear Case     $XXbn              $XXbn           $XX
Base Case     $XXbn              $XXbn           $XX
Bull Case     $XXbn              $XXbn           $XX
```

### Trading Comparables

**Figure X - Comparable Companies Analysis**

CRITICAL FORMAT: The comp table must have two parts: individual company data and a statistical summary.

**Part 1: Individual Company Data**
```
Company         Ticker   Market   EV/Rev   EV/Rev   EV/EBITDA  EV/EBITDA  Rev     EBITDA
                         Cap($B)  2024E    2025E    2024E      2025E      Growth  Margin
Peer A          PERA     XX.X     X.Xx     X.Xx     XX.X       XX.X       XX%     XX%
Peer B          PERB     XX.X     X.Xx     X.Xx     XX.X       XX.X       XX%     XX%
Peer C          PERC     XX.X     X.Xx     X.Xx     XX.X       XX.X       XX%     XX%
Peer D          PERD     XX.X     X.Xx     X.Xx     XX.X       XX.X       XX%     XX%
[Company]       COMP     XX.X     X.Xx     X.Xx     XX.X       XX.X       XX%     XX%
```

**Part 2: Statistical Summary**
```
Max                      XX.X     X.Xx     X.Xx     XX.X       XX.X       XX%     XX%
75th Percentile          XX.X     X.Xx     X.Xx     XX.X       XX.X       XX%     XX%
Median                   XX.X     X.Xx     X.Xx     XX.X       XX.X       XX%     XX%
25th Percentile          XX.X     X.Xx     X.Xx     XX.X       XX.X       XX%     XX%
Min                      XX.X     X.Xx     X.Xx     XX.X       XX.X       XX%     XX%

Source: FactSet, company filings, [Firm Name] estimates.
```

**Implied Valuation**
[Calculation showing application of peer multiples to company's metrics]
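
The statistical summary and the implied valuation could be computed together as below. The sketch assumes the subject company is excluded from the peer statistics, uses inclusive (linearly interpolated) quartiles, and applies the median EV/EBITDA multiple. All figures are hypothetical.

```python
from statistics import quantiles

peer_ev_ebitda = [18.0, 20.0, 22.0, 30.0]  # hypothetical peers, subject company excluded

# n=4 returns the 25th, 50th, and 75th percentile cut points
q1, median, q3 = quantiles(peer_ev_ebitda, n=4, method="inclusive")
summary = {"Max": max(peer_ev_ebitda), "75th Percentile": q3, "Median": median,
           "25th Percentile": q1, "Min": min(peer_ev_ebitda)}

# Hypothetical company inputs ($M, shares in millions)
ebitda, net_debt, shares = 275.0, 500.0, 100.0
implied_ev = median * ebitda
implied_price = (implied_ev - net_debt) / shares  # EV to equity value to per share

print(f"Implied price: ${implied_price:.2f}")  # Implied price: $52.75
```

Repeating the last step with `q1` and `q3` gives one possible low and high end for the comps range.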

### Precedent Transactions [If Applicable]

**Figure X - Precedent Transaction Analysis**
```
Date        Target       Acquirer     Deal      EV/Rev   EV/EBITDA  Premium
                                      Value($B)
[MM/YYYY]   [Company A]  [Buyer A]    X.X       X.Xx     XX.Xx      XX%
[MM/YYYY]   [Company B]  [Buyer B]    X.X       X.Xx     XX.Xx      XX%
[MM/YYYY]   [Company C]  [Buyer C]    X.X       X.Xx     XX.Xx      XX%
───────────────────────────────────────────────────────────────────────────
Median                                          X.Xx     XX.Xx      XX%

Source: Capital IQ, company filings, [Firm Name] estimates.
```

**Control Premium Analysis**
[Discussion of typical premiums in the industry]
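
The premium column is typically the offer price over the target's unaffected price. A minimal sketch with hypothetical deals; the unaffected price is the target's stock price 1-2 days before announcement.

```python
from statistics import median

# Hypothetical deals: (offer price, unaffected price 1-2 days before announcement)
deals = [(65.0, 50.0), (36.0, 30.0), (28.0, 20.0)]

premiums = [offer / unaffected - 1 for offer, unaffected in deals]
median_premium = median(premiums)

print(f"Median premium: {median_premium:.0%}")  # Median premium: 30%
```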

### Valuation Summary

**Figure X - Valuation Football Field**

CRITICAL FORMAT: The football field must be a horizontal bar chart showing all valuation methods on a shared price axis.

```
Valuation Method                Low End ────────── Range ────────── High End

DCF Analysis                    $42 ▓▓▓▓▓▓▓▓▓▓▓▓▓▓▓▓▓▓▓▓▓▓▓▓▓▓▓▓▓▓▓▓ $58

Trading Comps (NTM)                   $45 ▓▓▓▓▓▓▓▓▓▓▓▓▓▓▓▓▓▓▓▓ $55

Precedent Trans.                            $48 ▓▓▓▓▓▓▓▓▓▓▓▓▓▓▓▓▓▓▓▓▓▓▓▓ $60
                                                    ↑
                                           Current Price: $50
────────────────────────────────────────────────────────────────────────────
Valuation Range:                $42                                      $60

Color coding: Each method should have distinct color bar
Add vertical line showing current stock price
Source: [Firm Name] estimates.
```
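
A minimal matplotlib sketch of this chart, using the sample ranges and current price above; the colors, axis limits, and file name are assumptions.

```python
import matplotlib
matplotlib.use("Agg")  # render to a file without a display
import matplotlib.pyplot as plt

ranges = {"DCF Analysis": (42, 58), "Trading Comps (NTM)": (45, 55),
          "Precedent Trans.": (48, 60)}
current_price = 50
colors = ["#1f3b73", "#2e8b57", "#e07b00"]  # assumed palette, one color per method

fig, ax = plt.subplots(figsize=(8, 3))
for y, ((low, high), color) in enumerate(zip(ranges.values(), colors)):
    # Each bar floats from its low end to its high end
    ax.barh(y, high - low, left=low, color=color, height=0.5)
    ax.text(low - 0.3, y, f"${low}", ha="right", va="center")
    ax.text(high + 0.3, y, f"${high}", ha="left", va="center")

ax.axvline(current_price, color="black", linestyle="--",
           label=f"Current Price: ${current_price}")
ax.set_yticks(range(len(ranges)))
ax.set_yticklabels(list(ranges))
ax.invert_yaxis()    # first method at the top
ax.set_xlim(38, 64)  # leave room for the end labels
ax.set_xlabel("$/share")
ax.legend(loc="lower left")
fig.tight_layout()
fig.savefig("football_field.png", dpi=200)
plt.close(fig)
```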

**Price Target & Recommendation**
```
Current Price:              $XX.XX ([Date])
Price Target:               $YY.YY
Upside/Downside:            ZZ%

Recommendation:             BUY / HOLD / SELL
Time Horizon:               12 months

Catalysts:
• [Near-term catalyst with timeframe]
• [Medium-term catalyst with timeframe]
• [Long-term catalyst with timeframe]
```

---

## PAGES 35+: APPENDICES & DISCLOSURES

### Appendix A: Detailed Financial Model
[Reference to Excel model]

### Appendix B: Management Bios
[Extended bios if not included in main text]

### Appendix C: Product Detail
[Additional product information if needed]

### Appendix D: Industry Data Sources
[List of sources used for industry analysis]

### Required Disclosures
- Analyst certification
- Important disclosures
- Company-specific disclosures
- Legal entity disclosures
- Other regulatory disclosures

---

## GRAPHICS & CHARTS TO INCLUDE

**TARGET: 20-30+ charts throughout the report**

**CRITICAL PRINCIPLE**: Charts should be embedded within text sections, NOT grouped on separate pages. Every page (except TOC) should have at least one chart or table.

### Page 1 - Investment Update (3 charts)
1. Revenue/ARR growth trajectory (line chart, historical + projected)
2. Key metrics dashboard (multi-panel chart)
3. Market positioning or margin progression

### Pages 3-5 - Investment Thesis & Risks (3 charts)
4. TAM growth and opportunity (stacked area chart)
5. Competitive positioning matrix (2×2 with bubbles)
6. Margin expansion pathway (waterfall or line)

### Pages 6-17 - Company 101 (6-8 charts)
7. Business model diagram (flow chart)
8. Company timeline (horizontal timeline)
9. Funding history (bar chart with valuation line)
10. Organization chart
11. Product portfolio matrix
12. Customer segmentation (pie or tree map)
13. Geographic revenue breakdown
14. Customer cohort retention

### Pages 18-20 - Growth Outlook (4 charts)
15. Revenue bridge showing drivers (waterfall)
16. Market share evolution (line chart)
17. Product roadmap (timeline)
18. Geographic expansion (map with timeline)

### Pages 21-24 - Financials (7 charts) ⭐ CRITICAL SECTION
19. Revenue growth trajectory (line with annotations)
20. **Revenue by product/segment** (stacked area) ⭐ MUST HAVE
21. **Revenue by geography** (stacked bar) ⭐ MUST HAVE
22. Gross margin evolution (line chart)
23. Operating margin progression (waterfall or line)
24. Free cash flow trajectory (bar + line combo)
25. Key operating metrics dashboard (multi-panel)
26. Scenario comparison (grouped bar: Bear/Base/Bull)

### Pages 25-30 - Industry Overview (6 charts)
27. Market size evolution (area chart with CAGR)
28. Competitive landscape map (2×2)
29. Market share pie chart
30. Market share evolution over time (line chart)
31. TAM segmentation
32. Industry trend charts

### Pages 31-34 - Valuation (5 charts)
33. DCF sensitivity analysis (heat map)
34. DCF waterfall (PV of cash flows → equity value)
35. Trading comps scatter plot (growth vs. multiple)
36. Peer valuation multiples (grouped bar)
37. Valuation football field (range chart)
38. Price target scenarios (bar with upside/downside)

**Chart Style Guidelines:**
- **Consistent color scheme** throughout (pick 3-5 brand colors)
- **Professional fonts** (Arial, Calibri, or similar)
- **Clear labels and legends** on every chart
- **Source citations** at bottom of each chart
- **High information density** - use chart space efficiently
- **Mix of chart types** for visual interest
- **Annotations** to highlight key insights
- **Embedded in text** - never standalone pages
- **Sparklines in tables** where appropriate
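
Setting the palette and fonts once, before any chart is drawn, is one way to keep the style consistent across all figures. A minimal matplotlib sketch; the hex colors, the `save_chart` helper, the firm name, and the sample data are hypothetical.

```python
import matplotlib
matplotlib.use("Agg")  # render to files without a display
import matplotlib.pyplot as plt
from cycler import cycler

BRAND_COLORS = ["#1f3b73", "#2e8b57", "#e07b00", "#7f7f7f"]  # hypothetical palette

plt.rcParams.update({
    "font.family": "sans-serif",
    "font.sans-serif": ["Arial", "Calibri", "DejaVu Sans"],  # first installed font is used
    "axes.prop_cycle": cycler(color=BRAND_COLORS),
    "axes.spines.top": False,
    "axes.spines.right": False,
})


def save_chart(fig, path: str, source: str) -> None:
    """Add a small italic source line at the bottom, then write the PNG (hypothetical helper)."""
    fig.tight_layout(rect=(0, 0.05, 1, 1))  # reserve a strip for the source line
    fig.text(0.01, 0.01, f"Source: {source}", fontsize=8, style="italic")
    fig.savefig(path, dpi=200)
    plt.close(fig)


fig, ax = plt.subplots(figsize=(6, 3.5))
(line,) = ax.plot(["2022", "2023", "2024"], [68, 70, 72])  # hypothetical margins
ax.set_ylabel("Gross margin (%)")
save_chart(fig, "gross_margin.png", "Company data, Example Research estimates.")
```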

---

## NOTES ON USING THIS TEMPLATE

1. **PAGE 1 IS CRITICAL:** The Investment Update on page 1 must contain ALL key information: fast facts, financial snapshot, 3 charts, valuation summary, thesis, and risks. This is the most important page.

2. **MAXIMUM DENSITY:** Professional equity research is EXTREMELY information-dense. Every page should be packed with interspersed text, charts, and tables. Aim for 60-80% page coverage with minimal white space.

3. **NO ORPHANED SECTIONS:** Never have a section header alone, or a single chart/table on its own page. Always combine elements. Example: DON'T put "Financial Snapshot" on page 6 by itself - integrate it with surrounding content.

4. **20-30+ CHARTS:** Include extensive graphics throughout, with specific emphasis on:
   - **Revenue by product/segment** (stacked area chart)
   - **Revenue by geography** (stacked bar chart)
   - **Financial performance trends** (multiple charts)
   - Charts should be embedded within text, not grouped separately

5. **Use DOCX Skill:** Convert this outline to a professional Word document using the DOCX skill, with proper formatting, styles, headers/footers, and page numbers.

6. **Intersperse Content:** Embed charts inline between text paragraphs. Each page should have 2-4 distinct elements (tables, charts, text blocks).

7. **Consistent Formatting:** Use consistent styles for headers, body text, tables, and charts throughout. Pick a color scheme and stick to it.

8. **References:** Include citations and sources for all data points

9. **Proofread:** Always proofread for accuracy, especially financial data and calculations

10. **Investment Update Last:** Although it appears on page 1, write this section last, after completing the full analysis

11. **Balance:** Present both positive and negative aspects objectively

12. **Specific > Generic:** Use specific data and examples rather than generic statements
