# Task 1: Company Research - Detailed Workflow

This document provides step-by-step instructions for executing Task 1 (Company Research) of the initiating-coverage skill.

## Task Overview

**Purpose**: Research the company's business, management, competitive position, industry, and risks.

**Prerequisites**: ✅ None (independent of all other tasks)
- Only input required: company name or ticker symbol

**Output**: Company Research Document (6,000-8,000 words)

---

## Data Sources to Gather

### Primary Sources (Company)
- **SEC Filings (for public companies):**
  - Latest 10-K: Business description, risk factors, MD&A, financials
  - Recent 10-Qs: Quarterly updates
  - DEF 14A (Proxy): Executive compensation, board composition
  - 8-Ks: Material events, acquisitions, management changes

- **Company Website & IR:**
  - Investor presentations
  - Earnings transcripts (last 2-3 quarters)
  - Press releases
  - Product documentation

- **For Private Companies:**
  - Company website and blog
  - Press releases and media coverage
  - LinkedIn for management bios
  - Crunchbase or PitchBook for funding history

### Secondary Sources (Industry/Competitive)
- Competitor websites and SEC filings
- Industry research reports (Gartner, Forrester, IDC, etc.)
- News articles and trade publications
- Market research reports
- LinkedIn profiles for key executives

### Key Information to Extract

- Company founding date, headquarters, employee count
- Revenue size and growth trajectory (if available)
- Product portfolio and pricing
- Customer segments and case studies
- Management backgrounds and track records
- Competitive landscape and market share
- Industry trends and growth drivers
- Regulatory considerations
- High-level financial metrics (from 10-K prose, not detailed extraction)

---

## Step-by-Step Research Workflow

### Step 1: Initial Data Collection

1. **Start with company website**
   - Read About/Company pages
   - Review product pages
   - Identify customer case studies
   - Note key metrics mentioned (employees, customers, etc.)

2. **Gather SEC filings (if public)**
   - Download latest 10-K from SEC EDGAR
   - Download most recent 10-Q
   - Download latest DEF 14A (proxy statement)
   - Note filing dates

3. **Read earnings materials**
   - Latest earnings transcript
   - Most recent investor presentation
   - Press releases from last 12 months

4. **Document basic facts**
   - Founding date and story
   - Headquarters location
   - Employee count
   - Products/services
   - Key customers
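
The filing-gathering step (item 2) can be scripted. This is a minimal sketch, assuming EDGAR's JSON submissions endpoint, its column-oriented `filings.recent` layout, and its archive URL pattern; confirm all three against current SEC documentation. The helper names, CIK, and sample rows are hypothetical.

```python
import json
import urllib.request

# Assumption: EDGAR URL patterns; verify against current SEC documentation.
SUBMISSIONS_URL = "https://data.sec.gov/submissions/CIK{cik:010d}.json"
ARCHIVE_URL = "https://www.sec.gov/Archives/edgar/data/{cik}/{accession}/{doc}"


def fetch_recent_filings(cik, user_agent):
    """Hypothetical helper: download one company's recent-filings table."""
    request = urllib.request.Request(
        SUBMISSIONS_URL.format(cik=cik), headers={"User-Agent": user_agent}
    )
    with urllib.request.urlopen(request, timeout=30) as response:
        return json.load(response)["filings"]["recent"]


def latest_filings(cik, recent, forms=("10-K", "10-Q", "DEF 14A")):
    """Hypothetical helper: newest filing date and URL for each requested form."""
    latest = {}
    rows = zip(recent["form"], recent["filingDate"],
               recent["accessionNumber"], recent["primaryDocument"])
    for form, filed, accession, doc in rows:
        # ISO dates (YYYY-MM-DD) compare correctly as strings.
        if form in forms and (form not in latest or filed > latest[form]["filed"]):
            url = ARCHIVE_URL.format(
                cik=cik, accession=accession.replace("-", ""), doc=doc
            )
            latest[form] = {"filed": filed, "url": url}
    return latest


# Hypothetical rows standing in for a fetch_recent_filings() result.
sample = {
    "form": ["10-Q", "10-Q", "10-K", "8-K"],
    "filingDate": ["2024-10-24", "2024-07-24", "2024-01-29", "2024-10-23"],
    "accessionNumber": ["0000000001-24-000004", "0000000001-24-000002",
                        "0000000001-24-000001", "0000000001-24-000003"],
    "primaryDocument": ["q3.htm", "q2.htm", "annual.htm", "event.htm"],
}
found = latest_filings(1, sample)
for form, info in found.items():
    print(form, info["filed"], info["url"])
```

The exact-match filter skips amendments such as `10-K/A`; add them to `forms` if they matter. The SEC asks automated clients to identify themselves, so put contact details in `user_agent`.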

### Step 2: Business Model Analysis

1. **Map revenue streams**
   - What does the company sell?
   - How is it priced? (subscription, transaction, license, etc.)
   - Who pays?
   - What are typical deal sizes?

2. **Understand customer segments**
   - Enterprise vs. SMB vs. consumer
   - Industries served
   - Geographic distribution
   - Customer concentration (revenue share of the top 10 customers, where disclosed)

3. **Document go-to-market**
   - Direct sales vs. channel partners
   - Sales cycle length
   - Customer acquisition strategy
   - Distribution model

4. **Identify unit economics**
   - Lifetime value to customer acquisition cost ratio (LTV/CAC), if available
   - Gross margins
   - Net revenue retention
   - CAC payback period
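
Companies define these metrics differently, so state the formula used. Below is a minimal sketch of common textbook definitions, assuming a subscription model, constant churn, and no discounting. All function names and figures are hypothetical.

```python
def ltv(annual_revenue_per_customer, gross_margin, annual_churn):
    """Assumption: expected customer lifetime is 1 / annual_churn years."""
    return annual_revenue_per_customer * gross_margin / annual_churn


def cac_payback_months(cac, annual_revenue_per_customer, gross_margin):
    """Months of gross profit needed to recover the acquisition cost."""
    return cac / (annual_revenue_per_customer * gross_margin / 12)


def net_revenue_retention(starting, expansion, contraction, churned):
    """Revenue kept from the starting cohort; new customers are excluded."""
    return (starting + expansion - contraction - churned) / starting


def top_n_share(customer_revenues, total_revenue, n=10):
    """Share of total revenue from the n largest customers."""
    return sum(sorted(customer_revenues, reverse=True)[:n]) / total_revenue


# Hypothetical inputs for illustration only.
cac = 80_000
ltv_to_cac = ltv(50_000, 0.80, 0.10) / cac
payback = cac_payback_months(cac, 50_000, 0.80)
nrr = net_revenue_retention(100, 20, 3, 7)

print(f"LTV/CAC: {ltv_to_cac:.1f}x")        # LTV/CAC: 5.0x
print(f"Payback: {payback:.0f} months")     # Payback: 24 months
print(f"NRR: {nrr:.0%}")                    # NRR: 110%
```

When the company reports its own version of a metric, cite that figure and its definition rather than replacing it with a recomputed one.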

### Step 3: Management Research

**Cover 3-4 key executives:**

1. **Identify key leaders**
   - CEO (always required)
   - CFO (always required)
   - COO, CTO, or other C-suite (2 additional)

2. **Research each executive**
   - Find LinkedIn profile
   - Review DEF 14A for background
   - Search for press interviews
   - Note tenure at company

3. **Write 300-400 word bio including:**
   - Current role and responsibilities
   - Prior roles and companies (last 2-3 positions)
   - Key accomplishments and track record
   - Education and credentials
   - Years of experience in industry
   - Time at current company

4. **Assess governance**
   - Board composition and independence
   - Key board members and their backgrounds
   - Insider ownership percentage
   - Executive compensation structure
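
Two of the governance items reduce to ratios. This sketch assumes the SEC beneficial-ownership convention used in proxy tables, where shares a holder can acquire within 60 days are added to both the numerator and the denominator. Field names and share counts are hypothetical.

```python
def insider_ownership(holders, shares_outstanding):
    """Group ownership; assumes no shares are counted under two holders."""
    held = sum(h["held"] for h in holders)
    acquirable = sum(h["acquirable_60d"] for h in holders)
    # Acquirable shares are treated as outstanding for this group's percentage.
    return (held + acquirable) / (shares_outstanding + acquirable)


def board_independence(is_independent):
    """Fraction of directors flagged as independent."""
    return sum(is_independent) / len(is_independent)


# Hypothetical proxy data for illustration only.
insiders = [
    {"name": "CEO", "held": 4_000_000, "acquirable_60d": 1_000_000},
    {"name": "CFO", "held": 500_000, "acquirable_60d": 500_000},
    {"name": "Director", "held": 500_000, "acquirable_60d": 500_000},
]
ownership = insider_ownership(insiders, shares_outstanding=98_000_000)
independence = board_independence([True] * 7 + [False] * 2)

print(f"Insider ownership: {ownership:.1%}")      # Insider ownership: 7.0%
print(f"Board independence: {independence:.0%}")  # Board independence: 78%
```

If the DEF 14A gives a total for directors and officers as a group, prefer it, since summing individual rows can double-count jointly held shares.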

### Step 4: Competitive Intelligence

1. **Identify 5-10 competitors**
   - Direct competitors (same products/markets)
   - Indirect competitors (substitute solutions)
   - Emerging competitors (disruptors)
   - Check the 10-K for any competitors the company names itself

2. **Research each competitor**
   - Visit competitor website
   - Review their SEC filings (if public)
   - Note key products and positioning
   - Identify differentiators
   - Estimate market share (if data available)

3. **Create competitive framework**
   - Map on key dimensions (price, features, scale, etc.)
   - Identify company's competitive advantages
   - Note competitive vulnerabilities
   - Assess switching costs and network effects

4. **Document competitive insights**
   - Who are the market leaders?
   - Where does this company rank?
   - What are its unique differentiators?
   - What are its main competitive threats?
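
One way to make the share estimate, ranking, and dimension mapping repeatable is sketched below. It assumes revenue figures that cover the same market and period, plus subjective 1-5 analyst scores where higher is better. Company names, revenues, and scores are hypothetical.

```python
def market_shares(revenues, market_size):
    """Revenue share per company; the unlisted remainder goes to 'Other'."""
    shares = {name: rev / market_size for name, rev in revenues.items()}
    shares["Other"] = 1 - sum(shares.values())
    return shares


def rank(revenues, company):
    """1-based position by revenue among the listed companies."""
    return sorted(revenues, key=revenues.get, reverse=True).index(company) + 1


def gaps_vs_best_peer(scores, company):
    """Positive gap suggests an advantage, negative a vulnerability."""
    peers = [s for name, s in scores.items() if name != company]
    return {
        dim: value - max(peer[dim] for peer in peers)
        for dim, value in scores[company].items()
    }


# Hypothetical data: revenue in $M, scores on an assumed 1-5 scale.
revenues = {"Subject Co": 300, "Rival A": 500, "Rival B": 150}
scores = {
    "Subject Co": {"price": 4, "features": 5, "scale": 2},
    "Rival A": {"price": 3, "features": 4, "scale": 5},
    "Rival B": {"price": 5, "features": 2, "scale": 1},
}
shares = market_shares(revenues, market_size=1_000)
position = rank(revenues, "Subject Co")
gaps = gaps_vs_best_peer(scores, "Subject Co")

print(position)  # 2
print(gaps)      # {'price': -1, 'features': 1, 'scale': -3}
```

The scores only organize judgment, so back each one with cited evidence in the write-up.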

### Step 5: Industry Analysis

1. **Define the industry**
   - Industry classification (NAICS/SIC)
   - Scope and boundaries
   - Related/adjacent industries

2. **Size the market**
   - Total addressable market (TAM)
   - Serviceable addressable market (SAM)
   - Serviceable obtainable market (SOM)
   - Current penetration rate

3. **Research growth drivers**
   - Historical market growth rate
   - Projected growth rate (next 3-5 years)
   - Key trends accelerating/decelerating growth
   - Technology changes impacting industry

4. **Understand industry structure**
   - Fragmented vs. consolidated
   - Barriers to entry
   - Supplier/buyer power
   - Threat of substitutes
   - Regulatory environment
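
The sizing, growth, and structure items above can be sketched as follows. The sketch assumes a bottom-up TAM (potential accounts times annual spend), defines penetration as company revenue over SAM, and uses compound annual growth rate (CAGR) and the Herfindahl-Hirschman Index (HHI) as illustrative measures of growth and concentration. All inputs are hypothetical.

```python
def size_market(accounts, annual_spend, serviceable_share, obtainable_share):
    """Return (TAM, SAM, SOM); each layer is a fraction of the previous one."""
    tam = accounts * annual_spend
    sam = tam * serviceable_share   # reachable with current products and regions
    som = sam * obtainable_share    # realistically winnable given competition
    return tam, sam, som


def cagr(start_value, end_value, years):
    """Constant annual growth rate linking start_value to end_value."""
    return (end_value / start_value) ** (1 / years) - 1


def hhi(shares_in_percent):
    """Sum of squared shares: near 0 is fragmented, 10,000 is a monopoly."""
    return sum(share ** 2 for share in shares_in_percent)


# Hypothetical inputs for illustration only.
tam, sam, som = size_market(200_000, 25_000, 0.40, 0.15)
penetration = 100_000_000 / sam  # assumption: company revenue / SAM
growth = cagr(1_000, 1_331, 3)
concentration = hhi([40, 30, 20, 10])

print(f"TAM ${tam / 1e9:.1f}B, SAM ${sam / 1e9:.1f}B, SOM ${som / 1e9:.1f}B")
# TAM $5.0B, SAM $2.0B, SOM $0.3B
print(f"Penetration {penetration:.0%}, CAGR {growth:.0%}, HHI {concentration}")
# Penetration 5%, CAGR 10%, HHI 3000
```

Cross-check a bottom-up TAM against a top-down figure from an industry report, and explain any large gap in the methodology.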

### Step 6: Risk Assessment

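Identify 8-12 risks across four categories and write 50-100 words on each. The category ranges below sum to 11-16 risks, so a total of 11-12 satisfies both the overall and per-category targets.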

**Company-Specific Risks (4-6 risks):**
- Execution risk (can management deliver?)
- Customer concentration (top customers)
- Key person dependency
- Product/technology obsolescence
- Geographic concentration
- Integration risk (if recent M&A)

**Industry/Market Risks (3-4 risks):**
- Competitive intensity
- Regulatory changes
- Technology disruption
- Market saturation

**Financial Risks (2-3 risks):**
- Profitability timeline
- Funding requirements
- Debt levels and covenants
- Cash burn rate (if unprofitable)

**Macroeconomic Risks (2-3 risks):**
- Economic sensitivity (cyclical vs. defensive)
- Interest rate sensitivity
- Foreign exchange exposure
- Geopolitical factors

**For each risk:**
- Describe the risk clearly
- Quantify impact if possible
- Note likelihood/severity
- Identify mitigating factors
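
To combine likelihood and severity into one ordering, a simple option is probability-weighted impact. This is a minimal sketch, assuming each risk can be given an analyst-estimated probability and a revenue impact in $M. The `Risk` fields and all values are hypothetical.

```python
from dataclasses import dataclass


@dataclass
class Risk:
    """Hypothetical record mirroring the per-risk checklist."""
    name: str
    category: str
    probability: float  # assumption: analyst estimate between 0 and 1
    impact_musd: float  # assumption: revenue at risk in $M if it occurs
    mitigant: str

    @property
    def expected_impact(self):
        return self.probability * self.impact_musd


risks = [
    Risk("Key person departure", "Company", 0.10, 100, "Succession plan"),
    Risk("Loss of top customer", "Company", 0.20, 150, "Multi-year contract"),
    Risk("FX headwind", "Macro", 0.50, 40, "Hedging program"),
]

# Largest probability-weighted impact first.
ranked = sorted(risks, key=lambda r: r.expected_impact, reverse=True)
for risk in ranked:
    print(f"{risk.name}: ${risk.expected_impact:.0f}M ({risk.mitigant})")
```

Expected impact can bury low-probability, high-severity risks, so report likelihood and severity separately as well.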

### Step 7: Synthesis and Writing

**Write the document following this structure:**

1. **Company Overview** (800-1,200 words)
   - What does the company do? (plain English)
   - How does it make money? (business model)
   - Where does it operate? (geographic presence)
   - How large is it? (revenue, employees, customers)
   - Key metrics and scale indicators

2. **Company History** (800-1,200 words)
   - Founding story (who, when, why, where)
   - Timeline of major milestones
   - Strategic pivots or transformations
   - Key acquisitions
   - Recent developments (last 1-2 years)

3. **Management Team** (1,000-1,400 words)
   - 300-400 word bio for each of 3-4 executives
   - Board composition and governance
   - Insider ownership
   - Management track record assessment

4. **Products & Services** (700-1,000 words)
   - Detailed product portfolio
   - Key features and capabilities
   - Product differentiation
   - Target customers and use cases
   - Pricing models and typical deal sizes

5. **Customers & Go-to-Market** (500-700 words)
   - Customer segments and profiles
   - Distribution channels
   - Sales strategy and cycle
   - Key partnerships
   - Customer case studies

6. **Industry Overview** (800-1,200 words)
   - Industry definition and scope
   - Market size and structure
   - Growth rates (historical and projected)
   - Key trends and drivers
   - Regulatory environment
   - Industry dynamics

7. **Competitive Landscape** (700-1,000 words)
   - Analysis of 5-10 key competitors
   - Market positioning framework
   - Company's competitive advantages
   - Competitive vulnerabilities
   - Market share analysis

8. **Market Opportunity** (500-700 words)
   - TAM sizing and methodology
   - Market growth projections
   - Company's serviceable market
   - Market share opportunity
   - Penetration strategy

9. **Risk Assessment** (600-900 words)
   - Company-specific risks (4-6)
   - Industry/market risks (3-4)
   - Financial risks (2-3)
   - Macroeconomic risks (2-3)
   - Each risk: 50-100 word description
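
The section ranges interact with the 6,000-8,000 word document target, so plan the budget before drafting. The arithmetic below is a rough check, assuming only the nine sections count toward the total; the symbols $W_{\min}$ and $W_{\max}$ are introduced here for illustration.

$$
W_{\min} = 800 + 800 + 1000 + 700 + 500 + 800 + 700 + 500 + 600 = 6400
$$

$$
W_{\max} = 1200 + 1200 + 1400 + 1000 + 700 + 1200 + 1000 + 700 + 900 = 9300
$$

$$
[W_{\min}, W_{\max}] \cap [6000, 8000] = [6400, 8000]
$$

Writing every section to its maximum overshoots the cap by 1,300 words. The same squeeze applies within sections: four bios at 300 words use 1,200 of the 1,400 management words, leaving at most 200 for governance, and 12 risks in 900 words average at most 75 words each.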

**Data Sources Section**
- List all sources used
- Include dates and URLs
- Organize by source type
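
Logging sources while researching makes this section mechanical to produce. Here is a minimal sketch, assuming each source is recorded with a type, title, ISO date, and URL. The field names, line format, and entries are hypothetical placeholders.

```python
from collections import defaultdict


def format_sources(sources):
    """Group sources by type and list the newest first within each group."""
    grouped = defaultdict(list)
    for source in sources:
        grouped[source["type"]].append(source)

    lines = []
    for source_type, entries in grouped.items():
        lines.append(f"{source_type}:")
        # ISO dates sort chronologically as strings.
        for entry in sorted(entries, key=lambda e: e["date"], reverse=True):
            lines.append(f"- {entry['title']} ({entry['date']}) {entry['url']}")
    return "\n".join(lines)


# Hypothetical entries; the URLs are placeholders.
sources = [
    {"type": "SEC Filings", "title": "10-K", "date": "2024-01-29",
     "url": "https://example.com/10k"},
    {"type": "Company IR", "title": "Investor presentation", "date": "2024-10-23",
     "url": "https://example.com/deck"},
    {"type": "SEC Filings", "title": "10-Q", "date": "2024-10-24",
     "url": "https://example.com/10q"},
]
section = format_sources(sources)
print(section)
```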

---

## Quality Standards

### Content Depth
- Each section must meet its minimum word count
- Analysis should be substantive, not just descriptive
- Use specific examples and quantitative data
- Cite sources throughout
- Maintain objectivity and balance

### Management Bios
- 300-400 words per executive for 3-4 key executives
- Must include: current role, prior experience, key accomplishments, education
- Provide enough detail to assess track record and capabilities

### Competitive Analysis
- Must analyze 5-10 specific competitors
- Include both direct and indirect competitors
- Assess relative positioning on key dimensions
- Identify company's competitive advantages and vulnerabilities
- Use specific data and examples

### Risk Assessment
- Must identify 8-12 distinct risks covering all four categories
- Each risk needs a 50-100 word description
- Quantify impact where possible
- Note mitigating factors
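
The countable parts of this standard can be checked automatically. This sketch takes the ranges from Step 6 and assumes risks are held as a mapping from category to description strings, with words split on whitespace. The function name and category keys are hypothetical.

```python
CATEGORY_RANGES = {  # per-category counts from Step 6; keys are hypothetical
    "company": (4, 6),
    "industry": (3, 4),
    "financial": (2, 3),
    "macro": (2, 3),
}


def check_risks(risks):
    """Return a list of problems; an empty list means all counts pass."""
    problems = []
    total = sum(len(items) for items in risks.values())
    if not 8 <= total <= 12:
        problems.append(f"total risks: {total} (target 8-12)")
    for category, (low, high) in CATEGORY_RANGES.items():
        items = risks.get(category, [])
        if not low <= len(items) <= high:
            problems.append(f"{category}: {len(items)} risks (target {low}-{high})")
        for number, text in enumerate(items, start=1):
            words = len(text.split())
            if not 50 <= words <= 100:
                problems.append(f"{category} #{number}: {words} words (target 50-100)")
    return problems


filler = "word " * 60  # hypothetical stand-in for a 60-word description
draft = {"company": [filler] * 4, "industry": [filler] * 3,
         "financial": [filler] * 2, "macro": [filler] * 2}
print(check_risks(draft))  # []
```

The check covers counts only; whether risks are distinct and mitigants are credible still needs a read-through.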

### Writing Quality
- Professional, analytical tone
- Lead with key insights
- Use concrete examples and data
- Avoid generic statements
- Proper citations throughout

---

## Output Format

```
COMPANY RESEARCH REPORT: [Company Name]
Date: [Date]
Analyst: [Your name if applicable]

TABLE OF CONTENTS
1. Company Overview
2. Company History
3. Management Team
4. Products & Services
5. Customers & Go-to-Market
6. Industry Overview
7. Competitive Landscape
8. Market Opportunity (TAM)
9. Risk Assessment

======================================

1. COMPANY OVERVIEW (800-1,200 words)

[Content]

2. COMPANY HISTORY (800-1,200 words)

[Content]

3. MANAGEMENT TEAM (1,000-1,400 words)

[Name], [Title]
[300-400 word bio]

[Repeat for 3-4 key executives]

[Governance section]

4. PRODUCTS & SERVICES (700-1,000 words)

[Content]

5. CUSTOMERS & GO-TO-MARKET (500-700 words)

[Content]

6. INDUSTRY OVERVIEW (800-1,200 words)

[Content]

7. COMPETITIVE LANDSCAPE (700-1,000 words)

[Content]

8. MARKET OPPORTUNITY (500-700 words)

[Content]

9. RISK ASSESSMENT (600-900 words)

Company-Specific Risks:
[4-6 risks with descriptions]

Industry/Market Risks:
[3-4 risks with descriptions]

Financial Risks:
[2-3 risks with descriptions]

Macroeconomic Risks:
[2-3 risks with descriptions]

======================================

DATA SOURCES
[List all sources with dates and URLs]
```

---

## Success Criteria

A successful Task 1 deliverable should:

1. Meet the 6,000-8,000 word target (verify the word count)
2. Include all 9 required sections, each within its target word count
3. Provide substantive analysis, not just description
4. Use specific examples and quantitative data
5. Cite all sources properly
6. Enable the reader to understand:
   - What the company does and how it makes money
   - Quality and track record of management team
   - Company's competitive position
   - Market opportunity size
   - Key risks to consider
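
Criteria 1 and 2 can be verified with a short script. This is a minimal sketch, assuming the report keeps the uppercase numbered headings from the Output Format template (optionally prefixed with `#`) and that only the nine section bodies count toward the total. The function names are hypothetical.

```python
import re

TARGETS = {  # section ranges from the Output Format template
    "COMPANY OVERVIEW": (800, 1200),
    "COMPANY HISTORY": (800, 1200),
    "MANAGEMENT TEAM": (1000, 1400),
    "PRODUCTS & SERVICES": (700, 1000),
    "CUSTOMERS & GO-TO-MARKET": (500, 700),
    "INDUSTRY OVERVIEW": (800, 1200),
    "COMPETITIVE LANDSCAPE": (700, 1000),
    "MARKET OPPORTUNITY": (500, 700),
    "RISK ASSESSMENT": (600, 900),
}
# Case-sensitive, so mixed-case table-of-contents entries are not matched.
HEADING = re.compile(
    r"^#* *\d\. (" + "|".join(map(re.escape, TARGETS)) + r")\b.*$", re.MULTILINE
)


def count_words(text):
    """Count whitespace-separated tokens, skipping rules such as '====='."""
    return sum(any(ch.isalnum() for ch in token) for token in text.split())


def section_word_counts(report):
    """Words between each heading and the next, stopping at DATA SOURCES."""
    body = re.split(r"^#* *DATA SOURCES", report, flags=re.MULTILINE)[0]
    matches = list(HEADING.finditer(body))
    ends = [m.start() for m in matches[1:]] + [len(body)]
    return {m.group(1): count_words(body[m.end():end])
            for m, end in zip(matches, ends)}


def check_report(report):
    """Return a list of problems; an empty list means all counts pass."""
    counts = section_word_counts(report)
    problems = []
    for title, (low, high) in TARGETS.items():
        if title not in counts:
            problems.append(f"missing section: {title}")
        elif not low <= counts[title] <= high:
            problems.append(f"{title}: {counts[title]} words (target {low}-{high})")
    total = sum(counts.values())
    if not 6000 <= total <= 8000:
        problems.append(f"total: {total} words (target 6000-8000)")
    return problems


# Hypothetical draft with every section at its minimum length.
demo = "\n\n".join(
    f"{number}. {title}\n\n" + "word " * low
    for number, (title, (low, high)) in enumerate(TARGETS.items(), start=1)
)
print(check_report(demo))  # []
```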

---

## File Naming Convention

Save the output under this name, with the date in YYYY-MM-DD format:

`[Company]_Research_Document_[Date].md`

Example: `Tesla_Research_Document_2024-10-27.md`
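
The convention does not say how to handle spaces or punctuation in company names. A minimal sketch follows, assuming such characters collapse to a single underscore and the date defaults to today; the function name is hypothetical.

```python
import re
from datetime import date


def research_filename(company, on=None):
    """Build [Company]_Research_Document_[Date].md with an ISO date."""
    on = on or date.today()
    # Assumption: runs of non-alphanumeric characters become one underscore.
    safe_name = re.sub(r"[^A-Za-z0-9]+", "_", company).strip("_")
    return f"{safe_name}_Research_Document_{on.isoformat()}.md"


print(research_filename("Tesla", date(2024, 10, 27)))
# Tesla_Research_Document_2024-10-27.md
```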

---

## Next Steps

After completing Task 1, the research document will be used:

- As standalone company analysis
- As input for Task 2 (Financial Modeling) - provides business context for projections
- As input for Task 4 (Chart Generation) - provides data for company/competitive charts
- As foundation for Task 5 (Report Assembly) - Company 101 sections copied verbatim
