# Task 2: Financial Modeling - Detailed Workflow

This document provides step-by-step instructions for executing Task 2 (Financial Modeling) of the initiating-coverage skill.

## Task Overview

**Purpose**: Extract historical financials and build a comprehensive Excel financial model with projections and scenarios.

**Prerequisites**: ⚠️ Verify before starting
- **Required**: Access to company financial data
  - For public companies: Latest 10-K and recent 10-Qs from SEC EDGAR
  - For private companies: Financial statements or estimates from available sources
  - OR: Pre-extracted historical financials provided by user
- **Optional**: Company research (Task 1) for business context

**Output**: Excel Financial Model (.xlsx) with 6 essential tabs:
1. Revenue Model
2. Income Statement
3. Cash Flow Statement
4. Balance Sheet
5. Scenarios
6. DCF Inputs

---

## Input Verification

**BEFORE STARTING - CHECK:**

**Option A: Extract financials directly (most common)**
- [ ] Have access to 10-K filings (public company)?
- [ ] OR have access to financial statements (private company)?
- [ ] Ready to create Excel file for historical extraction?

**Option B: User has pre-extracted financials**
- [ ] Historical financials file provided? (.xlsx or other format)
- [ ] Contains 3-5 years of income statement, cash flow, balance sheet?
- [ ] Data is clean and ready to use?

**Optional Context:**
- [ ] Company research (Task 1) complete for business understanding?

**IF VERIFICATION FAILS**: Stop and obtain access to financial statements (10-K or equivalent) before proceeding.

---

## Model Structure and Formatting

### Color Coding (Industry Standard)
- **Blue text**: Hardcoded inputs (user can change)
- **Black text**: Formulas and calculations
- **Green text**: Links to other sheets
- **Red text**: Errors or flags (should be resolved)
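
If the workbook is generated by script, the color convention can be applied mechanically from each cell's raw content. A minimal sketch, assuming the helper name `font_color`, the hex shades, and the list of error strings (all illustrative choices):

```python
# Assumed hex shades for the blue/black/green/red convention.
FONT_COLORS = {"input": "0000FF", "formula": "000000", "link": "008000", "flag": "FF0000"}
# Assumed (non-exhaustive) list of Excel error values to flag.
ERROR_VALUES = ("#REF!", "#DIV/0!", "#VALUE!", "#NAME?", "#N/A")


def font_color(value, flagged=False):
    """Hypothetical helper: return the hex font color for a cell's raw content."""
    is_text = isinstance(value, str)
    if flagged or (is_text and any(err in value for err in ERROR_VALUES)):
        return FONT_COLORS["flag"]
    if is_text and value.startswith("="):
        # Cross-sheet references are written as Sheet!Cell.
        return FONT_COLORS["link"] if "!" in value else FONT_COLORS["formula"]
    if isinstance(value, (int, float)):
        return FONT_COLORS["input"]
    return FONT_COLORS["formula"]  # plain labels stay black
```

A formula that reaches another sheet only through a named range contains no `!`, so this rule would color it black.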

### Formatting Standards
- Professional borders and shading
- Clear section headers
- Grouped rows for collapsibility
- Named ranges for key inputs/outputs
- No hardcoded numbers in formulas (except constants like 12 months)
- Clear units ($ thousands, $ millions, etc.)

### Formula Best Practices
- All numbers should flow from assumptions
- Change an assumption → entire model updates
- No circular references
- Use named ranges for key cells
- Keep formulas simple and auditable
- Add comments for complex calculations
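
A frequent source of circular references is interest calculated on the average cash or debt balance, because closing cash then depends on interest and interest depends on closing cash. One way around it is to charge interest on the opening balance. A minimal sketch, assuming the hypothetical helper `roll_cash`, made-up figures, and no tax on the interest:

```python
def roll_cash(opening_cash, pre_interest_flows, yield_on_cash):
    """Hypothetical helper: closing cash per year, with interest on the opening balance."""
    cash = opening_cash
    closing = []
    for flow in pre_interest_flows:
        # Uses only last year's closing cash, so nothing refers back to itself.
        interest_income = cash * yield_on_cash  # assumption: tax on interest ignored
        cash = cash + flow + interest_income
        closing.append(cash)
    return closing


# Illustrative inputs ($M), not company data.
closing_cash = roll_cash(100.0, [20.0, 30.0], 0.05)
```

The trade-off is some precision: interest is understated when balances grow during the year and overstated when they shrink.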

---

## Step-by-Step Modeling Workflow

### Step 1: Extract Historical Financials

**If historical financials are already extracted, skip to Step 2.**

**For Public Companies:**

1. **Download 10-K Filing**
   - Go to SEC EDGAR (https://www.sec.gov/edgar/searchedgar/companysearch.html)
   - Search for company name or ticker
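   - Download the latest 10-K (annual report), plus prior-year 10-Ks as needed (one filing typically covers three years of income statement and cash flow but only two balance sheets)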
   - Navigate to Item 8: Financial Statements and Supplementary Data

2. **Create Historical Financials Excel File**
   - File name: `[Company]_Historical_Financials_[Date].xlsx`
   - This file will be the foundation for the model

3. **Extract Income Statement (3-5 years)**
   - Create Sheet 1: "Historical Income Statement"
   - Extract ALL line items for 3-5 years:
     - Revenue (total and by segment if disclosed)
     - Cost of revenue / COGS
     - Gross profit
     - Operating expenses (R&D, Sales & Marketing, G&A broken out)
     - EBITDA (calculate if not disclosed: EBIT + D&A)
     - EBIT / Operating income
     - Interest expense/income
     - Other income/expense
     - Pre-tax income
     - Income tax and tax rate
     - Net income
     - EPS (basic and diluted)
     - Shares outstanding (basic and diluted)

4. **Extract Cash Flow Statement (3-5 years)**
   - Create Sheet 2: "Historical Cash Flow"
   - Extract ALL line items:
     - Operating activities (starting from net income)
     - Depreciation & amortization
     - Stock-based compensation
     - Changes in working capital (receivables, inventory, payables)
     - Cash from operations
     - Investing activities (CapEx, acquisitions)
     - Financing activities (debt issuance/repayment, equity, dividends)
     - Net change in cash
     - Beginning and ending cash

5. **Extract Balance Sheet (3-5 years)**
   - Create Sheet 3: "Historical Balance Sheet"
   - Extract ALL line items:
     - Current assets (cash, receivables, inventory, other)
     - Non-current assets (PP&E, intangibles, goodwill)
     - Total assets
     - Current liabilities (payables, accrued expenses, current debt)
     - Non-current liabilities (long-term debt, deferred taxes)
     - Total liabilities
     - Shareholders' equity (common stock, retained earnings)
     - Total liabilities + equity

6. **Calculate Historical Metrics**
   - Create Sheet 4: "Historical Metrics"
   - Calculate from statements:
     - Revenue growth % (YoY)
     - Gross margin %
     - EBITDA margin %
     - Operating margin %
     - Net margin %
     - Free cash flow (CFO - CapEx)
     - FCF margin %
     - ROIC (approximate: NOPAT / Invested Capital)
     - Debt/Equity ratio
     - Current ratio (Current Assets / Current Liabilities)

7. **Document Sources and Notes**
   - Create Sheet 5: "Notes"
   - Document:
     - 10-K filing date and fiscal year end
     - Any one-time items or adjustments noted
     - Non-GAAP vs GAAP differences
     - Segment breakdown (if revenue split by product/geography)
     - Data quality notes and limitations
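
The "Historical Metrics" calculations can be sketched as follows. The field names and figures are hypothetical, CapEx is entered as a positive number, and invested capital is assumed to be debt + equity - cash (one of several common definitions):

```python
def historical_metrics(y, prior_revenue):
    """Hypothetical helper: one year of metrics from extracted line items."""
    revenue = y["revenue"]
    fcf = y["cfo"] - y["capex"]  # assumption: CapEx stored as a positive outflow
    tax_rate = y["income_tax"] / y["pretax_income"]  # effective tax rate
    nopat = y["ebit"] * (1 - tax_rate)
    invested_capital = y["debt"] + y["equity"] - y["cash"]  # assumed definition
    return {
        "revenue_growth": revenue / prior_revenue - 1,
        "gross_margin": y["gross_profit"] / revenue,
        "ebitda_margin": (y["ebit"] + y["da"]) / revenue,
        "operating_margin": y["ebit"] / revenue,
        "net_margin": y["net_income"] / revenue,
        "fcf": fcf,
        "fcf_margin": fcf / revenue,
        "roic": nopat / invested_capital,
        "debt_to_equity": y["debt"] / y["equity"],
        "current_ratio": y["current_assets"] / y["current_liabilities"],
    }


# Illustrative year ($M), not company data.
year = {
    "revenue": 1000, "gross_profit": 600, "ebit": 200, "da": 50,
    "pretax_income": 180, "income_tax": 45, "net_income": 135,
    "cfo": 220, "capex": 70, "debt": 300, "equity": 600, "cash": 150,
    "current_assets": 500, "current_liabilities": 250,
}
metrics = historical_metrics(year, prior_revenue=800)
```

Whichever invested-capital definition is used, record it on the "Notes" sheet and keep it the same across years.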

**For Private Companies:**

1. **Gather Available Data**
   - Financial statements (if available)
   - Press releases with revenue figures
   - Funding announcements
   - Industry estimates or comparable company data

2. **Create Simplified Historical File**
   - Estimated revenue (if available)
   - Estimated margins (from comparables if needed)
   - Key ratios and metrics
   - Document all assumptions and sources

**Verification:**
- [ ] All 3 financial statements extracted (3-5 years)
- [ ] Numbers reconcile across statements (net income ties to the cash flow statement; ending cash ties to the balance sheet)
- [ ] Key metrics calculated correctly
- [ ] Excel file saved and can be opened
- [ ] Data sources documented (10-K dates, page numbers)
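
The cross-statement reconciliation can be automated. A minimal sketch, assuming hypothetical field names, made-up figures, and a 0.5 rounding tolerance for statements reported in $ millions:

```python
def reconcile(income, cash_flow, balance, tol=0.5):
    """Hypothetical helper: return the names of the ties that fail for one year."""
    ties = {
        "net income": (income["net_income"], cash_flow["net_income"]),
        "cash roll": (
            cash_flow["beginning_cash"] + cash_flow["net_change"],
            cash_flow["ending_cash"],
        ),
        "ending cash": (cash_flow["ending_cash"], balance["cash"]),
    }
    # tol is an assumed allowance for rounding in the filing.
    return [name for name, (a, b) in ties.items() if abs(a - b) > tol]


# Illustrative year ($M) with a deliberate mismatch in balance sheet cash.
failed = reconcile(
    {"net_income": 135},
    {"net_income": 135, "beginning_cash": 120, "net_change": 30, "ending_cash": 150},
    {"cash": 140},
)
```

A failed cash tie is not always an extraction error: under US GAAP the cash flow statement total includes restricted cash, which may sit in a different balance sheet line.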

**Foundation for projection model is now complete. Proceed to Step 2.**
   - Capital expenditures
   - Working capital items
   - Debt and interest expense
   - Share count (basic and diluted)

3. **Organize historical data for entry**
   - Prepare 3-5 years of actuals
   - Will be entered directly into Income Statement, Cash Flow Statement, and Balance Sheet tabs
   - Historical years in columns, projected years following

4. **Calculate historical trends**
   - Revenue CAGR
   - Margin progression
   - OpEx leverage
   - Working capital patterns
   - CapEx as % of revenue
   - These trends will inform projection assumptions
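
The revenue CAGR and working capital trends can be sketched as below. The helper names and figures are hypothetical; the day counts assume year-end balances and a 365-day year:

```python
def cagr(series):
    """Compound annual growth rate: N annual values span N - 1 periods."""
    periods = len(series) - 1
    return (series[-1] / series[0]) ** (1 / periods) - 1


def days_outstanding(balance, annual_flow):
    """Days of annual_flow held in a balance (assumes a 365-day year)."""
    return balance / annual_flow * 365


# Illustrative 2021A-2024A revenue and 2024A balances ($M), not company data.
revenue = [100.0, 110.0, 121.0, 133.1]
cogs_2024 = 73.0
revenue_cagr = cagr(revenue)
dso = days_outstanding(14.0, revenue[-1])  # receivables against revenue
dio = days_outstanding(12.0, cogs_2024)    # inventory against COGS
dpo = days_outstanding(8.0, cogs_2024)     # payables against COGS
capex_pct = 6.655 / revenue[-1]            # CapEx as % of revenue
```

Dividing by the number of values instead of the number of periods understates the CAGR.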

**Note**: Assumptions will be documented directly in each tab as blue text inputs, not in a separate tab.

### Step 2: Model Revenue

**CRITICAL: This is the most important and detailed part of the model.**

#### A. Revenue by Product/Category (20-30 rows)

Create a detailed table:
```
                        2021A   2022A   2023A   2024A   2025E   2026E   2027E   2028E   2029E
Product Category A
  Sub-product A1        XX      XX      XX      XX      XX      XX      XX      XX      XX
  Sub-product A2        XX      XX      XX      XX      XX      XX      XX      XX      XX
  Sub-product A3        XX      XX      XX      XX      XX      XX      XX      XX      XX
  Category A Total      XX      XX      XX      XX      XX      XX      XX      XX      XX
  % of Total Rev        X%      X%      X%      X%      X%      X%      X%      X%      X%
  YoY Growth %          -       X%      X%      X%      X%      X%      X%      X%      X%

Product Category B
  [Similar structure]

[Continue for all product categories]

Services Revenue        XX      XX      XX      XX      XX      XX      XX      XX      XX
Other Revenue           XX      XX      XX      XX      XX      XX      XX      XX      XX

TOTAL REVENUE           XX      XX      XX      XX      XX      XX      XX      XX      XX
Total Revenue Growth %  -       X%      X%      X%      X%      X%      X%      X%      X%
```

**Key Requirements:**
- Show absolute revenue ($M) for each category
- Calculate % of total revenue for each category
- Show YoY growth % for each category
- Must have granular sub-categories (not just 3-5 top-level categories)
- Show mix shift over time
- Link all projections to Assumptions tab
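
The bottom-up logic behind this table (grow each sub-product, then derive the total, mix, and growth rows) might look like the sketch below. The sub-product bases and growth rates are made-up stand-ins for the blue inputs, and the helper names are hypothetical:

```python
def project(base, growth_rates):
    """Hypothetical helper: last actual followed by one value per growth input."""
    path = [base]
    for growth in growth_rates:
        path.append(path[-1] * (1 + growth))
    return path


def yoy(series):
    """YoY growth; one entry shorter than series because the first year has no prior."""
    return [current / prior - 1 for prior, current in zip(series, series[1:])]


# Illustrative 2024A base ($M) and 2025E-2026E growth inputs.
rows = {
    "Sub-product A1": project(100.0, [0.10, 0.10]),
    "Sub-product A2": project(100.0, [0.30, 0.20]),
}
# Total, mix, and total growth are outputs, never inputs.
total = [sum(year) for year in zip(*rows.values())]
mix = {name: [v / t for v, t in zip(values, total)] for name, values in rows.items()}
total_growth = yoy(total)
```

Because growth is set per sub-product, the mix shift toward the faster-growing line appears without a separate assumption.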

#### B. Revenue by Geography (15-20 rows)

Create a detailed table:
```
                        2021A   2022A   2023A   2024A   2025E   2026E   2027E   2028E   2029E
North America
  United States         XX      XX      XX      XX      XX      XX      XX      XX      XX
  Canada                XX      XX      XX      XX      XX      XX      XX      XX      XX
  Mexico                XX      XX      XX      XX      XX      XX      XX      XX      XX
  NA Total              XX      XX      XX      XX      XX      XX      XX      XX      XX
  % of Total            X%      X%      X%      X%      X%      X%      X%      X%      X%
  YoY Growth %          -       X%      X%      X%      X%      X%      X%      X%      X%

Europe
  UK                    XX      XX      XX      XX      XX      XX      XX      XX      XX
  Germany               XX      XX      XX      XX      XX      XX      XX      XX      XX
  France                XX      XX      XX      XX      XX      XX      XX      XX      XX
  Other Europe          XX      XX      XX      XX      XX      XX      XX      XX      XX
  Europe Total          XX      XX      XX      XX      XX      XX      XX      XX      XX
  % of Total            X%      X%      X%      X%      X%      X%      X%      X%      X%
  YoY Growth %          -       X%      X%      X%      X%      X%      X%      X%      X%

Asia-Pacific
  [Similar structure]

Rest of World
  [Similar structure]

TOTAL REVENUE           XX      XX      XX      XX      XX      XX      XX      XX      XX
```

**Verification:**
- Revenue by product total = Revenue by geography total = Total revenue
- "% of total" rows sum to 100% within each breakdown, in every year
- Growth rates calculated correctly
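
The tie-out between the product and geography views can be expressed as a per-year check. A minimal sketch, assuming the hypothetical helper `untied_years`, a small rounding tolerance, and made-up figures:

```python
def untied_years(years, by_product, by_geography, tol=0.01):
    """Hypothetical helper: years where the two revenue views do not agree."""
    product_totals = [sum(col) for col in zip(*by_product.values())]
    geography_totals = [sum(col) for col in zip(*by_geography.values())]
    return [
        year
        for year, p, g in zip(years, product_totals, geography_totals)
        if abs(p - g) > tol  # tol is an assumed rounding allowance
    ]


# Illustrative data ($M) with a deliberate break in 2026E.
breaks = untied_years(
    ["2025E", "2026E"],
    {"Category A": [150.0, 170.0], "Category B": [90.0, 107.0]},
    {"North America": [160.0, 180.0], "Europe": [80.0, 90.0]},
)
```

One way to keep the views tied by construction is to forecast geography as a share of the product-level total rather than with independent growth rates.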

#### C. Revenue by Channel (if applicable)

```
                        2021A   2022A   2023A   2024A   2025E   2026E   2027E   2028E   2029E
Direct Sales            XX      XX      XX      XX      XX      XX      XX      XX      XX
E-commerce/Online       XX      XX      XX      XX      XX      XX      XX      XX      XX
Wholesale/Partner       XX      XX      XX      XX      XX      XX      XX      XX      XX
Retail Stores
  Company-owned stores  XX      XX      XX      XX      XX      XX      XX      XX      XX
  Store count           XX      XX      XX      XX      XX      XX      XX      XX      XX
  Sales per store       XX      XX      XX      XX      XX      XX      XX      XX      XX
Other Channels          XX      XX      XX      XX      XX      XX      XX      XX      XX

TOTAL REVENUE           XX      XX      XX      XX      XX      XX      XX      XX      XX
```
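
The retail rows combine as store count × sales per store. A minimal sketch, assuming the average of opening and closing store count (so new stores contribute about half a year), a hypothetical helper name, and made-up inputs:

```python
def store_revenue(opening_stores, net_openings, sales_per_store, growth):
    """Hypothetical helper: company-owned store revenue per forecast year."""
    stores = opening_stores
    revenue = []
    for added in net_openings:
        average_stores = stores + added / 2  # assumption: openings spread evenly
        sales_per_store *= 1 + growth
        revenue.append(average_stores * sales_per_store)
        stores += added
    return revenue


# Illustrative inputs: 100 stores, $2.0M per store, 5% productivity growth.
retail_revenue = store_revenue(100, [10, 20], 2.0, 0.05)
```

Historical sales per store should be calculated on the same (average) store count, or the projection will start with a step change.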

### Step 3: Model Operating Expenses

#### A. Cost of Revenue
1. **Break down COGS components**
   - Product costs (materials, manufacturing)
   - Shipping and logistics
   - Service delivery costs
   - Other direct costs

2. **Link to revenue**
   - Calculate COGS as % of revenue
   - Model gross margin by year
   - Link to Assumptions tab
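
A minimal sketch of the COGS build, assuming each component is driven as a % of revenue; the percentages are made-up and gross margin falls out as a result:

```python
# Illustrative blue inputs: each COGS component as a share of revenue.
cogs_pct = {"product": 0.30, "shipping": 0.05, "service delivery": 0.04, "other": 0.01}


def gross_profit(revenue, component_pct):
    """Hypothetical helper: return (total COGS, gross profit, gross margin)."""
    cogs = sum(revenue * pct for pct in component_pct.values())
    profit = revenue - cogs
    return cogs, profit, profit / revenue


total_cogs, profit, margin = gross_profit(1000.0, cogs_pct)
```

Set either the component percentages or the gross margin as the input for a given year, since one determines the other.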

#### B. R&D Expenses
```
Research & Development  2021A   2022A   2023A   2024A   2025E   2026E   2027E   2028E   2029E
R&D Headcount           XX      XX      XX      XX      XX      XX      XX      XX      XX
R&D Comp per head       XX      XX      XX      XX      XX      XX      XX      XX      XX
R&D Personnel Costs     XX      XX      XX      XX      XX      XX      XX      XX      XX
R&D Other Costs         XX      XX      XX      XX      XX      XX      XX      XX      XX
Total R&D               XX      XX      XX      XX      XX      XX      XX      XX      XX
% of Revenue            X%      X%      X%      X%      X%      X%      X%      X%      X%
```

#### C. Sales & Marketing Expenses
```
Sales & Marketing       2021A   2022A   2023A   2024A   2025E   2026E   2027E   2028E   2029E
S&M Headcount           XX      XX      XX      XX      XX      XX      XX      XX      XX
S&M Comp per head       XX      XX      XX      XX      XX      XX      XX      XX      XX
S&M Personnel Costs     XX      XX      XX      XX      XX      XX      XX      XX      XX
Marketing Spend         XX      XX      XX      XX      XX      XX      XX      XX      XX
S&M Other Costs         XX      XX      XX      XX      XX      XX      XX      XX      XX
Total S&M               XX      XX      XX      XX      XX      XX      XX      XX      XX
% of Revenue            X%      X%      X%      X%      X%      X%      X%      X%      X%
```

#### D. General & Administrative
```
G&A                     2021A   2022A   2023A   2024A   2025E   2026E   2027E   2028E   2029E
G&A Headcount           XX      XX      XX      XX      XX      XX      XX      XX      XX
G&A Comp per head       XX      XX      XX      XX      XX      XX      XX      XX      XX
G&A Personnel Costs     XX      XX      XX      XX      XX      XX      XX      XX      XX
G&A Other Costs         XX      XX      XX      XX      XX      XX      XX      XX      XX
Total G&A               XX      XX      XX      XX      XX      XX      XX      XX      XX
% of Revenue            X%      X%      X%      X%      X%      X%      X%      X%      X%
```
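
The R&D, S&M, and G&A tables share one pattern: headcount × compensation plus non-personnel costs. A minimal sketch, assuming compensation in $ thousands, revenue in $ millions, non-personnel costs driven as a % of revenue, and made-up inputs:

```python
def opex_line(headcount, comp_per_head_k, other_pct, revenue_m):
    """Hypothetical helper: return (total expense in $M, % of revenue)."""
    personnel_m = headcount * comp_per_head_k / 1000  # $ thousands to $ millions
    other_m = revenue_m * other_pct  # assumption: for S&M this includes marketing spend
    total_m = personnel_m + other_m
    return total_m, total_m / revenue_m


# Illustrative R&D inputs: 500 people at $200K, other costs at 2% of revenue.
rd_total, rd_pct = opex_line(500, 200.0, 0.02, 1000.0)
```

If headcount by function is not disclosed, the fallback is to drive each total directly as a % of revenue and note the simplification.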

#### E. Depreciation & Amortization
- Link to CapEx schedule
- Apply depreciation rates from Assumptions
- Calculate annual D&A
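
One way to link D&A to CapEx is a straight-line waterfall by vintage. A minimal sketch, assuming no salvage value, a full year of depreciation in the year of spend, a hypothetical helper name, and made-up lives and amounts:

```python
def depreciation_schedule(opening_ppe, remaining_life, capex, useful_life):
    """Hypothetical helper: annual straight-line depreciation per forecast year."""
    schedule = []
    for year in range(len(capex)):
        # Existing net PP&E runs off evenly over its remaining life.
        existing = opening_ppe / remaining_life if year < remaining_life else 0.0
        # Each CapEx vintage depreciates from its year of spend until fully written off.
        new = sum(
            spend / useful_life
            for vintage, spend in enumerate(capex[: year + 1])
            if year - vintage < useful_life
        )
        schedule.append(existing + new)
    return schedule


# Illustrative inputs ($M): 100 of net PP&E over 4 years, new CapEx over 5 years.
depreciation = depreciation_schedule(100.0, 4, [50.0, 60.0, 70.0], 5)
```

Amortization of intangibles can follow the same pattern with its own opening balance and life.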

### Step 4: Build Income Statement

**Create full P&L with 40-50 line items:**

```
INCOME STATEMENT        2021A   2022A   2023A   2024A   2025E   2026E   2027E   2028E   2029E

REVENUE
[Link to Revenue Model tab]
Total Revenue           XX      XX      XX      XX      XX      XX      XX      XX      XX
  YoY Growth %          -       X%      X%      X%      X%      X%      X%      X%      X%

COST OF REVENUE
[Link to COGS breakdown]
Total COGS              XX      XX      XX      XX      XX      XX      XX      XX      XX

GROSS PROFIT            XX      XX      XX      XX      XX      XX      XX      XX      XX
  Gross Margin %        X%      X%      X%      X%      X%      X%      X%      X%      X%

OPERATING EXPENSES
Total R&D               XX      XX      XX      XX      XX      XX      XX      XX      XX
  % of Revenue          X%      X%      X%      X%      X%      X%      X%      X%      X%
Total S&M               XX      XX      XX      XX      XX      XX      XX      XX      XX
  % of Revenue          X%      X%      X%      X%      X%      X%      X%      X%      X%
Total G&A               XX      XX      XX      XX      XX      XX      XX      XX      XX
  % of Revenue          X%      X%      X%      X%      X%      X%      X%      X%      X%
Depreciation & Amort.   XX      XX      XX      XX      XX      XX      XX      XX      XX

Total Operating Exp.    XX      XX      XX      XX      XX      XX      XX      XX      XX
  % of Revenue          X%      X%      X%      X%      X%      X%      X%      X%      X%

EBITDA                  XX      XX      XX      XX      XX      XX      XX      XX      XX
  EBITDA Margin %       X%      X%      X%      X%      X%      X%      X%      X%      X%

EBIT                    XX      XX      XX      XX      XX      XX      XX      XX      XX
  EBIT Margin %         X%      X%      X%      X%      X%      X%      X%      X%      X%

Interest expense        (XX)    (XX)    (XX)    (XX)    (XX)    (XX)    (XX)    (XX)    (XX)
Interest income         XX      XX      XX      XX      XX      XX      XX      XX      XX
Other income/(expense)  XX      XX      XX      XX      XX      XX      XX      XX      XX

Pre-tax income          XX      XX      XX      XX      XX      XX      XX      XX      XX

Income tax              (XX)    (XX)    (XX)    (XX)    (XX)    (XX)    (XX)    (XX)    (XX)
  Tax rate %            X%      X%      X%      X%      X%      X%      X%      X%      X%

NET INCOME              XX      XX      XX      XX      XX      XX      XX      XX      XX
  Net Margin %          X%      X%      X%      X%      X%      X%      X%      X%      X%

SHARES OUTSTANDING
Basic shares (M)        XX      XX      XX      XX      XX      XX      XX      XX      XX
Diluted shares (M)      XX      XX      XX      XX      XX      XX      XX      XX      XX

EARNINGS PER SHARE
Basic EPS               $X.XX   $X.XX   $X.XX   $X.XX   $X.XX   $X.XX   $X.XX   $X.XX   $X.XX
Diluted EPS             $X.XX   $X.XX   $X.XX   $X.XX   $X.XX   $X.XX   $X.XX   $X.XX   $X.XX
```
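
In this layout Total Operating Exp. includes D&A, so gross profit less total operating expenses gives EBIT, and EBITDA adds D&A back. A minimal sketch of the subtotals, assuming hypothetical field names, made-up figures, and no tax benefit on losses:

```python
def income_statement(i):
    """Hypothetical helper: P&L subtotals for one year from input lines."""
    gross_profit = i["revenue"] - i["cogs"]
    # Assumption: COGS, R&D, S&M, and G&A are all stated excluding D&A.
    total_opex = i["rd"] + i["sm"] + i["ga"] + i["da"]
    ebit = gross_profit - total_opex
    ebitda = ebit + i["da"]
    pretax = ebit - i["interest_expense"] + i["interest_income"] + i["other"]
    tax = max(pretax, 0) * i["tax_rate"]  # assumption: losses earn no tax credit
    net_income = pretax - tax
    return {
        "ebitda": ebitda,
        "ebit": ebit,
        "pretax": pretax,
        "net_income": net_income,
        "basic_eps": net_income / i["basic_shares"],
        "diluted_eps": net_income / i["diluted_shares"],
    }


# Illustrative year ($M, shares in millions), not company data.
pnl = income_statement({
    "revenue": 1000, "cogs": 400, "rd": 150, "sm": 200, "ga": 80, "da": 50,
    "interest_expense": 20, "interest_income": 5, "other": -5,
    "tax_rate": 0.25, "basic_shares": 50, "diluted_shares": 60,
})
```

Many filers embed D&A inside COGS and the functional expense lines; strip it out of those lines before showing D&A separately, or it is deducted twice.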

### Step 5: Build Cash Flow Statement

```
CASH FLOW STATEMENT     2021A   2022A   2023A   2024A   2025E   2026E   2027E   2028E   2029E

OPERATING ACTIVITIES
Net Income              XX      XX      XX      XX      XX      XX      XX      XX      XX
Adjustments:
  Depreciation & Amort. XX      XX      XX      XX      XX      XX      XX      XX      XX
  Stock-based comp      XX      XX      XX      XX      XX      XX      XX      XX      XX
  Other non-cash        XX      XX      XX      XX      XX      XX      XX      XX      XX

Changes in WC:
  Accounts Receivable   (XX)    (XX)    (XX)    (XX)    (XX)    (XX)    (XX)    (XX)    (XX)
  Inventory             (XX)    (XX)    (XX)    (XX)    (XX)    (XX)    (XX)    (XX)    (XX)
  Accounts Payable      XX      XX      XX      XX      XX      XX      XX      XX      XX
  Other working capital (XX)    (XX)    (XX)    (XX)    (XX)    (XX)    (XX)    (XX)    (XX)

Cash from Operations    XX      XX      XX      XX      XX      XX      XX      XX      XX

INVESTING ACTIVITIES
Capital Expenditures    (XX)    (XX)    (XX)    (XX)    (XX)    (XX)    (XX)    (XX)    (XX)
Acquisitions            (XX)    (XX)    (XX)    (XX)    (XX)    (XX)    (XX)    (XX)    (XX)
Other investing         XX      XX      XX      XX      XX      XX      XX      XX      XX

Cash from Investing     (XX)    (XX)    (XX)    (XX)    (XX)    (XX)    (XX)    (XX)    (XX)

FREE CASH FLOW          XX      XX      XX      XX      XX      XX      XX      XX      XX
  FCF Margin %          X%      X%      X%      X%      X%      X%      X%      X%      X%

FINANCING ACTIVITIES
Debt issuance           XX      XX      XX      XX      XX      XX      XX      XX      XX
Debt repayment          (XX)    (XX)    (XX)    (XX)    (XX)    (XX)    (XX)    (XX)    (XX)
Equity issuance         XX      XX      XX      XX      XX      XX      XX      XX      XX
Dividends paid          (XX)    (XX)    (XX)    (XX)    (XX)    (XX)    (XX)    (XX)    (XX)
Other financing         XX      XX      XX      XX      XX      XX      XX      XX      XX

Cash from Financing     XX      XX      XX      XX      XX      XX      XX      XX      XX

NET CHANGE IN CASH      XX      XX      XX      XX      XX      XX      XX      XX      XX

Beginning Cash          XX      XX      XX      XX      XX      XX      XX      XX      XX
Ending Cash             XX      XX      XX      XX      XX      XX      XX      XX      XX
```
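
The sign conventions are the usual source of errors here: a rise in an asset uses cash, a rise in a liability provides it, and free cash flow is CFO - CapEx (acquisitions excluded). A minimal sketch with hypothetical field names and made-up figures, omitting the "other" lines:

```python
def cash_flow(flows, prior, current):
    """Hypothetical helper: cash flow subtotals from flows and two balance sheets."""
    change_in_wc = (
        (prior["receivables"] - current["receivables"])  # asset up, cash down
        + (prior["inventory"] - current["inventory"])    # asset up, cash down
        + (current["payables"] - prior["payables"])      # liability up, cash up
    )
    cfo = flows["net_income"] + flows["da"] + flows["sbc"] + change_in_wc
    # Assumption: CapEx and acquisitions are stored as positive outflows.
    cfi = -flows["capex"] - flows["acquisitions"]
    net_change = cfo + cfi + flows["net_financing"]
    return {
        "cfo": cfo,
        "cfi": cfi,
        "fcf": cfo - flows["capex"],
        "ending_cash": prior["cash"] + net_change,
    }


# Illustrative year ($M), not company data.
cf = cash_flow(
    {"net_income": 75, "da": 50, "sbc": 20, "capex": 60, "acquisitions": 25,
     "net_financing": -15},
    {"receivables": 100, "inventory": 80, "payables": 60, "cash": 200},
    {"receivables": 120, "inventory": 90, "payables": 75},
)
```

Ending cash from this tab feeds Cash & Equivalents on the Balance Sheet tab.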

### Step 6: Build Balance Sheet

Create full balance sheet with 35-45 line items:

```
BALANCE SHEET           2021A   2022A   2023A   2024A   2025E   2026E   2027E   2028E   2029E

ASSETS
Current Assets:
  Cash & Equivalents    XX      XX      XX      XX      XX      XX      XX      XX      XX
  Accounts Receivable   XX      XX      XX      XX      XX      XX      XX      XX      XX
  Inventory             XX      XX      XX      XX      XX      XX      XX      XX      XX
  Prepaid expenses      XX      XX      XX      XX      XX      XX      XX      XX      XX
  Other current assets  XX      XX      XX      XX      XX      XX      XX      XX      XX
Total Current Assets    XX      XX      XX      XX      XX      XX      XX      XX      XX

Non-Current Assets:
  PP&E, gross           XX      XX      XX      XX      XX      XX      XX      XX      XX
  Accumulated Depr.     (XX)    (XX)    (XX)    (XX)    (XX)    (XX)    (XX)    (XX)    (XX)
  PP&E, net             XX      XX      XX      XX      XX      XX      XX      XX      XX
  Intangible assets     XX      XX      XX      XX      XX      XX      XX      XX      XX
  Goodwill              XX      XX      XX      XX      XX      XX      XX      XX      XX
  Other non-current     XX      XX      XX      XX      XX      XX      XX      XX      XX
Total Non-Current       XX      XX      XX      XX      XX      XX      XX      XX      XX

TOTAL ASSETS            XX      XX      XX      XX      XX      XX      XX      XX      XX

LIABILITIES
Current Liabilities:
  Accounts Payable      XX      XX      XX      XX      XX      XX      XX      XX      XX
  Accrued expenses      XX      XX      XX      XX      XX      XX      XX      XX      XX
  Deferred revenue      XX      XX      XX      XX      XX      XX      XX      XX      XX
  Current debt          XX      XX      XX      XX      XX      XX      XX      XX      XX
  Other current liab.   XX      XX      XX      XX      XX      XX      XX      XX      XX
Total Current Liab.     XX      XX      XX      XX      XX      XX      XX      XX      XX

Non-Current Liabilities:
  Long-term debt        XX      XX      XX      XX      XX      XX      XX      XX      XX
  Deferred taxes        XX      XX      XX      XX      XX      XX      XX      XX      XX
  Other non-current     XX      XX      XX      XX      XX      XX      XX      XX      XX
Total Non-Current Liab. XX      XX      XX      XX      XX      XX      XX      XX      XX

TOTAL LIABILITIES       XX      XX      XX      XX      XX      XX      XX      XX      XX

EQUITY
  Common stock          XX      XX      XX      XX      XX      XX      XX      XX      XX
  Additional paid-in    XX      XX      XX      XX      XX      XX      XX      XX      XX
  Retained earnings     XX      XX      XX      XX      XX      XX      XX      XX      XX
  Treasury stock        (XX)    (XX)    (XX)    (XX)    (XX)    (XX)    (XX)    (XX)    (XX)
  Other equity          XX      XX      XX      XX      XX      XX      XX      XX      XX
TOTAL EQUITY            XX      XX      XX      XX      XX      XX      XX      XX      XX

TOTAL LIAB + EQUITY     XX      XX      XX      XX      XX      XX      XX      XX      XX

BALANCE CHECK           OK      OK      OK      OK      OK      OK      OK      OK      OK
```

**Balance Check Formula:**
- Total Assets must equal Total Liabilities + Equity for each year
- Flag any imbalances in red
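
The check passes on its own when every balance rolls forward from the income and cash flow statements, with no plug. A minimal sketch on a reduced, hypothetical balance sheet with made-up figures and an assumed 0.5 tolerance:

```python
def roll_forward(bs, f):
    """Hypothetical helper: next year's reduced balance sheet from this year's flows."""
    change_in_cash = (
        f["net_income"] + f["da"]
        - (f["receivables"] - bs["receivables"])
        + (f["payables"] - bs["payables"])
        - f["capex"] - f["debt_repaid"] - f["dividends"]
    )
    return {
        "cash": bs["cash"] + change_in_cash,
        "receivables": f["receivables"],
        "ppe": bs["ppe"] + f["capex"] - f["da"],
        "payables": f["payables"],
        "debt": bs["debt"] - f["debt_repaid"],
        "equity": bs["equity"] + f["net_income"] - f["dividends"],
    }


def balance_check(bs, tol=0.5):
    """Return OK when assets equal liabilities plus equity within tol (assumed)."""
    assets = bs["cash"] + bs["receivables"] + bs["ppe"]
    claims = bs["payables"] + bs["debt"] + bs["equity"]
    return "OK" if abs(assets - claims) < tol else "ERROR"


# Illustrative opening balances and flows ($M).
opening = {"cash": 200, "receivables": 100, "ppe": 300,
           "payables": 60, "debt": 140, "equity": 400}
closing = roll_forward(opening, {
    "net_income": 75, "da": 50, "capex": 60, "dividends": 15,
    "debt_repaid": 10, "receivables": 120, "payables": 75,
})
```

The Excel equivalent of the check is `=IF(ABS(F30-F60)<0.5,"OK","ERROR")`, where `F30` and `F60` are placeholder cells for total assets and total liabilities + equity.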

### Step 7: Build DCF Inputs Tab

Prepare inputs for valuation (Task 3):

```
DCF INPUTS              2025E   2026E   2027E   2028E   2029E

EBIT                    XX      XX      XX      XX      XX
Tax Rate                X%      X%      X%      X%      X%
NOPAT                   XX      XX      XX      XX      XX

Add: D&A                XX      XX      XX      XX      XX
Less: CapEx             (XX)    (XX)    (XX)    (XX)    (XX)
Less: Chg in NWC        (XX)    (XX)    (XX)    (XX)    (XX)

UNLEVERED FCF           XX      XX      XX      XX      XX

Terminal Year Metrics:
  2029E Revenue         $X,XXX
  2029E EBITDA          $XXX
  2029E EBIT            $XXX
  2029E Unlevered FCF   $XXX
```
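
The build from EBIT to unlevered FCF can be sketched as follows, assuming a single tax rate, CapEx as a positive number, NWC balances that exclude cash and debt, and made-up figures:

```python
def unlevered_fcf(ebit, da, capex, nwc, opening_nwc, tax_rate):
    """Hypothetical helper: NOPAT + D&A - CapEx - change in NWC for each year."""
    result = []
    prior_nwc = opening_nwc
    for e, d, c, n in zip(ebit, da, capex, nwc):
        nopat = e * (1 - tax_rate)  # tax on EBIT, so interest plays no part
        result.append(nopat + d - c - (n - prior_nwc))  # NWC increase uses cash
        prior_nwc = n
    return result


# Illustrative 2025E-2026E inputs ($M), not company data.
ufcf = unlevered_fcf(
    ebit=[200.0, 240.0], da=[50.0, 55.0], capex=[70.0, 80.0],
    nwc=[120.0, 135.0], opening_nwc=100.0, tax_rate=0.25,
)
```

This figure will differ from FCF on the Cash Flow Statement tab, which is after interest and adds back stock-based compensation.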

### Step 8: Build Scenarios Tab

Create three scenarios with different assumptions:

#### Scenario Assumptions Table
```
Assumption                      Bull        Base        Bear
Revenue CAGR (2025-2029)        XX%         XX%         XX%
Gross Margin 2029E              XX%         XX%         XX%
EBITDA Margin 2029E             XX%         XX%         XX%
CapEx as % of Revenue           X%          X%          X%
[Add other key assumptions]
```

#### Scenario Output Table
```
Metric                          Bull        Base        Bear
2029E Revenue ($M)              $X,XXX      $X,XXX      $X,XXX
2029E EBITDA ($M)               $XXX        $XXX        $XXX
2029E EBITDA Margin             XX%         XX%         XX%
2029E Net Income ($M)           $XXX        $XXX        $XXX
2029E EPS                       $X.XX       $X.XX       $X.XX
2029E FCF ($M)                  $XXX        $XXX        $XXX
2029E FCF Margin                XX%         XX%         XX%

Cumulative FCF 2025-2029 ($M)   $XXX        $XXX        $XXX
```

**Document scenario rationale:**
- Bull case: [Describe optimistic but achievable assumptions]
- Base case: [Describe most likely scenario]
- Bear case: [Describe downside risks and triggers]
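
Scenario switching amounts to selecting one column of assumptions and running the same formulas on it. A minimal sketch, assuming the CAGR is applied to all five forecast years from the 2024A base; the scenario values and names are made-up:

```python
# Illustrative assumptions only; real values come from the scenario rationale.
SCENARIOS = {
    "Bull": {"cagr": 0.20, "ebitda_margin": 0.30, "capex_pct": 0.05},
    "Base": {"cagr": 0.10, "ebitda_margin": 0.25, "capex_pct": 0.06},
    "Bear": {"cagr": 0.02, "ebitda_margin": 0.18, "capex_pct": 0.07},
}


def run_scenario(name, revenue_2024, years=5):
    """Hypothetical helper: 2029E outputs for the selected scenario."""
    a = SCENARIOS[name]
    revenue = revenue_2024 * (1 + a["cagr"]) ** years  # assumption: 2024A to 2029E
    return {
        "revenue": revenue,
        "ebitda": revenue * a["ebitda_margin"],
        "capex": revenue * a["capex_pct"],
    }


outputs = {name: run_scenario(name, 1000.0) for name in SCENARIOS}
```

In Excel the same selection can be done with `=CHOOSE(ScenarioSwitch, B5, C5, D5)`, where `ScenarioSwitch` is a hypothetical named cell holding 1, 2, or 3 and `B5:D5` are placeholder Bull/Base/Bear cells.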

### Step 9: Quality Check

**Verify model integrity:**
1. [ ] Test all formulas (spot check calculations)
2. [ ] Change assumption → verify model updates correctly
3. [ ] Test scenario switching
4. [ ] Verify color coding (blue/black/green)
5. [ ] Check balance sheet balances for all years
6. [ ] Verify no circular references (Excel flags them only when iterative calculation is turned off)
7. [ ] Check for hardcoded numbers in projections
8. [ ] Verify all cross-sheet links work
9. [ ] Test that revenue totals tie across all tabs
10. [ ] Review formatting and presentation
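
The hardcode check can be partly automated by scanning formula text for numeric literals. A rough regex-based sketch rather than a full formula parser; the helper name and the list of allowed constants are assumptions:

```python
import re

ALLOWED_CONSTANTS = {0, 1, 12, 365}  # assumed whitelist


def hardcoded_numbers(formula):
    """Hypothetical helper: numeric literals in a formula that are not whitelisted."""
    body = re.sub(r'"[^"]*"', "", formula)  # drop string literals
    body = re.sub(r"'[^']*'!", "", body)    # drop quoted sheet names
    # Drop cell references, named ranges, and function names.
    body = re.sub(r"[A-Za-z_$][A-Za-z0-9_.$]*", "", body)
    numbers = [float(n) for n in re.findall(r"\d*\.?\d+", body)]
    return [n for n in numbers if n not in ALLOWED_CONSTANTS]


flagged = hardcoded_numbers("=F10*(1+0.08)")  # growth rate typed into the formula
clean = hardcoded_numbers("=F10*(1+G$5)")     # growth rate linked to an input cell
```

Treat the results as candidates for review: legitimate arguments such as the digits in `ROUND` will also be flagged.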

---

## Quality Standards

### Model Integrity
- All formulas link properly across sheets
- No hardcoded numbers in projections (except in Assumptions tab)
- No circular references
- Balance sheet balances for all years
- Scenario switching works properly

### Completeness
- All 6 essential tabs: Revenue Model, Income Statement, Cash Flow Statement, Balance Sheet, Scenarios, DCF Inputs
- 40-50 line items in Income Statement
- 20-30 rows in Revenue Model (product breakdown)
- 15-20 rows in Revenue Model (geography breakdown)
- Full cash flow and balance sheet with all line items
- Bull/Base/Bear scenarios complete

### Professional Formatting
- Consistent color coding (blue/black/green)
- Clear headers and labels
- Proper borders and shading
- Named ranges for key cells
- Grouped rows for collapsibility
- Units clearly labeled ($ thousands vs. $ millions)

### Documentation
- Assumptions documented with rationale (blue text cells with comments)
- Data sources noted in cell comments or notes section within tabs
- Complex calculations explained with comments
- Methodology described

---

## File Naming Convention

Save the financial model as:
`[Company]_Financial_Model_[Date].xlsx`

Example: `Tesla_Financial_Model_2024-10-27.xlsx`

---

## Success Criteria

A successful financial model should:
1. Have all 6 essential tabs (Revenue Model, Income Statement, Cash Flow Statement, Balance Sheet, Scenarios, DCF Inputs)
2. Be fully dynamic (change assumption → model updates)
3. Have no hardcoded numbers in projections outside the blue assumption inputs
4. Include detailed revenue breakdowns (20-30 rows by product, 15-20 rows by geography)
5. Contain 40-50 line items in Income Statement
6. Include Bull/Base/Bear scenarios
7. Be professionally formatted with color coding
8. Balance properly (balance sheet, cash flows)
9. Be auditable and easy to follow
10. Support valuation analysis with proper FCF calculations

---

## Common Model Types - Special Considerations

### High-Growth Tech/SaaS
- Focus on ARR growth and net retention
- Model by product line and geography
- Heavy R&D and S&M spend
- Path to profitability timeline
- Unit economics (LTV/CAC)
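
Net retention and LTV/CAC have several definitions in use. A minimal sketch of common simple ones, assuming constant annual churn, no discounting, hypothetical helper names, and made-up inputs:

```python
def net_retention(opening_arr, expansion, contraction, churned):
    """ARR from the opening customer base a year later, over opening ARR."""
    return (opening_arr + expansion - contraction - churned) / opening_arr


def ltv_to_cac(arr_per_customer, gross_margin, annual_churn, sm_spend, new_customers):
    """Assumed definitions: lifetime = 1 / churn, CAC = total S&M per new customer."""
    ltv = arr_per_customer * gross_margin / annual_churn
    cac = sm_spend / new_customers
    return ltv / cac


# Illustrative inputs: ARR in $M for retention, $ thousands for LTV/CAC.
nrr = net_retention(100.0, 20.0, 5.0, 5.0)
ratio = ltv_to_cac(50.0, 0.80, 0.10, 10_000.0, 100)
```

Check the company's disclosed definitions before comparing these figures with reported ones.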

### E-commerce/Retail
- Revenue by product category and channel
- Store count and comp store growth (if applicable)
- Inventory turns and working capital
- Fulfillment costs
- Customer acquisition
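
A minimal sketch of comp store growth and inventory turns, assuming a store counts as comparable when it has a full period of sales in both years (retailers set their own rules) and using made-up store data:

```python
def comp_growth(prior, current):
    """Hypothetical helper: sales growth for stores present in both periods."""
    comp_stores = prior.keys() & current.keys()  # excludes openings and closures
    return sum(current[s] for s in comp_stores) / sum(prior[s] for s in comp_stores) - 1


def inventory_turns(cogs, opening_inventory, closing_inventory):
    """COGS over average inventory."""
    return cogs / ((opening_inventory + closing_inventory) / 2)


# Illustrative data ($M): s3 closed and s4 opened during the year.
comp = comp_growth({"s1": 10, "s2": 10, "s3": 5}, {"s1": 11, "s2": 10, "s4": 8})
turns = inventory_turns(600, 90, 110)
```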

### Manufacturing/Industrial
- Production capacity utilization
- Raw material costs and pricing
- Gross margin bridge (volume/price/mix/cost)
- CapEx-heavy business models
- Working capital cycles
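
The volume/price/mix/cost bridge can be sketched in gross profit dollars. This is one possible attribution order (volume and mix at prior-year unit margins, price and cost at current-year volumes); it assumes the same products in both years, and the data is made-up:

```python
def gross_profit_bridge(prior, current):
    """Hypothetical helper: both inputs map product -> (units, price, unit cost)."""
    prior_units = sum(q for q, _, _ in prior.values())
    current_units = sum(q for q, _, _ in current.values())
    prior_gp = sum(q * (p - c) for q, p, c in prior.values())
    avg_margin = prior_gp / prior_units  # prior-year gross profit per unit
    # Current volumes valued at each product's prior-year unit margin.
    at_old_margins = sum(current[k][0] * (p - c) for k, (_, p, c) in prior.items())
    return {
        "volume": (current_units - prior_units) * avg_margin,
        "mix": at_old_margins - current_units * avg_margin,
        "price": sum(q * (p - prior[k][1]) for k, (q, p, _) in current.items()),
        "cost": -sum(q * (c - prior[k][2]) for k, (q, _, c) in current.items()),
    }


# Illustrative data: gross profit moves from 1,400 to 1,760.
bridge = gross_profit_bridge(
    {"A": (100, 10, 6), "B": (100, 20, 10)},
    {"A": (100, 11, 6), "B": (140, 20, 11)},
)
```

The four effects sum to the change in gross profit, which makes a convenient check row in the model.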

---

## Next Steps

After completing Task 2, the financial model will be used for:
- **Task 3 (Valuation)**: DCF inputs, projected financials
- **Task 4 (Charts)**: Data for revenue trends, margin charts, scenario comparisons
- **Task 5 (Report Assembly)**: Financial data for report tables and analysis
