# Task 3: Valuation Analysis - Detailed Workflow

This document provides step-by-step instructions for executing Task 3 (Valuation Analysis) of the initiating-coverage skill.

## Task Overview

**Purpose**: Perform comprehensive valuation using DCF, comparables, and precedent transactions.

**Prerequisites**: ⚠️ Verify before starting
- **Required**: Financial model from Task 2
  - Projected income statements
  - Projected cash flows
  - Revenue and EBITDA forecasts
  - DCF inputs (unlevered FCF)

**⚠️ CRITICAL: DO NOT START THIS TASK UNLESS TASK 2 IS COMPLETE**

This task requires the financial model from Task 2. Starting without it will result in incomplete work.

**IF TASK 2 IS NOT COMPLETE**: Stop immediately and inform the user that Task 2 (Financial Modeling) must be completed first. Do not attempt to proceed or create placeholder valuations.

**Output**: Valuation Analysis (4-6 pages + Excel tabs)
- DCF analysis with sensitivity tables
- Comparable companies analysis
- Precedent transactions (if applicable)
- Valuation football field
- Price target and recommendation

---

## Input Verification

**BEFORE STARTING - CHECK:**
- [ ] Task 2 complete? (Financial model exists)
- [ ] Model file path/location known?
- [ ] Can access projected financials from model?

**Required from model:**
- [ ] Projected FCF (5 years)
- [ ] Revenue projections
- [ ] EBITDA projections
- [ ] Terminal year metrics
- [ ] Balance sheet data (debt, cash, shares)

**IF VERIFICATION FAILS**: Stop and complete Task 2 (Financial Modeling) before proceeding.

---

## Detailed Methodology Reference

For a deep dive on valuation methodologies, formulas, and theory, see:
**[valuation-methodologies.md](valuation-methodologies.md)**

This workflow document focuses on execution steps. Reference the methodology file for:
- DCF theory and formulas
- WACC calculation details
- Terminal value methods
- Comparable companies theory
- Precedent transactions theory

---

## Step-by-Step Valuation Workflow

### Step 1: Extract Data from Financial Model

**From Task 2's financial model, extract:**

1. **Projected Financials (5 years)**
   - Revenue by year (2025E-2029E)
   - EBITDA by year
   - EBIT by year
   - Tax rate
   - D&A by year
   - CapEx by year
   - Change in NWC by year

2. **Unlevered Free Cash Flow**
   ```
   Extract from DCF Inputs tab in financial model:

                   2025E   2026E   2027E   2028E   2029E
   EBIT            $XXX    $XXX    $XXX    $XXX    $XXX
   × (1 - Tax Rate)
   = NOPAT         $XXX    $XXX    $XXX    $XXX    $XXX
   + D&A           $XXX    $XXX    $XXX    $XXX    $XXX
   - CapEx         ($XX)   ($XX)   ($XX)   ($XX)   ($XX)
   - Chg in NWC    ($XX)   ($XX)   ($XX)   ($XX)   ($XX)
   = Unlevered FCF $XXX    $XXX    $XXX    $XXX    $XXX
   ```

3. **Balance Sheet Data (current)**
   - Total debt
   - Cash & equivalents
   - Net debt (Debt - Cash)
   - Diluted shares outstanding

4. **Scenario Data**
   - Bull case revenue CAGR and terminal margin
   - Base case revenue CAGR and terminal margin
   - Bear case revenue CAGR and terminal margin
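
The unlevered FCF build above can be sketched as a small function, which is handy for re-checking the model's DCF Inputs tab. This is a minimal sketch: the function name and all input values are hypothetical, and it assumes CapEx and NWC increases are entered as positive numbers.

```python
def unlevered_fcf(ebit, tax_rate, da, capex, change_in_nwc):
    """Unlevered FCF for one year (hypothetical helper, all values in $M)."""
    nopat = ebit * (1 - tax_rate)  # after-tax operating profit
    # Assumption: capex and change_in_nwc are positive when they consume cash
    return nopat + da - capex - change_in_nwc


# Hypothetical inputs for a single projection year
fcf = unlevered_fcf(ebit=400, tax_rate=0.25, da=60, capex=80, change_in_nwc=30)
print(f"Unlevered FCF: ${fcf:,.0f}M")  # Unlevered FCF: $250M
```

If the model stores outflows as negative numbers, flip the signs before calling the function so they are not added back by mistake.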

### Step 2: Build DCF Analysis

#### A. Calculate WACC

**1. Determine Risk-Free Rate**
   - Use 10-year Treasury yield (check current rate)
   - Example: 4.0-4.5% as of late 2024

**2. Determine Cost of Equity (CAPM)**
   ```
   Cost of Equity = Risk-Free Rate + Beta × Equity Risk Premium

   Inputs:
   - Risk-Free Rate: [Current 10-year Treasury, e.g., 4.2%]
   - Beta: [Company beta from Bloomberg/FactSet or peer average]
   - Equity Risk Premium: 5-6% (historical average)

   Example:
   Cost of Equity = 4.2% + 1.3 × 5.5% = 11.35%
   ```

**3. Determine Cost of Debt**
   ```
   Cost of Debt = Current borrowing rate or implied yield on bonds

   For private companies:
   Cost of Debt = Risk-Free Rate + Credit Spread (based on rating)

   Example:
   Cost of Debt (pre-tax) = 6.5%
   Cost of Debt (after-tax) = 6.5% × (1 - 25% tax rate) = 4.875%
   ```

**4. Determine Capital Structure**
   ```
   Use market values (not book values):

   Market Value of Equity (E) = Share Price × Shares Outstanding
   Market Value of Debt (D) = Market value of total debt (use book value if the bonds are not traded)
   Total Value (V) = E + D

   Weight of Equity = E / V
   Weight of Debt = D / V

   Example:
   E = $5,000M (90.9%)
   D = $500M (9.1%)
   V = $5,500M (100%)
   ```

**5. Calculate WACC**
   ```
   WACC = (E/V × Cost of Equity) + (D/V × Cost of Debt × (1 - Tax Rate))

   Example:
   WACC = (90.9% × 11.35%) + (9.1% × 6.5% × (1 - 25%))
   WACC = 10.32% + 0.44% = 10.76%

   Round to: 10.8% for base case
   ```
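
Steps 1-5 can be chained in a few lines to confirm the arithmetic. This is a minimal sketch using the example inputs above; the function and variable names are illustrative assumptions.

```python
def cost_of_equity(risk_free, beta, equity_risk_premium):
    """CAPM cost of equity (hypothetical helper)."""
    return risk_free + beta * equity_risk_premium


def wacc(equity, debt, ke, kd_pre_tax, tax_rate):
    """Market-value-weighted cost of capital (hypothetical helper)."""
    total = equity + debt
    # Only debt gets the tax shield
    return equity / total * ke + debt / total * kd_pre_tax * (1 - tax_rate)


ke = cost_of_equity(risk_free=0.042, beta=1.3, equity_risk_premium=0.055)
rate = wacc(equity=5_000, debt=500, ke=ke, kd_pre_tax=0.065, tax_rate=0.25)
print(f"Cost of equity: {ke:.2%}")  # Cost of equity: 11.35%
print(f"WACC: {rate:.2%}")          # WACC: 10.76%
```

Pass the pre-tax cost of debt here; passing the 4.875% after-tax figure would apply the tax shield twice.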

#### B. Calculate Terminal Value

**Method 1: Perpetuity Growth (Preferred)**
```
Terminal Value = FCF(2029) × (1 + g) / (WACC - g)

Where:
- FCF(2029) = Final year unlevered FCF from model
- g = Perpetual growth rate (typically 2.0-3.0%)
  - Should not exceed long-term GDP growth
  - Use 2.5% as base case

Example:
FCF(2029) = $500M
g = 2.5%
WACC = 10.8%

Terminal Value = $500M × (1.025) / (0.108 - 0.025)
Terminal Value = $512.5M / 0.083 = $6,175M
```

**Method 2: Exit Multiple (Alternative)**
```
Terminal Value = EBITDA(2029) × Exit Multiple

Where:
- Exit Multiple = Current peer trading median (e.g., 12-15x EBITDA)

Example:
EBITDA(2029) = $800M
Exit Multiple = 13x

Terminal Value = $800M × 13x = $10,400M
```

**Choose one method or average both.**
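
Before averaging, it is worth checking what each method implies about the other. The sketch below uses the example inputs above to back out the exit multiple implied by perpetuity growth and the growth rate implied by the exit multiple; the function names are illustrative assumptions.

```python
def tv_perpetuity(fcf, g, wacc):
    """Perpetuity growth terminal value (hypothetical helper)."""
    if g >= wacc:
        raise ValueError("g must be below WACC")
    return fcf * (1 + g) / (wacc - g)


def implied_growth(tv, fcf, wacc):
    """Solve TV = FCF * (1 + g) / (WACC - g) for g (hypothetical helper)."""
    return (tv * wacc - fcf) / (tv + fcf)


fcf_2029, ebitda_2029, wacc = 500, 800, 0.108
tv_growth = tv_perpetuity(fcf_2029, 0.025, wacc)
tv_exit = ebitda_2029 * 13

implied_multiple = tv_growth / ebitda_2029
g_from_exit = implied_growth(tv_exit, fcf_2029, wacc)
print(f"Implied exit multiple: {implied_multiple:.1f}x")  # Implied exit multiple: 7.7x
print(f"Implied growth at 13x: {g_from_exit:.1%}")        # Implied growth at 13x: 5.7%
```

With these inputs, a 13x exit multiple implies perpetual growth well above the 2.0-3.0% range, so a gap this wide is better explained than averaged away.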

#### C. Discount Cash Flows to Present Value

```
PV of Projected FCF = Σ [FCFt / (1 + WACC)^t] for t = 1 to 5

Example:
Year    FCF      Discount    PV of FCF
        ($M)     Factor      ($M)
2025    $250     1/(1.108)^1 = 0.9026    $226
2026    $320     1/(1.108)^2 = 0.8147    $261
2027    $390     1/(1.108)^3 = 0.7353    $287
2028    $450     1/(1.108)^4 = 0.6636    $299
2029    $500     1/(1.108)^5 = 0.5988    $299
                              Total PV:  $1,372M

PV of Terminal Value = Terminal Value / (1 + WACC)^5
PV of Terminal Value = $6,175M / (1.108)^5 = $6,175M × 0.5988 = $3,697M

Enterprise Value = $1,372M + $3,697M = $5,069M
```
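
The discounting step can be sketched as follows, carrying full precision so rounded discount factors do not accumulate error. It assumes end-of-year cash flows, as the formula above does; the function name is an illustrative assumption.

```python
def enterprise_value(fcfs, wacc, g):
    """Return (PV of FCF, PV of terminal value, EV); hypothetical helper."""
    # Assumption: cash flows arrive at year end, so year t is discounted t full periods
    pv_fcf = sum(f / (1 + wacc) ** t for t, f in enumerate(fcfs, start=1))
    terminal_value = fcfs[-1] * (1 + g) / (wacc - g)
    pv_tv = terminal_value / (1 + wacc) ** len(fcfs)
    return pv_fcf, pv_tv, pv_fcf + pv_tv


pv_fcf, pv_tv, ev = enterprise_value([250, 320, 390, 450, 500], wacc=0.108, g=0.025)
print(f"PV of FCF: ${pv_fcf:,.0f}M")  # PV of FCF: $1,371M
print(f"PV of TV:  ${pv_tv:,.0f}M")   # PV of TV:  $3,698M
print(f"EV:        ${ev:,.0f}M")      # EV:        $5,069M
```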

#### D. Calculate Equity Value and Price Per Share

```
Enterprise Value                 $5,069M
- Net Debt (Debt - Cash)         ($450M)
+ Non-operating Assets           $0M
- Minority Interest              $0M
- Preferred Stock                $0M
= Equity Value                   $4,619M

Diluted Shares Outstanding       100M

Price Per Share = $4,619M / 100M = $46.19

Current Stock Price: $42.00
Implied Upside: 10.0%
```
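
The EV-to-equity bridge applies to every EV-based method, so it helps to write it once. This is a minimal sketch using the example figures above; the function and parameter names are illustrative assumptions.

```python
def price_per_share(ev, net_debt, diluted_shares,
                    non_operating=0, minority_interest=0, preferred=0):
    """Bridge EV to equity value per diluted share (hypothetical helper, $M)."""
    # Claims senior to common equity are subtracted; non-operating assets are added
    equity = ev - net_debt + non_operating - minority_interest - preferred
    return equity / diluted_shares


price = price_per_share(ev=5_069, net_debt=450, diluted_shares=100)
upside = price / 42.00 - 1
print(f"Price per share: ${price:.2f}")  # Price per share: $46.19
print(f"Implied upside: {upside:.1%}")   # Implied upside: 10.0%
```

A company with net cash has a negative `net_debt`, which raises equity value above EV.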

#### E. DCF Sensitivity Analysis **CRITICAL**

**Table 1: WACC vs. Terminal Growth Rate**

Create a 2-way sensitivity table:
```
Price Per Share ($)     Terminal Growth Rate
WACC        1.5%    2.0%    2.5%    3.0%    3.5%
9.0%        $52     $55     $59     $63     $68
9.5%        $48     $51     $54     $58     $62
10.0%       $45     $48     $51     $54     $57
10.5%       $42     $45     $47     $50     $53
11.0%       $40     $42     $44     $47     $50
11.5%       $38     $40     $42     $44     $47
12.0%       $36     $38     $40     $42     $44

Base Case: WACC = 10.8%, g = 2.5% → $46
Format as heatmap: Green (high values) → Yellow → Red (low values)
```
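
One way to generate this grid is to re-run the full DCF for each WACC and growth pair. The sketch below assumes the example FCFs, $450M net debt, and 100M diluted shares; the function name is an illustrative assumption.

```python
FCFS = [250, 320, 390, 450, 500]  # $M, 2025E-2029E
NET_DEBT, SHARES = 450, 100       # $M, millions of diluted shares


def dcf_price(wacc, g):
    """DCF price per share for one (WACC, g) pair (hypothetical helper)."""
    pv_fcf = sum(f / (1 + wacc) ** t for t, f in enumerate(FCFS, start=1))
    pv_tv = FCFS[-1] * (1 + g) / (wacc - g) / (1 + wacc) ** len(FCFS)
    return (pv_fcf + pv_tv - NET_DEBT) / SHARES


waccs = [0.09, 0.095, 0.10, 0.105, 0.11, 0.115, 0.12]
growths = [0.015, 0.02, 0.025, 0.03, 0.035]
grid = [[dcf_price(w, g) for g in growths] for w in waccs]

# Print one header row, then one row per WACC
print("WACC   " + "".join(f"{g:>7.1%}" for g in growths))
for w, row in zip(waccs, grid):
    print(f"{w:<7.1%}" + "".join(f"{p:>7.0f}" for p in row))
```

Changing WACC moves both the explicit-period PVs and the terminal value, so each cell needs the full recalculation rather than a terminal-value adjustment alone.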

**Table 2: Revenue CAGR vs. Terminal EBITDA Margin**
```
Price Per Share ($)     Terminal EBITDA Margin (2029E)
Revenue CAGR    28%     30%     32%     34%     36%
15%             $38     $42     $46     $50     $54
20%             $42     $46     $51     $56     $61
25%             $46     $51     $56     $62     $68
30%             $51     $56     $62     $68     $75
35%             $56     $62     $68     $75     $83

Base Case: Rev CAGR = 25%, EBITDA Margin = 32% → $56 (illustrative values;
in the live model, this cell must tie to the base-case DCF price per share)
```
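
This table requires re-projecting FCF for each pair of operating drivers. The sketch below is a simplified stand-in for the Task 2 model and will not reproduce the illustrative values above. It assumes a hypothetical $819.2M base revenue (so that 25% growth and a 32% margin give $800M of 2029 EBITDA), a 28% starting margin that ramps linearly, and a constant 62.5% FCF-to-EBITDA conversion ($500M / $800M).

```python
BASE_REVENUE = 819.2    # assumption: base-year revenue, $M
START_MARGIN = 0.28     # assumption: margin ramps linearly from here
FCF_CONVERSION = 0.625  # assumption: constant FCF / EBITDA
WACC, G, NET_DEBT, SHARES, YEARS = 0.108, 0.025, 450, 100, 5


def project_fcfs(cagr, terminal_margin):
    """Project FCF for each year from revenue growth and margin (hypothetical helper)."""
    fcfs = []
    for t in range(1, YEARS + 1):
        revenue = BASE_REVENUE * (1 + cagr) ** t
        margin = START_MARGIN + (terminal_margin - START_MARGIN) * t / YEARS
        fcfs.append(revenue * margin * FCF_CONVERSION)
    return fcfs


def price(cagr, terminal_margin):
    """DCF price per share for one (CAGR, margin) pair (hypothetical helper)."""
    fcfs = project_fcfs(cagr, terminal_margin)
    pv_fcf = sum(f / (1 + WACC) ** t for t, f in enumerate(fcfs, start=1))
    pv_tv = fcfs[-1] * (1 + G) / (WACC - G) / (1 + WACC) ** YEARS
    return (pv_fcf + pv_tv - NET_DEBT) / SHARES


margins = [0.28, 0.30, 0.32, 0.34, 0.36]
for cagr in [0.15, 0.20, 0.25, 0.30, 0.35]:
    print(f"{cagr:<6.0%}" + "".join(f"{price(cagr, m):>7.0f}" for m in margins))
```

In practice, drive the grid from the model's own FCF build so that taxes, CapEx, and NWC respond to each scenario.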

### Step 3: Comparable Companies Analysis

#### A. Select Comparable Companies

**Selection Criteria:**
- Same industry/sector (primary requirement)
- Similar business model
- Comparable size (market cap, revenue)
- Similar growth profile
- Similar geographies

**Identify 5-10 peer companies:**
1. [Peer 1] - Direct competitor
2. [Peer 2] - Direct competitor
3. [Peer 3] - Adjacent player
4. [Peer 4] - Similar business model
5. [Peer 5] - Regional competitor
6. [Add 3-5 more]

**Document rationale for each peer selected.**

#### B. Gather Peer Financial Data

**For each comparable, gather:**
- Current stock price
- Shares outstanding (diluted)
- Market capitalization
- Total debt and cash (for EV calculation)
- Enterprise value
- LTM (Last Twelve Months) financials:
  - Revenue
  - EBITDA
  - EBIT
  - Net Income
- NTM (Next Twelve Months) consensus estimates
- Revenue growth rate
- EBITDA margin

**Data sources:**
- FactSet, CapitalIQ, Bloomberg (preferred)
- Company 10-Ks/10-Qs for actuals
- Consensus estimates from Yahoo Finance, Seeking Alpha (if pro tools unavailable)

#### C. Calculate Valuation Multiples

**For each peer, calculate:**
```
EV/Revenue (LTM) = Enterprise Value / LTM Revenue
EV/Revenue (NTM) = Enterprise Value / NTM Revenue (est.)
EV/EBITDA (LTM) = Enterprise Value / LTM EBITDA
EV/EBITDA (NTM) = Enterprise Value / NTM EBITDA (est.)
P/E (NTM) = Market Cap / NTM Net Income (est.)
```
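
The formulas above can be sketched for a single peer as follows. All peer figures and names are hypothetical, EV is simplified to market cap plus debt minus cash, and non-positive denominators are assumed to be reported as not meaningful (`None`).

```python
def ratio(numerator, denominator):
    """Return the multiple, or None when the denominator is not positive."""
    return numerator / denominator if denominator > 0 else None


def peer_multiples(p):
    """Compute trading multiples for one peer (hypothetical helper, $M)."""
    market_cap = p["price"] * p["diluted_shares"]
    # Assumption: no minority interest or preferred stock in EV
    ev = market_cap + p["debt"] - p["cash"]
    return {
        "EV/Revenue LTM": ratio(ev, p["revenue_ltm"]),
        "EV/Revenue NTM": ratio(ev, p["revenue_ntm"]),
        "EV/EBITDA LTM": ratio(ev, p["ebitda_ltm"]),
        "EV/EBITDA NTM": ratio(ev, p["ebitda_ntm"]),
        "P/E NTM": ratio(market_cap, p["net_income_ntm"]),  # equity-level multiple
    }


# Hypothetical peer
peer = {
    "price": 50, "diluted_shares": 200, "debt": 1_500, "cash": 500,
    "revenue_ltm": 2_750, "revenue_ntm": 3_125,
    "ebitda_ltm": 800, "ebitda_ntm": 880, "net_income_ntm": 400,
}
multiples = peer_multiples(peer)
print(multiples["EV/EBITDA NTM"])  # 12.5
```

EV pairs with pre-interest metrics (revenue, EBITDA), while market cap pairs with net income.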

#### D. Create Comparable Companies Table (MANDATORY FORMAT)

```
COMPARABLE COMPANIES ANALYSIS

Company      Ticker  Mkt Cap  EV/Rev  EV/Rev  EV/EBITDA  EV/EBITDA  P/E   Rev     EBITDA
                     ($B)     LTM     NTM     LTM        NTM        NTM   Growth  Margin
Peer A       PRA     45.2     3.5x    3.2x    15.2x      13.8x      25x   18%     23%
Peer B       PRB     32.8     3.2x    2.9x    14.1x      12.5x      22x   15%     23%
Peer C       PRC     28.5     2.8x    2.6x    12.8x      11.2x      20x   12%     22%
Peer D       PRD     52.1     4.1x    3.7x    17.5x      15.2x      29x   22%     23%
Peer E       PRE     38.9     3.6x    3.3x    15.8x      14.1x      25x   17%     23%
Peer F       PRF     41.2     3.7x    3.4x    16.1x      13.9x      26x   19%     23%
Peer G       PRG     35.5     3.3x    3.0x    14.5x      12.8x      23x   16%     22%

[Target]     TRGT    38.0     3.4x    3.1x    14.8x      13.0x      24x   17%     23%

STATISTICAL SUMMARY
Maximum              52.1     4.1x    3.7x    17.5x      15.2x      29x   22%     23%
75th Percentile      45.2     3.7x    3.4x    16.1x      14.1x      26x   19%     23%
Median               38.9     3.5x    3.2x    15.2x      13.8x      25x   17%     23%
25th Percentile      32.8     3.2x    2.9x    14.1x      12.5x      22x   15%     22%
Minimum              28.5     2.8x    2.6x    12.8x      11.2x      20x   12%     22%

Note: Market data as of [Date]. LTM = Last Twelve Months. NTM = Next Twelve Months.
Source: FactSet, company filings, [Analyst] estimates.
```

**CRITICAL**: The statistical summary (max/75th/median/25th/min) is MANDATORY.
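
The summary rows can be computed per column, as in this minimal sketch for EV/EBITDA (NTM). It assumes the exclusive quartile method, which matches the example table for these seven peers; the function name is an illustrative assumption.

```python
import statistics


def summarize(values):
    """Max/75th/median/25th/min for one comps column (hypothetical helper)."""
    # Assumption: exclusive quartiles, the same convention as Excel's QUARTILE.EXC
    q1, median, q3 = statistics.quantiles(values, n=4, method="exclusive")
    return {"max": max(values), "p75": q3, "median": median,
            "p25": q1, "min": min(values)}


# Peers A-G only; the target is excluded from its own benchmark
ev_ebitda_ntm = [13.8, 12.5, 11.2, 15.2, 14.1, 13.9, 12.8]
stats = summarize(ev_ebitda_ntm)
print(stats["p25"], stats["median"], stats["p75"])  # 12.5 13.8 14.1
```

Excel's `QUARTILE.INC` would give 12.65x and 14.0x for the same column, so state which convention the Comps tab uses.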

#### E. Apply Multiples to Target Company

**Choose primary multiple (typically EV/EBITDA for mature companies):**

```
Target Company NTM EBITDA = $550M (from financial model)

Apply Median Peer Multiple:
Peer Median EV/EBITDA (NTM) = 13.8x
Implied EV = $550M × 13.8x = $7,590M

Apply 25th Percentile (Conservative):
25th Percentile EV/EBITDA (NTM) = 12.5x
Implied EV = $550M × 12.5x = $6,875M

Apply 75th Percentile (Optimistic):
75th Percentile EV/EBITDA (NTM) = 14.1x
Implied EV = $550M × 14.1x = $7,755M

Valuation Range (Comps): $6,875M - $7,755M
Midpoint: $7,315M

Convert to Equity Value:
Implied EV (Median)        $7,590M
- Net Debt                 ($450M)
= Implied Equity Value     $7,140M

Shares Outstanding         100M
Implied Price/Share        $71.40
```
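
The same bridge gives per-share values for the 25th and 75th percentile cases, which set the low and high ends of the comps range. This is a minimal sketch using the example inputs above; the names are illustrative assumptions.

```python
def implied_price(ebitda, multiple, net_debt, shares):
    """Per-share value from an EV/EBITDA multiple (hypothetical helper, $M)."""
    return (ebitda * multiple - net_debt) / shares  # EV less net debt, per share


cases = {"25th percentile": 12.5, "Median": 13.8, "75th percentile": 14.1}
prices = {name: implied_price(550, m, net_debt=450, shares=100)
          for name, m in cases.items()}

for name, p in prices.items():
    print(f"{name}: ${p:.2f}")
# 25th percentile: $64.25
# Median: $71.40
# 75th percentile: $73.05
```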

**Justify Premium/Discount:**
- Target is growing 17% vs. peer median 17% → In-line
- Target EBITDA margin 23% vs. peer median 23% → In-line
- Target market position → [Justify premium/discount]
- **Conclusion**: Apply median multiple (no adjustment)

### Step 4: Precedent Transactions (Optional)

**Note**: Include this step only if M&A is relevant for this sector/company.

#### A. Identify Relevant Transactions

**Search for 5-10 M&A deals:**
- Same industry, last 3-5 years
- Similar size (0.5x to 2x target's size)
- Announced and closed deals

**Example:**
```
PRECEDENT TRANSACTIONS ANALYSIS

Date     Target        Acquirer      Deal     EV/Rev  EV/EBITDA  Premium  Rationale
                                    Value($B)  LTM     LTM
Q1 2024  Comp A       Strategic      $5.2B    4.2x    16.5x      35%      Consolidation
Q3 2023  Comp B       PE Firm        $3.8B    3.8x    14.2x      28%      Platform
Q4 2023  Comp C       Strategic      $4.5B    4.0x    15.8x      32%      Geographic
Q2 2023  Comp D       Strategic      $6.1B    4.5x    17.2x      38%      Strategic fit
Q1 2023  Comp E       PE Firm        $3.2B    3.5x    13.5x      25%      Carve-out

Median                                        4.0x    15.8x      32%

Source: CapitalIQ, company filings, press releases.
```

#### B. Apply to Target Company

```
Target Company LTM EBITDA = $500M
Precedent Median EV/EBITDA (LTM) = 15.8x

Implied EV (Precedent) = $500M × 15.8x = $7,900M

Note: Precedent multiples are typically 10-20% higher than trading comps
because they include a control premium and expected synergies.
```
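
The implied EV still needs the net debt bridge before it can be compared with a share price. This is a minimal sketch using the example deal multiples, $450M net debt, and 100M shares; using the lowest and highest deal multiples as the range is an assumption.

```python
import statistics

deal_multiples = [16.5, 14.2, 15.8, 17.2, 13.5]  # EV/EBITDA (LTM), Comps A-E
ltm_ebitda, net_debt, shares = 500, 450, 100     # $M, $M, millions

# Assumption: low/high are the minimum and maximum deal multiples
cases = {
    "low": min(deal_multiples),
    "base": statistics.median(deal_multiples),
    "high": max(deal_multiples),
}
# Subtract net debt from the implied EV, then divide by diluted shares
per_share = {k: (ltm_ebitda * m - net_debt) / shares for k, m in cases.items()}

for case, value in per_share.items():
    print(f"{case}: ${value:.2f}")
# low: $63.00
# base: $74.50
# high: $81.50
```

The multiple and the metric should cover the same period: LTM deal multiples apply to LTM EBITDA.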

### Step 5: Valuation Reconciliation

#### A. Create Valuation Summary Table

```
VALUATION SUMMARY

Method                  Low     Base    High    Weight  Weighted Value
DCF Analysis            $42     $46     $51     50%     $23.00
Trading Comps (NTM)     $64     $71     $78     40%     $28.40
Precedent Trans.        $70     $79     $88     10%     $7.90
                                                        -------
Weighted Average Target                         100%    $59.30

Rounded Price Target: $59.00

Current Price (as of [Date]):    $42.00
Upside to Target:                40% ($59.00 / $42.00 - 1)
```

#### B. Determine Weighting Rationale

**Typical Weighting:**
- DCF: 40-60% (higher when forecasts reliable)
- Trading Comps: 25-40% (reflects market sentiment)
- Precedent Trans: 10-25% (lower unless M&A likely)

**For this example:**
- DCF 50%: High confidence in projections
- Comps 40%: Robust peer set
- Precedent 10%: M&A unlikely near-term

#### C. Create Valuation Football Field Chart

```
VALUATION FOOTBALL FIELD

Method                  Low ◄────────── Range ──────────► High

DCF Analysis            $42 ▓▓▓▓▓▓▓▓▓▓▓▓▓▓▓▓▓ $51

Trading Comps (NTM)     $64 ▓▓▓▓▓▓▓▓▓▓▓▓▓▓▓▓▓▓▓▓▓ $78

Precedent Trans.        $70 ▓▓▓▓▓▓▓▓▓▓▓▓▓▓▓▓▓▓▓▓▓▓▓ $88
                                          ↑
                                    Current: $42
─────────────────────────────────────────────────────────
Valuation Range         $42                          $88
Price Target: $59 (weighted average)

Color code:
- DCF: Blue
- Trading Comps: Green
- Precedent Trans: Orange
- Vertical line at current price: Red dashed
- Vertical line at target: Black solid
```
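
The weighted target and the chart's end points can come from one data structure, which keeps the summary table and football field in sync. This is a minimal sketch: the low, base, and high values and the weights come from the valuation summary table above, and the names are illustrative.

```python
import math

# method: ((low, base, high), weight)
methods = {
    "DCF": ((42, 46, 51), 0.50),
    "Trading Comps": ((64, 71, 78), 0.40),
    "Precedent": ((70, 79, 88), 0.10),
}
assert math.isclose(sum(w for _, w in methods.values()), 1.0), "weights must sum to 100%"

target = round(sum(prices[1] * w for prices, w in methods.values()))
range_low = min(prices[0] for prices, _ in methods.values())
range_high = max(prices[2] for prices, _ in methods.values())

print(f"Price target: ${target}")        # Price target: $59
print(f"Upside: {target / 42 - 1:.1%}")  # Upside: 40.5%
```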

#### D. Scenario-Based Valuations

```
VALUATION BY SCENARIO

Scenario    Probability  Revenue  EBITDA    DCF      Comps    Weighted
                        CAGR     Margin    Value    Multiple  Avg
Bear Case   20%         18%      28%       $38      11.5x     $42
Base Case   60%         25%      32%       $46      13.8x     $59
Bull Case   20%         32%      36%       $58      16.0x     $82

Expected Value (probability-weighted): $59
```
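
The bull/bear skew can be checked with a short sketch using the scenario values above; the variable names and the upside-to-downside comparison against the base case are illustrative assumptions.

```python
import math

# scenario: (probability, weighted average value per share)
scenarios = {"Bear": (0.20, 42), "Base": (0.60, 59), "Bull": (0.20, 82)}
assert math.isclose(sum(p for p, _ in scenarios.values()), 1.0)

base = scenarios["Base"][1]
upside = scenarios["Bull"][1] - base    # distance from base to bull
downside = base - scenarios["Bear"][1]  # distance from base to bear

print(upside, downside)  # 23 17
```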

### Step 6: Final Price Target & Recommendation

```
═══════════════════════════════════════════════════════════
INVESTMENT RECOMMENDATION
═══════════════════════════════════════════════════════════

Current Price:          $42.00 (as of [Date])
Price Target:           $59.00 (12-month)
Upside/(Downside):      +40.5%

Rating:                 BUY / OUTPERFORM

Valuation Methodology:  Based on weighted average of DCF (50%),
                       trading comparables (40%), and precedent
                       transactions (10%).

Time Horizon:          12 months

───────────────────────────────────────────────────────────
KEY INVESTMENT CATALYSTS
───────────────────────────────────────────────────────────

1. New Product Launch (Q2 2025)
   - Expected to drive 15-20% revenue acceleration
   - Already seeing strong pre-orders

2. Margin Expansion (FY2025-2026)
   - Operating leverage from scale
   - Path to 35% EBITDA margin (from current 28%)

3. Market Share Gains (Ongoing)
   - Taking share from legacy competitors
   - Net Promoter Score improvement

4. International Expansion (H2 2025)
   - Entry into European markets
   - Potential $200M incremental revenue opportunity

5. Potential M&A Target (12-18 months)
   - Strategic fit for larger players
   - Precedent transactions suggest 30-40% premium

───────────────────────────────────────────────────────────
KEY RISKS TO PRICE TARGET
───────────────────────────────────────────────────────────

Downside Risks:
1. Competitive Pressure (High probability, -15% impact)
   - New entrant launched competing product
   - Could pressure pricing and market share

2. Execution Risk (Medium probability, -10% impact)
   - New product launch delays or underperformance
   - Management turnover

3. Macro Slowdown (Medium probability, -20% impact)
   - Economic recession would impact customer spending
   - Operating leverage would reverse

4. Regulatory Risk (Low probability, -25% impact)
   - Potential new regulations in key market
   - Would increase compliance costs

Upside Risks:
1. M&A Bid (Low probability, +35% impact)
   - Strategic acquirer pays control premium

2. Beat-and-Raise (Medium probability, +10% impact)
   - Consistent outperformance vs. estimates

═══════════════════════════════════════════════════════════
```

---

## Quality Standards

### DCF Quality Checks
- [ ] WACC properly calculated with documented components
- [ ] Terminal value reasonable (< 70% of total enterprise value)
- [ ] Sensitivity analysis covers realistic ranges (±200-300bps for WACC, ±100bps for terminal growth)
- [ ] Unlevered FCF properly calculated from EBIT
- [ ] Enterprise to equity value bridge correct
- [ ] Share count is diluted shares, not basic

### Comparables Quality Checks
- [ ] 5-10 comparable companies selected
- [ ] Peer selection defensible (document why each peer was chosen)
- [ ] Statistical summary included (max/75th/median/25th/min) - MANDATORY
- [ ] Multiple selection appropriate (EV/EBITDA for mature, EV/Revenue for high-growth)
- [ ] Premium/discount justified with specific factors
- [ ] Data sourced properly with dates noted

### Overall Valuation Quality Checks
- [ ] At least 2 valuation methods used (DCF + Comps minimum)
- [ ] Weighting explained and appropriate
- [ ] Valuation range provided (low/base/high), not just point estimate
- [ ] Scenarios analyzed (Bull/Base/Bear)
- [ ] Sanity checks performed (see below)
- [ ] All assumptions documented with rationale

---

## Sanity Checks

**Always perform these validation checks:**

1. **Historical Multiple Check**
   - Is implied multiple in line with company's historical trading range?
   - If not, explain why

2. **Peer Comparison**
   - Is premium/discount vs. peers justified by fundamentals?
   - Check: growth, margins, market position

3. **Implied Growth Check**
   - What growth is market pricing in at current price?
   - Is that reasonable given company trajectory?

4. **Market Cap Reasonableness**
   - Does total market cap make sense given company size and peers?
   - Would company be too large/small relative to industry?

5. **Terminal Value Check**
   - Is terminal value < 60-70% of total enterprise value?
   - If > 70%, projections may not be long enough

6. **WACC Reasonableness**
   - Is WACC 8-14% range for typical companies?
   - Tech/high-growth: 10-14%
   - Mature/stable: 7-10%

7. **Implied Returns Check**
   - What IRR does the move from current price to target imply over 12 months?
   - Is that consistent with recommendation rating?
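
Checks 3, 5, and 7 are arithmetic and can be automated. This minimal sketch uses the running example; it assumes the implied growth check solves for the perpetual growth rate that justifies the current price while holding the explicit FCFs and WACC fixed (a simple reverse DCF), and that no dividends are paid.

```python
fcfs = [250, 320, 390, 450, 500]  # $M, 2025E-2029E
wacc, g, net_debt, shares = 0.108, 0.025, 450, 100
current_price, target_price = 42.00, 59.00

n = len(fcfs)
pv_fcf = sum(f / (1 + wacc) ** t for t, f in enumerate(fcfs, start=1))
pv_tv = fcfs[-1] * (1 + g) / (wacc - g) / (1 + wacc) ** n

# Check 3 (assumption: reverse DCF on terminal growth only)
market_ev = current_price * shares + net_debt
required_tv = (market_ev - pv_fcf) * (1 + wacc) ** n  # TV the market price requires
implied_g = (required_tv * wacc - fcfs[-1]) / (required_tv + fcfs[-1])

# Check 5: share of EV coming from the terminal value
tv_share = pv_tv / (pv_fcf + pv_tv)

# Check 7 (assumption: no dividends, so the 12-month IRR is the price return)
irr = target_price / current_price - 1

print(f"Implied growth: {implied_g:.1%}")  # Implied growth: 1.5%
print(f"TV share of EV: {tv_share:.0%}")   # TV share of EV: 73%
print(f"12-month IRR: {irr:.1%}")          # 12-month IRR: 40.5%
```

On these inputs the terminal value share is above the 70% threshold, so the write-up would need to extend the projection period or justify the exception.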

---

## Output Files

Create the following deliverables:

### 1. Valuation Analysis Document
**File**: `[Company]_Valuation_Analysis_[Date].md` (written analysis)

**Contents** (4-6 pages):
- Executive summary with price target
- DCF analysis (1 page) with sensitivity table
- Comparable companies analysis (1 page) with statistical summary
- Precedent transactions (0.5 page) if applicable
- Valuation summary and football field (0.5 page)
- Investment recommendation (1 page)
- Key catalysts and risks (1 page)

### 2. Excel Valuation Tabs
**Add to Task 2's financial model file:** `[Company]_Financial_Model_[Date].xlsx`

**IMPORTANT**: Do NOT create a separate Excel file. Add these tabs to the existing financial model from Task 2. This keeps all quantitative data in one place.

**Tabs to add:**
- DCF tab with full calculations
- Sensitivity analysis tab
- Comps tab with peer data
- Precedent transactions tab (if applicable)
- Valuation summary tab

---

## Success Criteria

A successful valuation analysis should:
1. Use at least 2 methods (DCF + Comps minimum)
2. Include comprehensive DCF sensitivity analysis (2-way tables)
3. Include a statistical summary in comps (max/75th/median/25th/min)
4. Provide a valuation range (low/base/high), not just a point estimate
5. Document all key assumptions with clear rationale
6. Perform sanity checks
7. Arrive at a defensible price target
8. Provide a clear buy/hold/sell recommendation
9. Identify 3-5 key catalysts
10. Identify 3-5 key risks
11. Be auditable and transparent

---

## Next Steps

After completing Task 3, the valuation analysis will be used for:
- **Task 4 (Charts)**: Create DCF sensitivity heatmaps, valuation football field, scenario comparison charts
- **Task 5 (Report Assembly)**: Integrate valuation analysis into final report

The price target and rating from this task are the foundation of the investment recommendation in the final equity research report.
