# Task 4: Chart Generation - Detailed Workflow

This document provides step-by-step instructions for executing Task 4 (Chart Generation) of the initiating-coverage skill.

## Task Overview

**Purpose**: Generate 25-35 professional financial charts for the report.

**Prerequisites**: ⚠️ Verify before starting
- **Required**: Company research from Task 1
  - Company history, milestones (for timeline charts)
  - Management team, org structure (for org charts)
  - Product portfolio (for product charts)
  - Customer segmentation (for customer charts)
  - Competitive landscape (for competitive positioning charts)
  - TAM analysis (for market size charts)
- **Required**: Financial model from Task 2
  - Revenue by product/geography data
  - Margin trends
  - Scenario comparison data
- **Required**: Valuation analysis from Task 3
  - DCF sensitivity table
  - Comparable companies data
  - Valuation ranges
- **Required**: External market data
  - Historical stock price data (Yahoo Finance, Bloomberg)
  - Historical valuation multiples (optional for chart 34)

**⚠️ CRITICAL: DO NOT START THIS TASK UNLESS TASKS 1, 2, AND 3 ARE COMPLETE**

This task requires outputs from all three previous tasks. Starting without them will result in incomplete charts.

**IF ANY OF TASKS 1, 2, OR 3 ARE NOT COMPLETE**: Stop immediately and inform the user which tasks need to be completed first. The specific requirements are:
- Task 1: Company research document (for 9 charts)
- Task 2: Financial model with all 6 tabs (for 8 charts)
- Task 3: Valuation tabs added to the model (for 6 charts)
- External data access (for 2 charts)

Do not attempt to create placeholder charts or skip charts due to missing data.

**Output**: 25-35 Professional Chart Files (PNG/JPG, 300 DPI)

---

## Input Verification

**BEFORE STARTING - CHECK ALL PREREQUISITES:**

### Task 1 Verification (Company Research)
- [ ] Task 1 complete? (Company research document exists)
- [ ] Company history and milestones documented? (for charts 05, 06)
- [ ] Management team and org structure described? (for chart 07)
- [ ] Product portfolio detailed? (for chart 08)
- [ ] Customer segmentation analyzed? (for chart 09)
- [ ] Competitive landscape mapped? (for charts 16, 17, 18)
- [ ] TAM sizing completed? (for chart 15)

### Task 2 Verification (Financial Model)
- [ ] Task 2 complete? (Financial model Excel file exists)
- [ ] Revenue by product breakdown available? (for chart 03 ⭐)
- [ ] Revenue by geography breakdown available? (for chart 04 ⭐)
- [ ] Historical + projected financials complete? (for charts 02, 10, 11, 12)
- [ ] Scenario analysis (Bull/Base/Bear) complete? (for chart 14)
- [ ] Operating metrics available? (for chart 13)

### Task 3 Verification (Valuation)
- [ ] Task 3 complete? (Valuation tabs added to model)
- [ ] DCF sensitivity matrix exists? (for chart 28 ⭐)
- [ ] DCF calculation details available? (for chart 29)
- [ ] Comparable companies data collected? (for charts 30, 31)
- [ ] Valuation ranges calculated? (for chart 32 ⭐)

### External Data Verification
- [ ] Can access historical stock price data? (Yahoo Finance, Bloomberg for chart 01)
- [ ] Can access historical valuation data? (Optional, for chart 34)

**IF ANY VERIFICATION FAILS**:
- Missing Task 1? → Complete Task 1 (Company Research) first
- Missing Task 2? → Complete Task 2 (Financial Modeling) first
- Missing Task 3? → Complete Task 3 (Valuation Analysis) first
- Missing external data? → Gather from Yahoo Finance, Bloomberg, or similar sources
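
The Task 2 and Task 3 checks can be partly automated by looking at the workbook's tab names. A minimal sketch, assuming the tabs are named as in the Data Source Mapping section; `REQUIRED_TABS` and `find_missing_tabs` are hypothetical names, and the list covers only the tabs the charts read from:

```python
# Assumption: tab names match the Data Source Mapping section.
# Adjust these to the actual workbook.
REQUIRED_TABS = {
    'Task 2': ['Revenue Model', 'Income Statement',
               'Cash Flow Statement', 'Scenarios'],
    'Task 3': ['DCF', 'Sensitivity Analysis',
               'Comparable Companies', 'Valuation Summary'],
}


def find_missing_tabs(sheet_names):
    """Hypothetical helper: return {task: [missing tabs]} for incomplete tasks."""
    # Compare case-insensitively and ignore stray whitespace in tab names
    present = {name.strip().lower() for name in sheet_names}
    missing = {}
    for task, tabs in REQUIRED_TABS.items():
        absent = [tab for tab in tabs if tab.lower() not in present]
        if absent:
            missing[task] = absent
    return missing
```

Pass it `pd.ExcelFile(path).sheet_names`. A non-empty result names the task to send the user back to; an empty result only shows that the tabs exist, not that they are filled in.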

---

## Chart Requirements: 25 Required + 10 Optional

**IMPORTANT**: Task 5 (Report Assembly) will embed **ALL charts created** throughout the report. The report targets 1 chart every 200-300 words, so the chart set must cover every analytical section.

### 4 MANDATORY Charts (Non-Negotiable) ⭐

These 4 charts count toward the 25 required charts and MUST be present:

1. **chart_03**: Revenue by Product/Segment - Stacked Area Chart ⭐
2. **chart_04**: Revenue by Geography - Stacked Bar Chart ⭐
3. **chart_28**: DCF Sensitivity Analysis - 2-Way Heatmap ⭐
4. **chart_32**: Valuation Football Field - Horizontal Bar Chart ⭐

### 25 REQUIRED Charts (Complete Set)

Create all 25 of these charts. Each has a specific purpose in Task 5:

**Investment Summary Section (1 chart):**
- chart_01: Stock Price Performance (12-24 months)

**Financial Performance Section (6 charts):**
- chart_02: Revenue Growth Trajectory
- chart_03: Revenue by Product - Stacked Area ⭐ MANDATORY
- chart_04: Revenue by Geography - Stacked Bar ⭐ MANDATORY
- chart_10: Gross Margin Evolution
- chart_11: EBITDA Margin Progression
- chart_12: Free Cash Flow Trend

**Company 101 Section (7 charts):**
- chart_05: Company Overview/Timeline
- chart_06: Key Milestones Timeline
- chart_07: Organizational Structure
- chart_08: Product Portfolio Overview
- chart_09: Customer Segmentation
- chart_15: Market Size Evolution (TAM)
- chart_16: Competitive Positioning Matrix

**Competitive & Market Section (2 charts):**
- chart_17: Market Share Breakdown
- chart_18: Competitive Benchmarking

**Scenario Analysis Section (2 charts):**
- chart_13: Operating Metrics Dashboard
- chart_14: Scenario Comparison (Bull/Base/Bear)

**Valuation Section (7 charts):**
- chart_28: DCF Sensitivity Heatmap ⭐ MANDATORY
- chart_29: DCF Valuation Waterfall
- chart_30: Trading Comps Scatter Plot
- chart_31: Peer Multiples Comparison
- chart_32: Valuation Football Field ⭐ MANDATORY
- chart_33: Price Target Scenarios
- chart_34: Historical Valuation Multiples

**Total: 25 Required Charts**

### 10 OPTIONAL Charts (For 30-35 Range)

Add these for greater visual density and storytelling (reach 26-35 total):

- chart_19: Customer Acquisition Trends
- chart_20: Unit Economics Evolution
- chart_21: Product Roadmap Timeline
- chart_22: Geographic Expansion Map
- chart_23: R&D Investment Trends
- chart_24: Sales & Marketing Efficiency
- chart_25: Working Capital Trends
- chart_26: Debt Maturity Schedule
- chart_27: Ownership Structure
- chart_35: Analyst Price Target Distribution

**Total Range: 25-35 Charts (25 required + 0-10 optional)**
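
One way to decide how many optional charts to add is to work back from the expected report length. A rough sketch, assuming the looser end of the density target (300 words per chart); `charts_for_report` is hypothetical, and the word count is the 10,000-word minimum for the Task 5 report:

```python
import math

MIN_CHARTS, MAX_CHARTS = 25, 35


def charts_for_report(word_count, words_per_chart=300):
    """Hypothetical helper: return (total charts, optional charts to add)."""
    # Assumption: default to the looser end of the 200-300 word target
    needed = math.ceil(word_count / words_per_chart)
    # Clamp to the allowed 25-35 range
    total = min(max(needed, MIN_CHARTS), MAX_CHARTS)
    return total, total - MIN_CHARTS


print(charts_for_report(10000))  # (34, 9)
```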

---

## Data Source Mapping for Required Charts

Each required chart draws its data from one of the following sources:

### From Task 1 (Company Research) - 9 charts
- chart_05: Company Overview → Task 1: Company Overview section
- chart_06: Key Milestones → Task 1: Company History section
- chart_07: Org Structure → Task 1: Management Team section
- chart_08: Product Portfolio → Task 1: Products & Services section
- chart_09: Customer Segmentation → Task 1: Customers & Go-to-Market section
- chart_15: Market Size Evolution → Task 1: Market Opportunity (TAM) section
- chart_16: Competitive Positioning → Task 1: Competitive Landscape section
- chart_17: Market Share → Task 1: Competitive Landscape section
- chart_18: Competitive Benchmarking → Task 1: Competitive Landscape section

### From Task 2 (Financial Model) - 8 charts
- chart_02: Revenue Growth → Income Statement tab (Revenue row)
- chart_03: Revenue by Product ⭐ → Revenue Model tab (Product breakdown)
- chart_04: Revenue by Geography ⭐ → Revenue Model tab (Geography breakdown)
- chart_10: Gross Margin → Income Statement tab (Gross Profit / Revenue)
- chart_11: EBITDA Margin → Income Statement tab (EBITDA / Revenue)
- chart_12: Free Cash Flow → Cash Flow Statement tab (CFO - CapEx)
- chart_13: Operating Metrics → Multiple tabs (Income Statement, Cash Flow)
- chart_14: Scenario Comparison → Scenarios tab (Bull/Base/Bear)
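
Charts 10, 11, and 12 plot series derived from model rows rather than the rows themselves. The formulas above might be coded as follows; the function names and the two-year figures are hypothetical, and the CapEx handling assumes the model may record it with either sign:

```python
def pct_of_revenue(values, revenue):
    """Margin in percent, e.g. Gross Profit / Revenue or EBITDA / Revenue."""
    return [round(v / r * 100, 1) for v, r in zip(values, revenue)]


def free_cash_flow(cfo, capex):
    """CFO - CapEx; abs() is an assumption that CapEx may be stored as negative."""
    return [c - abs(x) for c, x in zip(cfo, capex)]


# Hypothetical figures ($M)
revenue = [200, 250]
print(pct_of_revenue([120, 155], revenue))   # [60.0, 62.0]
print(free_cash_flow([50, 70], [-20, -25]))  # [30, 45]
```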

### From Task 3 (Valuation) - 6 charts
- chart_28: DCF Sensitivity ⭐ → Sensitivity Analysis tab
- chart_29: DCF Waterfall → DCF tab (Enterprise Value components)
- chart_30: Trading Comps Scatter → Comparable Companies tab
- chart_31: Peer Multiples → Comparable Companies tab
- chart_32: Valuation Football Field ⭐ → Valuation Summary tab
- chart_33: Price Target Scenarios → Valuation Summary tab (or calculate from scenarios)

### From External Sources - 2 charts
- chart_01: Stock Price Performance → Yahoo Finance, Bloomberg, Alpha Vantage
- chart_34: Historical Valuation Multiples → Yahoo Finance, Bloomberg (historical P/E, EV/EBITDA)

**IMPORTANT**: Creating all 25 required charts requires ALL three tasks (1, 2, 3) to be complete PLUS access to external data.

---

## Step-by-Step Chart Generation Workflow

### Step 1: Set Up Environment

**Install required libraries:**
```bash
pip install matplotlib seaborn pandas numpy plotly
```

**Create Python script header:**
```python
import matplotlib.pyplot as plt
import seaborn as sns
import pandas as pd
import numpy as np
from matplotlib.patches import Rectangle
import warnings
warnings.filterwarnings('ignore')

# Set global style
plt.style.use('seaborn-v0_8-darkgrid')
sns.set_palette("husl")

# Global settings
DPI = 300
FIGURE_WIDTH = 10
FIGURE_HEIGHT = 6
TITLE_FONT_SIZE = 14
AXIS_FONT_SIZE = 12
LABEL_FONT_SIZE = 10
```

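### Step 2: Extract Data from Model and Valuation

The numbers in this step are illustrative placeholders. Replace every value with the figures from the Task 2 model and Task 3 valuation tabs.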

#### A. Extract Revenue Data
```python
# Revenue by Product (from Task 2 model)
years = [2020, 2021, 2022, 2023, 2024, 2025, 2026, 2027, 2028, 2029]

# Extract from Excel or define manually from model
product_a = [100, 120, 145, 175, 210, 252, 302, 363, 435, 522]
product_b = [80, 95, 115, 138, 165, 198, 238, 285, 342, 411]
product_c = [50, 62, 78, 98, 122, 153, 191, 239, 299, 374]
product_d = [30, 38, 48, 61, 77, 97, 122, 153, 191, 239]

# Revenue by Geography
north_america = [150, 180, 220, 265, 320, 384, 461, 553, 664, 797]
europe = [80, 95, 115, 140, 170, 204, 245, 294, 353, 423]
asia_pacific = [40, 50, 63, 80, 101, 127, 159, 199, 249, 311]
rest_of_world = [20, 25, 32, 40, 51, 64, 80, 100, 125, 156]
```

#### B. Extract Margin Data
```python
# Margin evolution
gross_margin = [58.0, 59.2, 60.5, 61.8, 63.0, 64.5, 66.0, 67.0, 67.5, 68.0]
ebitda_margin = [12.0, 15.5, 18.8, 22.0, 25.0, 28.0, 30.5, 32.0, 33.0, 34.0]
fcf_margin = [8.0, 11.0, 14.5, 18.0, 21.0, 24.0, 26.5, 28.0, 29.0, 30.0]
```
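
Reading series from the workbook avoids retyping errors and keeps charts auditable. A sketch that assumes a simple layout (line-item labels in the first column, year headers such as `2024A` or `2025E` in the first row); `extract_row` and the sample sheet are hypothetical:

```python
import pandas as pd


def extract_row(sheet, label, years):
    """Hypothetical helper: return one model row as floats for the given years."""
    # Assumption: labels sit in the first column, year headers in the header row
    labels = sheet.iloc[:, 0].astype(str).str.strip()
    matches = sheet[labels == label]
    if len(matches) != 1:
        raise ValueError(f'Expected one row labeled {label!r}, found {len(matches)}')
    # Map '2024', '2024A', and '2025E' style headers to a bare year string
    columns = {str(col).rstrip('AE'): col for col in sheet.columns[1:]}
    return [float(matches[columns[str(year)]].iloc[0]) for year in years]


# Hypothetical sheet standing in for the Income Statement tab
sheet = pd.DataFrame({'Line item': ['Revenue', 'Gross Profit'],
                      '2024A': [200, 120], '2025E': [250, 155]})
print(extract_row(sheet, 'Revenue', [2024, 2025]))  # [200.0, 250.0]
```

In practice `sheet` would come from `pd.read_excel(path, sheet_name='Income Statement')`, with `header=` set if the year row is not the first row.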

#### C. Extract DCF Sensitivity Data
```python
# DCF Sensitivity (from Task 3 valuation)
wacc_values = [7.0, 8.0, 9.0, 10.0, 11.0, 12.0]
terminal_growth = [1.5, 2.0, 2.5, 3.0, 3.5]

# Price per share matrix (rows = WACC, columns = terminal growth)
dcf_sensitivity = np.array([
    [66, 71, 76, 82, 89],
    [58, 62, 67, 72, 78],
    [52, 55, 59, 63, 68],
    [47, 50, 53, 56, 60],
    [42, 45, 48, 51, 54],
    [39, 41, 44, 46, 49]
])
```
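
A transposed or misaligned grid still renders as a plausible heatmap, so a quick shape check is worthwhile. Assuming a perpetuity-growth terminal value, positive cash flows, and both axes in ascending order, price should fall as WACC rises and rise with terminal growth. `check_sensitivity_grid` is a hypothetical name:

```python
import numpy as np


def check_sensitivity_grid(grid, wacc_values, growth_values):
    """Hypothetical helper: return a list of problems (empty if none found)."""
    grid = np.asarray(grid, dtype=float)
    if grid.shape != (len(wacc_values), len(growth_values)):
        return ['shape does not match rows = WACC, columns = terminal growth']

    # Assumption: ascending axes and a perpetuity-growth terminal value
    problems = []
    if min(wacc_values) <= max(growth_values):
        problems.append('WACC must exceed terminal growth in every cell')
    if np.any(np.diff(grid, axis=0) > 0):  # down a column: WACC rises
        problems.append('price rises as WACC rises')
    if np.any(np.diff(grid, axis=1) < 0):  # along a row: growth rises
        problems.append('price falls as terminal growth rises')
    return problems
```

Calling `check_sensitivity_grid(dcf_sensitivity, wacc_values, terminal_growth)` on the sample matrix returns an empty list.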

#### D. Extract Valuation Ranges
```python
# Valuation Football Field (from Task 3)
valuation_methods = ['DCF Analysis', 'Trading Comps\n(NTM)', 'Precedent\nTransactions']
valuation_low = [48, 45, 52]
valuation_high = [62, 57, 66]
current_price = 50
target_price = 55
```
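
Before plotting, it can help to confirm that each range is ordered low to high and to see what its midpoint implies against the current price. A minimal sketch using the sample ranges; `summarize_ranges` is a hypothetical helper, and the simple midpoint is an assumption rather than the Task 3 weighting:

```python
def summarize_ranges(methods, lows, highs, current_price):
    """Hypothetical helper: return (method, midpoint, % upside) per method."""
    rows = []
    for method, low, high in zip(methods, lows, highs):
        if low > high:
            raise ValueError(f'{method!r}: low {low} exceeds high {high}')
        midpoint = (low + high) / 2  # assumption: unweighted midpoint
        upside = round((midpoint / current_price - 1) * 100, 1)
        rows.append((method.replace('\n', ' '), midpoint, upside))
    return rows


summary = summarize_ranges(
    ['DCF Analysis', 'Trading Comps\n(NTM)', 'Precedent\nTransactions'],
    [48, 45, 52], [62, 57, 66], current_price=50)
print(summary[0])  # ('DCF Analysis', 55.0, 10.0)
```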

### Step 3: Create Mandatory Charts

#### Chart 1: Revenue by Product - Stacked Area ⭐ MANDATORY

```python
def create_revenue_by_product_chart():
    """Create revenue by product stacked area chart"""

    fig, ax = plt.subplots(figsize=(10, 6))

    # Create stacked area chart
    ax.stackplot(years, product_a, product_b, product_c, product_d,
                 labels=['Product A', 'Product B', 'Product C', 'Product D'],
                 colors=['#1f77b4', '#ff7f0e', '#2ca02c', '#d62728'],
                 alpha=0.8)

    # Formatting
    ax.set_xlabel('Year', fontsize=12, fontweight='bold')
    ax.set_ylabel('Revenue ($M)', fontsize=12, fontweight='bold')
    ax.set_title('Figure 3 - Revenue by Product/Segment (2020-2029E)',
                 fontsize=14, fontweight='bold', pad=20)

    # Legend
    ax.legend(loc='upper left', frameon=False, fontsize=10)

    # Grid
    ax.grid(axis='y', alpha=0.3, linestyle='--')
    ax.set_axisbelow(True)

    # Remove top and right spines
    ax.spines['top'].set_visible(False)
    ax.spines['right'].set_visible(False)

    # Add vertical line to separate historical from projected
    ax.axvline(x=2024, color='gray', linestyle='--', linewidth=1, alpha=0.5)
    ax.text(2024.2, ax.get_ylim()[1]*0.95, 'Projected →',
            fontsize=9, color='gray', ha='left')

    # Source line
    fig.text(0.12, 0.02, 'Source: Company data, [Firm] estimates',
             fontsize=9, style='italic', color='gray')

    # Save
    plt.tight_layout()
    plt.savefig('chart_03_revenue_by_product_stacked_area.png',
                dpi=300, bbox_inches='tight', facecolor='white')
    plt.close()
    print("✓ Created: chart_03_revenue_by_product_stacked_area.png")

create_revenue_by_product_chart()
```

#### Chart 2: Revenue by Geography - Stacked Bar ⭐ MANDATORY

```python
def create_revenue_by_geography_chart():
    """Create revenue by geography stacked bar chart"""

    years_labels = ['2020', '2021', '2022', '2023', '2024',
                    '2025E', '2026E', '2027E', '2028E', '2029E']

    fig, ax = plt.subplots(figsize=(10, 6))

    # Create stacked bar chart
    width = 0.6
    x = np.arange(len(years_labels))

    p1 = ax.bar(x, north_america, width, label='North America', color='#1f77b4')
    p2 = ax.bar(x, europe, width, bottom=north_america,
                label='Europe', color='#ff7f0e')
    p3 = ax.bar(x, asia_pacific, width,
                bottom=np.array(north_america) + np.array(europe),
                label='Asia-Pacific', color='#2ca02c')
    p4 = ax.bar(x, rest_of_world, width,
                bottom=np.array(north_america) + np.array(europe) + np.array(asia_pacific),
                label='Rest of World', color='#d62728')

    # Formatting
    ax.set_xlabel('Year', fontsize=12, fontweight='bold')
    ax.set_ylabel('Revenue ($M)', fontsize=12, fontweight='bold')
    ax.set_title('Figure 4 - Revenue by Geography (2020-2029E)',
                 fontsize=14, fontweight='bold', pad=20)
    ax.set_xticks(x)
    ax.set_xticklabels(years_labels, rotation=45, ha='right')

    # Legend
    ax.legend(loc='upper left', frameon=False, fontsize=10)

    # Grid
    ax.grid(axis='y', alpha=0.3, linestyle='--')
    ax.set_axisbelow(True)

    # Remove top and right spines
    ax.spines['top'].set_visible(False)
    ax.spines['right'].set_visible(False)

    # Source line
    fig.text(0.12, 0.02, 'Source: Company data, [Firm] estimates',
             fontsize=9, style='italic', color='gray')

    # Save
    plt.tight_layout()
    plt.savefig('chart_04_revenue_by_geography_stacked_bar.png',
                dpi=300, bbox_inches='tight', facecolor='white')
    plt.close()
    print("✓ Created: chart_04_revenue_by_geography_stacked_bar.png")

create_revenue_by_geography_chart()
```

#### Chart 3: DCF Sensitivity - Heatmap ⭐ MANDATORY

```python
def create_dcf_sensitivity_heatmap():
    """Create DCF sensitivity analysis heatmap"""

    # Create DataFrame
    df = pd.DataFrame(dcf_sensitivity,
                      index=[f'{w}%' for w in wacc_values],
                      columns=[f'{g}%' for g in terminal_growth])

    fig, ax = plt.subplots(figsize=(8, 6))

    # Create heatmap
    sns.heatmap(df, annot=True, fmt='d', cmap='RdYlGn',
                cbar_kws={'label': 'Price per Share ($)'},
                linewidths=0.5, linecolor='white',
                ax=ax, vmin=35, vmax=95)

    # Formatting
    ax.set_xlabel('Terminal Growth Rate', fontsize=12, fontweight='bold')
    ax.set_ylabel('WACC', fontsize=12, fontweight='bold')
    ax.set_title('Figure 28 - DCF Sensitivity Analysis ($/share)',
                 fontsize=14, fontweight='bold', pad=20)

    # Rotate y-axis labels
    plt.yticks(rotation=0)

    # Source line
    fig.text(0.12, 0.02, 'Source: [Firm] estimates',
             fontsize=9, style='italic', color='gray')

    # Save
    plt.tight_layout()
    plt.savefig('chart_28_dcf_sensitivity_heatmap.png',
                dpi=300, bbox_inches='tight', facecolor='white')
    plt.close()
    print("✓ Created: chart_28_dcf_sensitivity_heatmap.png")

create_dcf_sensitivity_heatmap()
```

#### Chart 4: Valuation Football Field ⭐ MANDATORY

```python
def create_valuation_football_field():
    """Create valuation football field chart"""

    fig, ax = plt.subplots(figsize=(10, 5))

    # Create horizontal bars
    y_positions = np.arange(len(valuation_methods))
    colors = ['#1f77b4', '#ff7f0e', '#2ca02c']

    for i, (method, low, high, color) in enumerate(
            zip(valuation_methods, valuation_low, valuation_high, colors)):
        ax.barh(i, high - low, left=low, height=0.6,
                color=color, alpha=0.7, label=method)

        # Add value labels at ends
        ax.text(low - 1, i, f'${low}', va='center', ha='right', fontsize=10)
        ax.text(high + 1, i, f'${high}', va='center', ha='left', fontsize=10)

    # Add current price line
    ax.axvline(x=current_price, color='red', linestyle='--', linewidth=2,
               label=f'Current: ${current_price}', alpha=0.7)

    # Add target price line
    ax.axvline(x=target_price, color='black', linestyle='-', linewidth=2,
               label=f'Target: ${target_price}')

    # Formatting
    ax.set_yticks(y_positions)
    ax.set_yticklabels(valuation_methods, fontsize=11)
    ax.set_xlabel('Price Per Share ($)', fontsize=12, fontweight='bold')
    ax.set_title('Figure 32 - Valuation Football Field',
                 fontsize=14, fontweight='bold', pad=20)

    # Set x-axis limits
    ax.set_xlim(40, 70)

    # Remove spines
    ax.spines['top'].set_visible(False)
    ax.spines['right'].set_visible(False)
    ax.spines['left'].set_visible(False)

    # Grid
    ax.grid(axis='x', alpha=0.3, linestyle='--')
    ax.set_axisbelow(True)

    # Legend
    ax.legend(loc='upper right', frameon=False, fontsize=9)

    # Source line
    fig.text(0.12, 0.02, 'Source: [Firm] estimates',
             fontsize=9, style='italic', color='gray')

    # Save
    plt.tight_layout()
    plt.savefig('chart_32_valuation_football_field.png',
                dpi=300, bbox_inches='tight', facecolor='white')
    plt.close()
    print("✓ Created: chart_32_valuation_football_field.png")

create_valuation_football_field()
```

### Step 4: Create Remaining Required Charts (Charts 1-34)

**Complete the 25 REQUIRED charts** by creating all remaining charts from the required list. Each chart has a specific purpose in Task 5.

#### Investment Summary (1 chart)
```python
# chart_01: Stock Price Performance (12-24 months)
# - Line chart showing stock price over time vs. market index
# - Used on Page 1 of final report
```
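
A stock and an index trade at very different levels, so one common approach is to rebase both to 100 at the start date. A sketch for chart_01, assuming `stock` and `index` are date-indexed pandas Series of closing prices already pulled from the data provider; the function name and source text are placeholders:

```python
import matplotlib
matplotlib.use('Agg')  # render to files only
import matplotlib.pyplot as plt
import pandas as pd


def create_stock_price_chart(stock, index,
                             out_path='chart_01_stock_price_performance.png'):
    """Hypothetical chart_01 helper; returns the rebased prices."""
    # Assumption: both inputs are date-indexed Series of closing prices
    prices = pd.concat({'Stock': stock, 'Index': index}, axis=1).dropna()
    rebased = prices / prices.iloc[0] * 100  # first common date = 100

    fig, ax = plt.subplots(figsize=(10, 6))
    ax.plot(rebased.index, rebased['Stock'], color='#1f77b4',
            linewidth=2, label='[Company]')
    ax.plot(rebased.index, rebased['Index'], color='gray',
            linestyle='--', label='Market index')
    ax.set_ylabel('Rebased price (start = 100)', fontsize=12, fontweight='bold')
    ax.set_title('Figure 1 - Stock Price Performance',
                 fontsize=14, fontweight='bold', pad=20)
    ax.legend(loc='upper left', frameon=False, fontsize=10)
    fig.autofmt_xdate()  # rotate date labels to avoid overlap
    fig.text(0.12, 0.02, 'Source: [Data provider]',
             fontsize=9, style='italic', color='gray')
    fig.tight_layout(rect=(0, 0.05, 1, 1))
    fig.savefig(out_path, dpi=300, bbox_inches='tight', facecolor='white')
    plt.close(fig)
    return rebased
```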

#### Financial Performance (5 additional charts beyond chart_03 and chart_04)
```python
# chart_02: Revenue Growth Trajectory
# chart_10: Gross Margin Evolution
# chart_11: EBITDA Margin Progression
# chart_12: Free Cash Flow Trend
# chart_14: Scenario Comparison (Bull/Base/Bear)
```
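
Charts 10 and 11 share a shape (a percentage over time), so one function can plausibly serve both. A sketch that draws actuals solid and projections dashed; `create_margin_chart` and its parameters are hypothetical, and `last_actual` is assumed to appear in `years`:

```python
import matplotlib
matplotlib.use('Agg')  # render to files only
import matplotlib.pyplot as plt


def create_margin_chart(years, margins, last_actual, title, out_path):
    """Hypothetical margin-trend helper; returns the x-axis labels."""
    split = years.index(last_actual)  # assumption: last_actual is in years
    labels = [f'{y}E' if y > last_actual else str(y) for y in years]

    fig, ax = plt.subplots(figsize=(10, 6))
    # Both segments include the split year so the line stays continuous
    ax.plot(years[:split + 1], margins[:split + 1], color='#1f77b4',
            marker='o', label='Historical')
    ax.plot(years[split:], margins[split:], color='#1f77b4',
            marker='o', linestyle='--', label='Projected')
    for year, margin in zip(years, margins):
        ax.annotate(f'{margin:.1f}%', (year, margin), xytext=(0, 8),
                    textcoords='offset points', ha='center', fontsize=9)

    ax.set_xticks(years)
    ax.set_xticklabels(labels)
    ax.set_ylabel('Margin (%)', fontsize=12, fontweight='bold')
    ax.set_title(title, fontsize=14, fontweight='bold', pad=20)
    ax.legend(loc='lower right', frameon=False, fontsize=10)
    fig.text(0.12, 0.02, 'Source: Company data, [Firm] estimates',
             fontsize=9, style='italic', color='gray')
    fig.tight_layout(rect=(0, 0.05, 1, 1))
    fig.savefig(out_path, dpi=300, bbox_inches='tight', facecolor='white')
    plt.close(fig)
    return labels
```

For chart_10: `create_margin_chart(years, gross_margin, 2024, 'Figure 10 - Gross Margin Evolution', 'chart_10_gross_margin_evolution.png')`.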

#### Company 101 Section (7 charts)
```python
# chart_05: Company Overview/Timeline
# chart_06: Key Milestones Timeline
# chart_07: Organizational Structure
# chart_08: Product Portfolio Overview
# chart_09: Customer Segmentation
# chart_15: Market Size Evolution (TAM)
# chart_16: Competitive Positioning Matrix
```
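
Several of these charts come from text rather than numeric series. As one example, chart_06 could be drawn by alternating labels above and below a baseline to limit overlap. This sketch assumes milestones have been pulled from Task 1 as `(year, description)` pairs; the function name and wrap width are hypothetical:

```python
import textwrap

import matplotlib
matplotlib.use('Agg')  # render to files only
import matplotlib.pyplot as plt


def create_milestone_timeline(milestones,
                              out_path='chart_06_key_milestones_timeline.png'):
    """Hypothetical chart_06 helper; returns the years in plotted order."""
    ordered = sorted(milestones)  # assumption: (year, description) tuples
    years = [year for year, _ in ordered]
    levels = [1 if i % 2 == 0 else -1 for i in range(len(ordered))]

    fig, ax = plt.subplots(figsize=(10, 5))
    ax.axhline(0, color='gray', linewidth=1.5)
    ax.vlines(years, 0, levels, color='#1f77b4')
    ax.scatter(years, [0] * len(years), color='#1f77b4', zorder=3)
    for (year, text), level in zip(ordered, levels):
        # Labels grow away from the baseline on whichever side they sit
        ax.text(year, level * 1.1, f'{year}\n{textwrap.fill(text, 18)}',
                ha='center', va='bottom' if level > 0 else 'top', fontsize=9)

    ax.margins(x=0.1)
    ax.set_ylim(-2.5, 2.5)
    ax.axis('off')
    ax.set_title('Figure 6 - Key Milestones Timeline',
                 fontsize=14, fontweight='bold', pad=20)
    fig.text(0.12, 0.02, 'Source: Company data',
             fontsize=9, style='italic', color='gray')
    fig.savefig(out_path, dpi=300, bbox_inches='tight', facecolor='white')
    plt.close(fig)
    return years
```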

#### Competitive & Market (2 charts)
```python
# chart_17: Market Share Breakdown
# chart_18: Competitive Benchmarking
```
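
For chart_17, ranked horizontal bars are one option that keeps close shares easy to compare. A sketch assuming `shares` maps company names to percentages from the Task 1 competitive landscape; the helper name, the 0.5-point tolerance, and the "Other" remainder bar are assumptions:

```python
import matplotlib
matplotlib.use('Agg')  # render to files only
import matplotlib.pyplot as plt


def create_market_share_chart(shares, subject,
                              out_path='chart_17_market_share.png'):
    """Hypothetical chart_17 helper; returns the (name, share) rows plotted."""
    total = sum(shares.values())
    if total > 100.5:  # assumption: allow 0.5 points of rounding
        raise ValueError(f'Shares sum to {total}%')
    ranked = sorted(shares.items(), key=lambda item: item[1], reverse=True)
    if 100 - total > 0.5:
        ranked.append(('Other', round(100 - total, 1)))  # unnamed remainder

    names = [name for name, _ in ranked]
    values = [value for _, value in ranked]
    # Highlight the covered company, mute everyone else
    colors = ['#1f77b4' if name == subject else 'lightgray' for name in names]

    fig, ax = plt.subplots(figsize=(10, 6))
    bars = ax.barh(names, values, color=colors)
    ax.invert_yaxis()  # largest share at the top
    ax.bar_label(bars, labels=[f'{v:.1f}%' for v in values], padding=3, fontsize=10)
    ax.set_xlabel('Market share (%)', fontsize=12, fontweight='bold')
    ax.set_title('Figure 17 - Market Share Breakdown',
                 fontsize=14, fontweight='bold', pad=20)
    fig.text(0.12, 0.02, 'Source: Company data, [Firm] estimates',
             fontsize=9, style='italic', color='gray')
    fig.tight_layout(rect=(0, 0.05, 1, 1))
    fig.savefig(out_path, dpi=300, bbox_inches='tight', facecolor='white')
    plt.close(fig)
    return ranked
```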

#### Scenario Analysis (1 chart; chart_14 is listed under Financial Performance above)
```python
# chart_13: Operating Metrics Dashboard
```
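
A dashboard can be built as small multiples in a single figure. This sketch assumes a 2×2 grid of four metrics; which metrics to show depends on the company, and the function name is hypothetical:

```python
import matplotlib
matplotlib.use('Agg')  # render to files only
import matplotlib.pyplot as plt
from matplotlib.ticker import MaxNLocator


def create_operating_dashboard(years, metrics,
                               out_path='chart_13_operating_metrics_dashboard.png'):
    """Hypothetical chart_13 helper; `metrics` maps panel title -> values."""
    if len(metrics) != 4:  # assumption: a fixed 2x2 layout
        raise ValueError('Expected exactly 4 metrics')

    fig, axes = plt.subplots(2, 2, figsize=(10, 7), sharex=True)
    for ax, (name, values) in zip(axes.flat, metrics.items()):
        ax.plot(years, values, color='#1f77b4', marker='o')
        ax.set_title(name, fontsize=11, fontweight='bold')
        ax.xaxis.set_major_locator(MaxNLocator(integer=True))  # whole years only
        ax.grid(axis='y', alpha=0.3, linestyle='--')

    fig.suptitle('Figure 13 - Operating Metrics Dashboard',
                 fontsize=14, fontweight='bold')
    fig.text(0.12, 0.02, 'Source: Company data, [Firm] estimates',
             fontsize=9, style='italic', color='gray')
    fig.tight_layout(rect=(0, 0.05, 1, 1))
    fig.savefig(out_path, dpi=300, bbox_inches='tight', facecolor='white')
    plt.close(fig)
```

Put the unit in each panel title (e.g., "EBITDA margin (%)"), since the panels do not share a y-axis.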

#### Valuation Section (6 additional charts beyond chart_28 and chart_32)
```python
# chart_29: DCF Valuation Waterfall
# chart_30: Trading Comps Scatter Plot
# chart_31: Peer Multiples Comparison
# chart_33: Price Target Scenarios
# chart_34: Historical Valuation Multiples
```
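
Matplotlib has no dedicated waterfall call, but floating bars via `bottom=` give the same effect. A sketch for chart_29 that assumes a simplified bridge (PV of FCF plus PV of terminal value, less net debt, ignoring items such as minority interests); the function names are hypothetical:

```python
import matplotlib
matplotlib.use('Agg')  # render to files only
import matplotlib.pyplot as plt


def waterfall_bars(pv_fcf, pv_terminal, net_debt):
    """Hypothetical helper: return (label, bottom, height, shown value) per bar."""
    ev = pv_fcf + pv_terminal
    equity = ev - net_debt  # assumption: net debt is the only adjustment
    return [
        ('PV of FCF', 0, pv_fcf, pv_fcf),
        ('PV of Terminal\nValue', pv_fcf, pv_terminal, pv_terminal),
        ('Enterprise\nValue', 0, ev, ev),
        # Floats between EV and equity value; also handles net cash (negative)
        ('Net Debt', min(ev, equity), abs(net_debt), -net_debt),
        ('Equity Value', 0, equity, equity),
    ]


def create_dcf_waterfall(pv_fcf, pv_terminal, net_debt,
                         out_path='chart_29_dcf_waterfall.png'):
    """Hypothetical chart_29 helper; inputs in $M."""
    rows = waterfall_bars(pv_fcf, pv_terminal, net_debt)
    labels, bottoms, heights, values = (list(col) for col in zip(*rows))
    debt_color = '#d62728' if net_debt > 0 else '#2ca02c'
    colors = ['#2ca02c', '#2ca02c', '#1f77b4', debt_color, '#1f77b4']

    fig, ax = plt.subplots(figsize=(10, 6))
    bars = ax.bar(labels, heights, bottom=bottoms, color=colors, width=0.6)
    ax.bar_label(bars, labels=[f'{v:,.0f}' for v in values], padding=3, fontsize=10)
    ax.set_ylabel('Value ($M)', fontsize=12, fontweight='bold')
    ax.set_title('Figure 29 - DCF Valuation Waterfall',
                 fontsize=14, fontweight='bold', pad=20)
    fig.text(0.12, 0.02, 'Source: [Firm] estimates',
             fontsize=9, style='italic', color='gray')
    fig.tight_layout(rect=(0, 0.05, 1, 1))
    fig.savefig(out_path, dpi=300, bbox_inches='tight', facecolor='white')
    plt.close(fig)
```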

**Use consistent formatting across all charts:**
- 300 DPI resolution
- Professional color scheme
- Clear labels, legends, and titles
- Figure numbers (e.g., "Figure 5 - Company Timeline")
- Source citations at bottom
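
These rules are easier to hold across 25+ charts if the finishing steps live in one place. A minimal sketch of such a helper, using the same fonts and save settings as the mandatory charts; `finish_chart` and its parameters are hypothetical:

```python
import os

import matplotlib
matplotlib.use('Agg')  # render to files only
import matplotlib.pyplot as plt


def finish_chart(fig, ax, number, title, description, source, out_dir='.'):
    """Hypothetical helper: apply title, source line, and save settings."""
    ax.set_title(f'Figure {number} - {title}',
                 fontsize=14, fontweight='bold', pad=20)
    for side in ('top', 'right'):
        ax.spines[side].set_visible(False)
    fig.text(0.12, 0.02, f'Source: {source}',
             fontsize=9, style='italic', color='gray')
    fig.tight_layout(rect=(0, 0.05, 1, 1))  # keep the bottom strip for the source

    # The same number drives both the figure caption and the file name
    path = os.path.join(out_dir, f'chart_{number:02d}_{description}.png')
    fig.savefig(path, dpi=300, bbox_inches='tight', facecolor='white')
    plt.close(fig)
    return path
```

A chart function would then end with a call such as `finish_chart(fig, ax, 2, 'Revenue Growth Trajectory', 'revenue_growth_trajectory', 'Company data, [Firm] estimates')`.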

### Step 4B: Create Optional Charts (For 26-35 Total)

**Optional**: Add 1-10 additional charts from this list for greater visual density:

```python
# chart_19: Customer Acquisition Trends
# chart_20: Unit Economics Evolution
# chart_21: Product Roadmap Timeline
# chart_22: Geographic Expansion Map
# chart_23: R&D Investment Trends
# chart_24: Sales & Marketing Efficiency
# chart_25: Working Capital Trends
# chart_26: Debt Maturity Schedule
# chart_27: Ownership Structure
# chart_35: Analyst Price Target Distribution
```

These optional charts provide additional visual storytelling and help achieve the "1 chart per 200-300 words" density target in Task 5.

### Step 5: Create Chart Index

Create a text file documenting all charts:

```python
def create_chart_index():
    """Create index of all charts"""

    # 25 REQUIRED CHARTS
    required_charts = [
        "chart_01_stock_price_performance.png - Stock Price Performance (12-24M)",
        "chart_02_revenue_growth_trajectory.png - Revenue Growth Trajectory",
        "chart_03_revenue_by_product_stacked_area.png - Revenue by Product [MANDATORY]",
        "chart_04_revenue_by_geography_stacked_bar.png - Revenue by Geography [MANDATORY]",
        "chart_05_company_overview.png - Company Overview/Timeline",
        "chart_06_key_milestones_timeline.png - Key Milestones Timeline",
        "chart_07_organizational_structure.png - Organizational Structure",
        "chart_08_product_portfolio.png - Product Portfolio Overview",
        "chart_09_customer_segmentation.png - Customer Segmentation",
        "chart_10_gross_margin_evolution.png - Gross Margin Evolution",
        "chart_11_ebitda_margin_progression.png - EBITDA Margin Progression",
        "chart_12_free_cash_flow_trend.png - Free Cash Flow Trend",
        "chart_13_operating_metrics_dashboard.png - Operating Metrics Dashboard",
        "chart_14_scenario_comparison.png - Scenario Comparison (Bull/Base/Bear)",
        "chart_15_market_size_evolution.png - Market Size Evolution (TAM)",
        "chart_16_competitive_positioning.png - Competitive Positioning Matrix",
        "chart_17_market_share.png - Market Share Breakdown",
        "chart_18_competitive_benchmarking.png - Competitive Benchmarking",
        "chart_28_dcf_sensitivity_heatmap.png - DCF Sensitivity Heatmap [MANDATORY]",
        "chart_29_dcf_waterfall.png - DCF Valuation Waterfall",
        "chart_30_trading_comps_scatter.png - Trading Comps Scatter Plot",
        "chart_31_peer_multiples_comparison.png - Peer Multiples Comparison",
        "chart_32_valuation_football_field.png - Valuation Football Field [MANDATORY]",
        "chart_33_price_target_scenarios.png - Price Target Scenarios",
        "chart_34_historical_valuation_multiples.png - Historical Valuation Multiples",
    ]

    # 10 OPTIONAL CHARTS (for 26-35 range)
    optional_charts = [
        "chart_19_customer_acquisition_trends.png - Customer Acquisition Trends [OPTIONAL]",
        "chart_20_unit_economics_evolution.png - Unit Economics Evolution [OPTIONAL]",
        "chart_21_product_roadmap_timeline.png - Product Roadmap Timeline [OPTIONAL]",
        "chart_22_geographic_expansion_map.png - Geographic Expansion Map [OPTIONAL]",
        "chart_23_rd_investment_trends.png - R&D Investment Trends [OPTIONAL]",
        "chart_24_sales_marketing_efficiency.png - Sales & Marketing Efficiency [OPTIONAL]",
        "chart_25_working_capital_trends.png - Working Capital Trends [OPTIONAL]",
        "chart_26_debt_maturity_schedule.png - Debt Maturity Schedule [OPTIONAL]",
        "chart_27_ownership_structure.png - Ownership Structure [OPTIONAL]",
        "chart_35_analyst_price_targets.png - Analyst Price Target Distribution [OPTIONAL]",
    ]

    with open('chart_index.txt', 'w') as f:
        f.write("CHART INDEX FOR [COMPANY] EQUITY RESEARCH REPORT\n")
        f.write("=" * 60 + "\n\n")

        f.write("4 MANDATORY CHARTS (Must be present):\n")
        f.write("- chart_03: Revenue by Product (Stacked Area) ⭐\n")
        f.write("- chart_04: Revenue by Geography (Stacked Bar) ⭐\n")
        f.write("- chart_28: DCF Sensitivity (Heatmap) ⭐\n")
        f.write("- chart_32: Valuation Football Field ⭐\n\n")

        f.write("25 REQUIRED CHARTS:\n")
        for chart in required_charts:
            f.write(f"  {chart}\n")

        f.write("\n10 OPTIONAL CHARTS (for 26-35 total):\n")
        for chart in optional_charts:
            f.write(f"  {chart}\n")

        f.write("\n" + "=" * 60 + "\n")
        f.write("NOTE: Task 5 will embed ALL charts created (25-35) throughout\n")
        f.write("the report for visual density (1 chart every 200-300 words).\n")

    print("✓ Created: chart_index.txt")

create_chart_index()
```

### Step 6: Quality Check

**Run verification checks:**

```python
import os

def verify_charts():
    """Verify all charts were created successfully"""

    mandatory_charts = [
        'chart_03_revenue_by_product_stacked_area.png',
        'chart_04_revenue_by_geography_stacked_bar.png',
        'chart_28_dcf_sensitivity_heatmap.png',
        'chart_32_valuation_football_field.png'
    ]

    print("\n" + "="*60)
    print("CHART GENERATION VERIFICATION")
    print("="*60)

    # Check mandatory charts
    print("\n1. MANDATORY CHARTS:")
    all_mandatory_present = True
    for chart in mandatory_charts:
        if os.path.exists(chart):
            size = os.path.getsize(chart) / 1024  # KB
            print(f"   ✓ {chart} ({size:.1f} KB)")
        else:
            print(f"   ✗ MISSING: {chart}")
            all_mandatory_present = False

    # Count total charts
    chart_files = [f for f in os.listdir('.') if f.startswith('chart_') and f.endswith('.png')]
    print(f"\n2. TOTAL CHARTS: {len(chart_files)}")
    print(f"   Target: 25-35 charts")
    print(f"   Status: {'✓ PASS' if 25 <= len(chart_files) <= 35 else '⚠ WARNING'}")

    # Check file sizes (should be > 50KB for 300 DPI)
    print("\n3. FILE SIZE CHECK:")
    small_files = []
    for chart in chart_files[:5]:  # Sample first 5
        size = os.path.getsize(chart) / 1024
        if size < 50:
            small_files.append(chart)
        print(f"   {chart}: {size:.1f} KB")

    if small_files:
        print(f"   ⚠ WARNING: {len(small_files)} files may be low resolution")
    else:
        print(f"   ✓ All sampled files have adequate size")

    # Final verdict
    print("\n" + "="*60)
    if all_mandatory_present and 25 <= len(chart_files) <= 35:
        print("✓ VERIFICATION PASSED - Ready for Task 5")
    else:
        print("✗ VERIFICATION FAILED - Review missing charts")
    print("="*60 + "\n")

verify_charts()
```

---

## Quality Standards

### Visual Quality
- [ ] High resolution (300 DPI minimum)
- [ ] Professional color scheme (consistent across all charts)
- [ ] Clear, legible text (no fonts smaller than 9pt)
- [ ] Proper aspect ratio (no distortion)
- [ ] No pixelation or artifacts

### Data Accuracy
- [ ] Data matches source (financial model and valuation)
- [ ] Proper units and labels ($ millions, percentages, etc.)
- [ ] Appropriate scale and range
- [ ] Consistent time periods across charts
- [ ] Verified calculations

### Formatting Quality
- [ ] Consistent styling across all charts
- [ ] Proper figure numbering (sequential)
- [ ] Clear titles and captions
- [ ] Source citations on every chart
- [ ] Professional appearance

### Completeness
- [ ] All 4 mandatory charts created
- [ ] 25-35 total charts
- [ ] Proper file naming (chart_01, chart_02, etc.)
- [ ] Chart index created
- [ ] Ready for embedding in Word

---

## Chart Types Reference

### When to Use Each Chart Type

**Line Charts**: Time series trends (revenue, margins, stock price)

**Stacked Area**: Revenue by product ⭐, market size composition

**Stacked Bar**: Revenue by geography ⭐, quarterly breakdowns

**Heatmap**: DCF sensitivity ⭐, correlation matrices

**Horizontal Bar**: Valuation football field ⭐, peer rankings

**Waterfall**: Revenue bridges, margin analysis, DCF build-up

**Scatter/Bubble**: Growth vs. valuation, competitive positioning

**2×2 Matrix**: Competitive positioning, product portfolio
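
A 2×2 matrix can be drawn as a scatter plot with two divider lines. A sketch for chart_16, assuming each competitor has been scored 0-10 on two axes chosen from the Task 1 research; the scale, the midpoint split, and the function name are assumptions:

```python
import matplotlib
matplotlib.use('Agg')  # render to files only
import matplotlib.pyplot as plt


def create_positioning_matrix(players, subject, x_label, y_label,
                              out_path='chart_16_competitive_positioning.png'):
    """Hypothetical chart_16 helper; returns each player's quadrant."""
    midpoint = 5  # assumption: 0-10 scores, split at the middle
    quadrants = {}

    fig, ax = plt.subplots(figsize=(8, 7))
    for name, (x, y) in players.items():
        color = '#1f77b4' if name == subject else 'gray'
        ax.scatter(x, y, s=150, color=color, zorder=3)
        ax.annotate(name, (x, y), xytext=(8, 8),
                    textcoords='offset points', fontsize=10)
        vertical = 'upper' if y >= midpoint else 'lower'
        horizontal = 'right' if x >= midpoint else 'left'
        quadrants[name] = f'{vertical} {horizontal}'

    ax.axhline(midpoint, color='black', linewidth=1)
    ax.axvline(midpoint, color='black', linewidth=1)
    ax.set_xlim(0, 10)
    ax.set_ylim(0, 10)
    ax.set_xlabel(x_label, fontsize=12, fontweight='bold')
    ax.set_ylabel(y_label, fontsize=12, fontweight='bold')
    ax.set_title('Figure 16 - Competitive Positioning Matrix',
                 fontsize=14, fontweight='bold', pad=20)
    fig.text(0.12, 0.02, 'Source: [Firm] estimates',
             fontsize=9, style='italic', color='gray')
    fig.tight_layout(rect=(0, 0.05, 1, 1))
    fig.savefig(out_path, dpi=300, bbox_inches='tight', facecolor='white')
    plt.close(fig)
    return quadrants
```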

---

## File Naming Convention

**Always use this format:**
```
chart_[NUMBER]_[DESCRIPTION].png

Examples:
chart_01_stock_price_performance.png
chart_03_revenue_by_product_stacked_area.png
chart_28_dcf_sensitivity_heatmap.png
```

**Number charts sequentially** based on their position in the report, not creation order.
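
The convention can be checked with a regular expression. A sketch that assumes two-digit numbers from 01 to 35 and lowercase snake_case descriptions, as in the examples; `check_chart_names` is a hypothetical name:

```python
import re

# Assumption: two-digit number and lowercase snake_case description
NAME_PATTERN = re.compile(r'chart_(\d{2})_[a-z0-9_]+\.png')


def check_chart_names(file_names):
    """Hypothetical helper: return a list of naming problems."""
    problems, seen = [], set()
    for name in file_names:
        match = NAME_PATTERN.fullmatch(name)
        if not match or not 1 <= int(match.group(1)) <= 35:
            problems.append(f'bad name: {name}')
        elif match.group(1) in seen:
            problems.append(f'duplicate number: {name}')
        else:
            seen.add(match.group(1))
    return problems


print(check_chart_names(['chart_3_revenue.png']))  # ['bad name: chart_3_revenue.png']
```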

---

## Common Chart Generation Issues

### Issue 1: Low Resolution
**Problem**: Chart looks pixelated
**Solution**: Ensure `dpi=300` in `plt.savefig()`

### Issue 2: Text Cutoff
**Problem**: Labels or titles cut off at edges
**Solution**: Use `bbox_inches='tight'` in `plt.savefig()`

### Issue 3: Poor Colors
**Problem**: Colors don't look professional
**Solution**: Use established palettes like Tableau10 or define custom corporate colors

### Issue 4: Overlapping Labels
**Problem**: Axis labels overlap
**Solution**: Rotate labels (e.g., `rotation=45`) or reduce font size

### Issue 5: White Space
**Problem**: Too much white space around chart
**Solution**: Use `plt.tight_layout()` before saving

---

## Success Criteria

A successful chart package should:
1. **Include all 4 mandatory charts** (verified) ⭐
   - chart_03: Revenue by Product
   - chart_04: Revenue by Geography
   - chart_28: DCF Sensitivity
   - chart_32: Valuation Football Field
2. **Include all 25 required charts** (verified)
3. **Optionally add 1-10 more charts** for 26-35 total
4. Have consistent professional styling across all charts
5. Be high resolution (300 DPI) for print quality
6. Have clear labels, legends, and titles on every chart
7. Include proper figure numbers and source citations
8. Be ready for immediate embedding in Word
9. Cover all key financial metrics and analyses
10. Tell a visual story complementing the written analysis
11. Be accurate and auditable to source data (model/valuation)
12. Be packaged in a zip file together with the chart index

**Remember**: Task 5 will embed ALL charts created (25-35) throughout the report for visual density.

---

## Output Files

After completing Task 4, deliverables include:

**25 REQUIRED Chart Files (Minimum):**
1. chart_01_stock_price_performance.png
2. chart_02_revenue_growth_trajectory.png
3. chart_03_revenue_by_product_stacked_area.png ⭐ MANDATORY
4. chart_04_revenue_by_geography_stacked_bar.png ⭐ MANDATORY
5. chart_05_company_overview.png
6. chart_06_key_milestones_timeline.png
7. chart_07_organizational_structure.png
8. chart_08_product_portfolio.png
9. chart_09_customer_segmentation.png
10. chart_10_gross_margin_evolution.png
11. chart_11_ebitda_margin_progression.png
12. chart_12_free_cash_flow_trend.png
13. chart_13_operating_metrics_dashboard.png
14. chart_14_scenario_comparison.png
15. chart_15_market_size_evolution.png
16. chart_16_competitive_positioning.png
17. chart_17_market_share.png
18. chart_18_competitive_benchmarking.png
19-27. *Reserved for optional charts if created*
28. chart_28_dcf_sensitivity_heatmap.png ⭐ MANDATORY
29. chart_29_dcf_waterfall.png
30. chart_30_trading_comps_scatter.png
31. chart_31_peer_multiples_comparison.png
32. chart_32_valuation_football_field.png ⭐ MANDATORY
33. chart_33_price_target_scenarios.png
34. chart_34_historical_valuation_multiples.png
35. *Reserved for optional chart if created*

**10 OPTIONAL Chart Files (For 26-35 Total):**
- chart_19 through chart_27, chart_35 (if created)

**Chart Index** (1 text file):
- chart_index.txt (listing all charts with descriptions and categories)

**All chart files must be:**
- 300 DPI resolution (print quality)
- 6-10 inches wide (standard Word embedding size)
- White background (professional appearance)
- PNG format (lossless quality)
- Ready for immediate Word embedding
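
File size is only a proxy for resolution; the first four requirements can be read from the image itself. A sketch using Pillow (installed with matplotlib), assuming the file carries DPI metadata, that a white corner pixel indicates a white background, and a 0.25-inch width tolerance for `bbox_inches='tight'`; `check_chart_file` is a hypothetical name:

```python
from PIL import Image


def check_chart_file(path, tolerance_in=0.25):
    """Hypothetical helper: return a list of spec violations for one file."""
    problems = []
    with Image.open(path) as img:
        if img.format != 'PNG':
            problems.append(f'format is {img.format}')
        # PNG stores pixels per meter, so 300 DPI reads back slightly off; round it
        dpi = round(img.info.get('dpi', (0, 0))[0])
        if dpi < 300:
            problems.append(f'dpi is {dpi}')
        else:
            width_in = img.width / dpi
            if not 6 - tolerance_in <= width_in <= 10 + tolerance_in:
                problems.append(f'width is {width_in:.1f} in')
        # Assumption: the top-left pixel represents the figure background
        if img.convert('RGBA').getpixel((0, 0)) != (255, 255, 255, 255):
            problems.append('background is not white')
    return problems
```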

**Final Step: Package All Charts**

Create a zip file containing all chart files and the chart index:

```
[Company]_Charts_[Date].zip
├── chart_01_stock_price_performance.png
├── chart_02_revenue_growth_trajectory.png
├── chart_03_revenue_by_product_stacked_area.png ⭐
├── chart_04_revenue_by_geography_stacked_bar.png ⭐
├── chart_05_company_overview.png
├── ... (all 25-35 chart files)
├── chart_28_dcf_sensitivity_heatmap.png ⭐
├── chart_32_valuation_football_field.png ⭐
├── chart_34_historical_valuation_multiples.png
└── chart_index.txt
```

**Example**: `Tesla_Charts_2024-10-28.zip`
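
The packaging step might look like the following, assuming the charts and index sit in one directory; `package_charts` and its parameters are hypothetical:

```python
import zipfile
from datetime import date
from pathlib import Path


def package_charts(company, src_dir='.', on_date=None):
    """Hypothetical helper: zip all charts plus the index, return the zip path."""
    src = Path(src_dir)  # assumption: charts and index share this directory
    charts = sorted(src.glob('chart_[0-9][0-9]_*.png'))
    index = src / 'chart_index.txt'
    if not 25 <= len(charts) <= 35:
        raise ValueError(f'Expected 25-35 charts, found {len(charts)}')
    if not index.exists():
        raise FileNotFoundError(index)

    stamp = (on_date or date.today()).isoformat()  # YYYY-MM-DD
    zip_path = src / f'{company}_Charts_{stamp}.zip'
    with zipfile.ZipFile(zip_path, 'w', zipfile.ZIP_DEFLATED) as archive:
        for file in [*charts, index]:
            archive.write(file, arcname=file.name)  # flat layout, no folders
    return zip_path
```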

**Why this matters**: Task 5 will embed ALL charts created (25-35) throughout the report. The report requires visual density (1 chart per 200-300 words), so every chart serves a purpose, either supporting a specific analytical section or adding visual storytelling and page density. A single zip file makes it easy to:
- Verify all 25-35 charts are present
- Extract charts for Task 5 (Report Assembly)

---

## Next Steps

After completing Task 4, the zip file will be used for:
- **Task 5 (Report Assembly)**: Extract charts and embed all into the final DOCX report at appropriate locations throughout the document

The 4 mandatory charts are critical for the valuation and financial analysis sections of the report.
