# Task 5: Report Assembly - Detailed Workflow

This document provides step-by-step instructions for executing Task 5 (Report Assembly) of the initiating-coverage skill.

## Task Overview

**Purpose**: Write and assemble the comprehensive final DOCX report.

**Prerequisites**: ⚠️ Verify before starting - ALL PREVIOUS TASKS REQUIRED
- **Required**: Company research from Task 1
- **Required**: Financial model from Task 2
- **Required**: Valuation analysis from Task 3
- **Required**: Chart files from Task 4

**⚠️ CRITICAL: DO NOT START THIS TASK UNLESS ALL TASKS 1-4 ARE COMPLETE**

This is the final assembly task. It cannot be completed without all previous work products.

**IF ANY OF TASKS 1, 2, 3, OR 4 ARE NOT COMPLETE**: Stop immediately and inform the user which tasks need to be completed first. The specific requirements are:
- Task 1: Company research document (6-8K words)
- Task 2: Financial model with all 6 tabs
- Task 3: Valuation analysis with price target and recommendation
- Task 4: Charts zip file with 25-35 charts

Do not create placeholder content, substitute for missing sections, or assemble an incomplete report. The report cannot be publication-ready without ALL inputs.

**Output**: Comprehensive Equity Research Report (.docx)
- Length: 30-50 pages (MINIMUM 30)
- Word count: 10,000-15,000 words (MINIMUM 10,000)
- Charts: 25-35 embedded images
- Tables: 12-20 comprehensive tables

---

## 🔥 CRITICAL INSTRUCTION: SPARE NO TOKENS OR EFFORT

**THIS IS THE FINAL DELIVERABLE. GO ALL OUT. NO SHORTCUTS. NO ABBREVIATIONS.**

With the 4 previous tasks complete, this final task assembles their outputs into publication-ready institutional research. **This must be PERFECT.**

### Absolute Requirements

**DO:**
- ✅ **Use ENTIRE token budget if needed** - This is what it's for
- ✅ **Write EVERY section in FULL** - Not summaries, not placeholders, FULL CONTENT
- ✅ **Include ALL 25-35 charts** - Embed every single chart from Task 4 throughout the document
- ✅ **Create ALL 12-20 tables** - Extract every financial table from Excel, don't skip any
- ✅ **Copy ALL 6-8K words from Task 1** - Use Company 101 content verbatim (40-50% of report)
- ✅ **Write 2,000-3,000 words on Projection Assumptions** - Product-by-product, region-by-region detail
- ✅ **Write 1,500-2,000 words on Scenario Analysis** - Specific Bull/Base/Bear parameters
- ✅ **Achieve 10,000-15,000 total words** - This is a MINIMUM, not a suggestion
- ✅ **Produce 30-50 pages minimum** - Text-dense with charts every 200-300 words
- ✅ **Professional institutional quality** - Indistinguishable from JPMorgan/Goldman Sachs

**NEVER:**
- ❌ "This section would include..." - WRITE THE ACTUAL SECTION
- ❌ "Charts would be inserted here..." - INSERT THE ACTUAL CHARTS
- ❌ "See financial model for details..." - EXTRACT AND WRITE THE DETAILS
- ❌ "For brevity, we'll summarize..." - NO SUMMARIZING, WRITE IN FULL
- ❌ Skip sections to conserve tokens - USE WHATEVER TOKENS ARE NEEDED
- ❌ Create abbreviated versions - EVERY SECTION MUST BE COMPLETE
- ❌ Reference external files instead of including content - INCLUDE EVERYTHING

### Quality Standard

**This report will be read by institutional investors making million-dollar decisions.**

It must be:
- **Complete**: Every section written in full with no placeholders
- **Comprehensive**: All data extracted and included, all charts embedded
- **Professional**: Proper formatting, citations, tables, charts throughout
- **Thorough**: Deep analysis with specific numbers, detailed assumptions, complete scenarios
- **Dense**: 60-80% page coverage with text and visuals on every page

**This is the final work product of a 6-10 hour equity research process. Make it count.**

---

## Input Verification (CRITICAL)

**BEFORE STARTING - ALL TASKS MUST BE COMPLETE:**

### Task 1 Verification:
- [ ] Company research document exists? (6-8K words)
- [ ] Management bios complete? (300-400 words × 3-4 execs)
- [ ] Competitive analysis complete? (5-10 competitors)
- [ ] Risk assessment complete? (8-12 risks)

### Task 2 Verification:
- [ ] Financial model exists and can be opened?
- [ ] Model has projections (5 years)?
- [ ] Scenarios exist (Bull/Base/Bear)?
- [ ] Revenue by product table complete (20-30 rows)?
- [ ] Revenue by geography table complete (15-20 rows)?

### Task 3 Verification:
- [ ] Valuation analysis complete?
- [ ] Price target determined?
- [ ] Recommendation set? (BUY/HOLD/SELL)
- [ ] DCF analysis complete with sensitivity table?
- [ ] Comparable companies analysis complete with statistical summary?

### Task 4 Verification:
- [ ] 25-35 chart files exist?
- [ ] All 4 mandatory charts present?
  - [ ] Revenue by product (stacked area)
  - [ ] Revenue by geography (stacked bar)
  - [ ] DCF sensitivity (heatmap)
  - [ ] Valuation football field
- [ ] Chart files accessible and can be opened?
- [ ] Chart index created?

**IF ANY VERIFICATION FAILS**: Stop and complete the missing task first.

---

## Report Specifications

### Length Requirements
- **Pages**: 30-50 (MINIMUM 30 pages)
- **Word Count**: 10,000-15,000 words (MINIMUM 10,000 words)
- **Charts**: 25-35 embedded PNG/JPG images
- **Tables**: 12-20 comprehensive financial tables
- **Density**: 60-80% page coverage
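
The word, chart, and table requirements above can be checked against the finished file. A minimal sketch, relying on a DOCX being a zip archive whose body is `word/document.xml`. The `audit_docx` helper is hypothetical, and it assumes every drawing element is one embedded chart.

```python
import xml.etree.ElementTree as ET
import zipfile

W = "{http://schemas.openxmlformats.org/wordprocessingml/2006/main}"

# Ranges taken from the Length Requirements list
LIMITS = {"words": (10_000, 15_000), "charts": (25, 35), "tables": (12, 20)}


def audit_docx(path):
    """Hypothetical helper: return (counts, failures) for a DOCX body."""
    with zipfile.ZipFile(path) as docx:
        root = ET.fromstring(docx.read("word/document.xml"))

    # Join runs inside each paragraph first, since Word can split a word across runs
    paragraphs = (
        "".join(t.text or "" for t in p.iter(f"{W}t")) for p in root.iter(f"{W}p")
    )
    counts = {
        "words": len(" ".join(paragraphs).split()),  # includes table cell text
        # Assumption: each drawing is a chart (a logo would also be counted)
        "charts": sum(1 for _ in root.iter(f"{W}drawing")),
        "tables": sum(1 for _ in root.iter(f"{W}tbl")),
    }
    failures = [
        f"{name}: {counts[name]} outside {low}-{high}"
        for name, (low, high) in LIMITS.items()
        if not low <= counts[name] <= high
    ]
    return counts, failures
```

Page count and page coverage depend on layout, so they still require rendering the document.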

### Critical Sections with Word Counts

| Section | Minimum | Target | Critical? |
|---------|---------|--------|-----------|
| Investment Summary (Page 1) | 500 | 700 | |
| Investment Thesis | 800 | 1,200 | |
| Risk Factors | 600 | 900 | |
| Company Description | 800 | 1,200 | |
| Management Bios | 1,000 | 1,400 | |
| Products & Services | 700 | 1,000 | |
| **Projection Assumptions** | **2,000** | **3,000** | ⭐ YES |
| **Scenario Analysis** | **1,500** | **2,000** | ⭐ YES |
| Financial Analysis | 1,200 | 1,800 | |
| Valuation Methodology | 800 | 1,200 | |

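**Report total: 10,000-15,000 words.** The rows above sum to 9,900 words at minimum and 14,400 at target, so meeting only these minimums does not clear the 10,000-word floor; sections not listed here (e.g., Company History, Industry Overview) also count toward the total.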
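
The per-section minimums can be checked while drafting. A minimal sketch, assuming drafts are held in a dictionary keyed by section name; the `short_sections` helper is hypothetical and counts whitespace-separated words.

```python
# Minimums taken from the Critical Sections table
SECTION_MINIMUMS = {
    "Investment Summary": 500,
    "Investment Thesis": 800,
    "Risk Factors": 600,
    "Company Description": 800,
    "Management Bios": 1_000,
    "Products & Services": 700,
    "Projection Assumptions": 2_000,
    "Scenario Analysis": 1_500,
    "Financial Analysis": 1_200,
    "Valuation Methodology": 800,
}


def short_sections(drafts):
    """Hypothetical helper: map each under-length section to the words it still needs."""
    shortfall = {}
    for name, minimum in SECTION_MINIMUMS.items():
        words = len(drafts.get(name, "").split())  # a missing section counts as 0 words
        if words < minimum:
            shortfall[name] = minimum - words
    return shortfall
```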

---

## Report Structure

### Page 1: Investment Summary (CRITICAL PAGE)

**This is the most important page. Must have:**

1. **"INITIATING COVERAGE" header** (NOT "Company Update")
2. **Thesis-focused title** (e.g., "AI Platform Leader Positioned for 40% CAGR")
3. **Rating box** with:
   - Rating (BUY/OUTPERFORM/HOLD/UNDERPERFORM/SELL)
   - Current price
   - Target price
   - 52-week range
   - Market cap
   - Enterprise value
4. **Research analyst information** with credentials
5. **Stock price performance chart** (Figure 1)
6. **3-4 detailed investment bullets** with ■ character
   - Each bullet has **bold topic header** + 3-5 sentences
   - Lead with key numbers
7. **Financial summary table** (2-3 years historical + 2-3 years projected)
   - Years noted as "A" for actual, "E" for estimate

**Bullet Format Example:**
```
■ **Vertical SaaS leadership and regulatory moat should enable $50bn+ TAM by 2030.**
Deep domain expertise in healthcare IT, strong customer retention (95%+ net revenue retention),
and cross-sell capabilities have driven Acme Health's market expansion. With the healthcare IT
market expected to reach $50bn+ by 2030, Acme Health is well-positioned to capture share given
its regulatory moat and high switching costs. Management has indicated that 70% of current
revenue comes from enterprise hospital systems, suggesting strong product-market fit.
```

### Pages 2-5: Investment Thesis & Risks

**Investment Thesis (800-1,200 words)**
- 3-5 key thesis pillars
- Each pillar: 200-300 words
- Lead with key statistic
- Quantify financial impact
- Include timeline

**Risk Assessment (600-900 words)**
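- 8-12 identified risks in total
- Organized by category (these ranges sum to 11-16, so stay near the low end of each to keep the total at 12 or fewer):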
  - Company-specific risks (4-6)
  - Industry/market risks (3-4)
  - Financial risks (2-3)
  - Macroeconomic risks (2-3)
- Each risk: 50-100 word description

### Pages 6-17: Company 101

**Company Description (800-1,200 words)**
- What the company does (plain English)
- Business model and monetization
- Geographic presence
- Scale metrics

**Company History (800-1,200 words)**
- Founding story
- Timeline of major milestones
- Strategic pivots
- Recent developments

**Management Team (1,000-1,400 words)**
- 300-400 word bio for each of 3-4 key executives
- Include: role, background, accomplishments, education
- Governance structure

**Products & Services (700-1,000 words)**
- Detailed product portfolio
- Features and differentiation
- Target customers
- Pricing models

**Customers & Go-to-Market (500-700 words)**
- Customer segments
- Distribution channels
- Sales strategy
- Key partnerships

**Industry Overview (800-1,200 words)**
- Industry definition and scope
- Market size and growth
- Key trends
- Regulatory environment

**Competitive Landscape (700-1,000 words)**
- 5-10 key competitors
- Market positioning
- Competitive advantages
- Market share analysis

**TAM Analysis (500-700 words)**
- Total addressable market sizing
- Market growth projections
- Company's serviceable market

### Pages 18-30: Financial Analysis

**Historical Financial Analysis (1,200-1,800 words)**
- Revenue trends and drivers
- Margin evolution
- Cash flow analysis
- Key metrics trajectory
- Historical context

**Projection Assumptions (2,000-3,000 words)** ⭐ CRITICAL

**MUST be extremely detailed. Structure:**

**A. Revenue by Product Assumptions (1,000-1,500 words)**

For EACH major product category:
```
[Product Category A] Revenue Assumptions

We project [Product A] revenue to grow from $XXM in 2024A to $XXM in 2029E,
representing a XX% CAGR. This growth is driven by:

1. [Driver 1 with specific quantification]
   - Specific metric: from XX to XX
   - Timeline: achieving YY by 2026E
   - Basis: [source or rationale]

2. [Driver 2 with specific quantification]
3. [Driver 3 with specific quantification]
[... 8-12 detailed points total for this product ...]

Specific assumptions by year:
- 2025E: XX% growth driven by [specific factors]
- 2026E: XX% growth as [specific factors]
- 2027-2029E: XX% CAGR as [longer-term factors]

Key risks to these assumptions include [specific risks].
```

**Repeat for EACH major product category.**
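
The headline CAGR should reconcile with the year-by-year growth assumptions; note that 2024A to 2029E spans five compounding periods. A minimal sketch with hypothetical helper names and illustrative figures (not model data):

```python
def cagr(start, end, years):
    """Compound annual growth rate over `years` periods."""
    return (end / start) ** (1 / years) - 1


def compound(start, growth_rates):
    """Apply each annual growth rate in turn and return the ending value."""
    value = start
    for rate in growth_rates:
        value *= 1 + rate
    return value


# Assumed inputs: 2024A revenue ($M) and 2025E-2029E growth rates
revenue_2024 = 100.0
rates = [0.30, 0.25, 0.20, 0.20, 0.20]

revenue_2029 = compound(revenue_2024, rates)
headline = cagr(revenue_2024, revenue_2029, len(rates))
print(f"2029E ${revenue_2029:.1f}M, CAGR {headline:.1%}")  # 2029E $280.8M, CAGR 22.9%
```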

**B. Geographic Revenue Assumptions (500-800 words)**

For EACH major region:
```
[Region] Revenue Assumptions

We project [Region] revenue to grow at a XX% CAGR over 2024A-2029E, reaching $XXM, driven by:

1. [Market dynamic with quantification]
2. [Distribution expansion with specifics]
3. [Competitive positioning]
[... 6-8 detailed points total for this region ...]
```

**Repeat for EACH major geographic region.**

**C. Other Key Assumptions (500-700 words)**
- Gross margin evolution (with specific drivers and bridge)
- Operating expense assumptions (R&D, S&M, G&A as % of revenue)
- Working capital assumptions (DSO, DIO, DPO with specific days)
- CapEx as % of sales (with justification)
- Tax rate assumptions
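
The DSO, DIO, and DPO day assumptions translate into balance sheet amounts as sketched below. This assumes the common convention of a 365-day year, DSO on revenue, and DIO/DPO on COGS; the Task 2 model may use a different basis. The function name and figures are hypothetical.

```python
def working_capital(revenue, cogs, dso, dio, dpo, days=365):
    """Hypothetical helper: convert day-count assumptions into balances."""
    receivables = revenue * dso / days  # DSO assumed to be on revenue
    inventory = cogs * dio / days       # DIO assumed to be on COGS
    payables = cogs * dpo / days        # DPO assumed to be on COGS
    return {
        "receivables": receivables,
        "inventory": inventory,
        "payables": payables,
        "net_working_capital": receivables + inventory - payables,
        "cash_conversion_cycle": dso + dio - dpo,  # in days
    }


# Illustrative figures ($M)
wc = working_capital(revenue=730, cogs=365, dso=45, dio=60, dpo=30)
print(wc["net_working_capital"], wc["cash_conversion_cycle"])  # 120.0 75
```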

**Scenario Analysis (1,500-2,000 words)** ⭐ CRITICAL

**MUST have specific parameters for each scenario. Structure:**

**Bull Case (500-700 words)**
```
Bull Case: [Title describing key optimistic scenario]

Probability: XX%

Key Assumptions:
- Revenue CAGR (2024-2029E): XX% (vs. XX% base case)
- 2029E Revenue: $X,XXXm (vs. $X,XXXm base)
- 2029E EBITDA Margin: XX% (vs. XX% base)
- Key product growth: XX% CAGR (vs. XX% base)
- Geographic expansion: [specific milestones and timeline]
- Market share: XX% by 2029E (vs. XX% base)

Catalysts Required for Bull Case:
1. [Specific catalyst] - Expected timing: [date/quarter]
2. [Specific catalyst] - Expected timing: [date/quarter]
3. [Specific catalyst] - Expected timing: [date/quarter]

Detailed Rationale:
[200-300 words explaining what needs to happen for bull case to materialize.
Be specific about product launches, market conditions, competitive dynamics, etc.]

Valuation Implications:
- DCF Value: $XX per share (XX% upside from current)
- Trading Comps: XX.Xx EV/EBITDA implies $XX per share
- Bull Case Target: $XX per share
```

**Base Case (300-500 words)**
```
Base Case: [Title describing most likely scenario]

Probability: XX%

Key Assumptions:
[Similar structure to Bull Case with base assumptions]

Rationale:
[Explain why this is the most likely scenario]

Valuation:
- DCF Value: $XX per share
- Trading Comps: $XX per share
- Base Case Target: $XX per share (weighted average)
```

**Bear Case (500-700 words)**
```
Bear Case: [Title describing downside scenario]

Probability: XX%

Key Assumptions:
[Similar structure with downside parameters]

Downside Triggers:
1. [Specific risk event] - Likelihood: [%]
2. [Specific risk event] - Likelihood: [%]
3. [Specific risk event] - Likelihood: [%]

Rationale:
[200-300 words on what would cause bear case]

Valuation Implications:
- DCF Value: $XX per share (XX% downside from current)
- Trading Comps: $XX per share
- Bear Case Target: $XX per share
```

**Scenario Comparison (200-300 words)**
- Comprehensive comparison table with key metrics
- Analysis of probability-weighted outcomes
- Risk/reward assessment
- Path dependency discussion
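
The probability-weighted outcome and risk/reward figures can be computed from the three scenario targets. A minimal sketch with assumed probabilities and prices; defining risk/reward as bull upside divided by bear downside is one common convention, not the only one.

```python
import math


def scenario_summary(scenarios, current_price):
    """Hypothetical helper. `scenarios` maps name -> (probability, target price)."""
    if not math.isclose(sum(p for p, _ in scenarios.values()), 1.0):
        raise ValueError("Scenario probabilities must sum to 100%")
    expected = sum(p * target for p, target in scenarios.values())
    upside = scenarios["Bull"][1] - current_price
    downside = current_price - scenarios["Bear"][1]  # assumes bear target < current price
    return {
        "expected_value": expected,
        "expected_return": expected / current_price - 1,
        "reward_to_risk": upside / downside,
    }


# Illustrative inputs, not model output
result = scenario_summary(
    {"Bull": (0.25, 80.0), "Base": (0.50, 60.0), "Bear": (0.25, 35.0)},
    current_price=50.0,
)
print(result["expected_value"], result["reward_to_risk"])  # 58.75 2.0
```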

**Growth Drivers (800-1,200 words)**
- 3-5 key growth drivers
- Each quantified with specific opportunity size
- Timeline and milestones
- Supporting data from model

### Pages 31-40: Valuation Analysis

**Valuation Methodology (800-1,200 words)**

**DCF Analysis (300-400 words)**
- Methodology explanation
- Key assumptions:
  - WACC: X.X% (calculation breakdown)
  - Terminal growth: X.X% (rationale)
  - Terminal margin: XX% (justification)
- Sensitivity analysis discussion
- DCF value: $XX per share
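
Recomputing the DCF is one way to confirm that the WACC breakdown and per-share value quoted in the text agree with the Task 3 tab. A sketch assuming end-of-year discounting and a Gordon growth terminal value; Task 3 may use a different convention (e.g., mid-year). Function names and figures are hypothetical.

```python
def wacc(equity, debt, cost_of_equity, cost_of_debt, tax_rate):
    """Weighted average cost of capital with tax-shielded debt."""
    total = equity + debt
    return (equity / total * cost_of_equity
            + debt / total * cost_of_debt * (1 - tax_rate))


def dcf_per_share(fcfs, rate, terminal_growth, net_debt, shares):
    """Equity value per share from unlevered free cash flows."""
    if rate <= terminal_growth:
        raise ValueError("WACC must exceed terminal growth")
    # Assumption: cash flows arrive at the end of years 1..n
    pv_fcf = sum(f / (1 + rate) ** t for t, f in enumerate(fcfs, start=1))
    terminal = fcfs[-1] * (1 + terminal_growth) / (rate - terminal_growth)
    enterprise_value = pv_fcf + terminal / (1 + rate) ** len(fcfs)
    return (enterprise_value - net_debt) / shares


# Illustrative inputs ($M, shares in millions)
rate = wacc(equity=800, debt=200, cost_of_equity=0.11, cost_of_debt=0.06, tax_rate=0.25)
value = dcf_per_share([40, 48, 56, 63, 70], rate, 0.03, net_debt=100, shares=15)
print(f"WACC {rate:.1%}, DCF value ${value:.2f} per share")
```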

**Comparable Companies (300-400 words)**
- Peer selection rationale (why these 5-10 companies)
- Statistical summary (max/75th/median/25th/min)
- Multiple selection (why EV/EBITDA vs. EV/Revenue vs. P/E)
- Premium/discount justification (why target deserves premium/discount)
- Comparable companies value: $XX per share
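
The statistical summary and implied share price can be sketched as follows. The inclusive quartile method is assumed here because it matches Excel's `QUARTILE.INC`; the peer multiples, target figures, and helper names are illustrative.

```python
import statistics


def peer_stats(multiples):
    """Hypothetical helper: max/75th/median/25th/min of peer multiples."""
    q1, median, q3 = statistics.quantiles(multiples, n=4, method="inclusive")
    return {"Maximum": max(multiples), "75th Percentile": q3, "Median": median,
            "25th Percentile": q1, "Minimum": min(multiples)}


def implied_price(multiple, ebitda, net_debt, shares):
    """Apply an EV/EBITDA multiple, then bridge from EV to equity value per share."""
    return (multiple * ebitda - net_debt) / shares


# Illustrative peer EV/EBITDA multiples (exclude the target company itself)
stats = peer_stats([10.0, 12.0, 14.0, 16.0, 20.0])
price = implied_price(stats["Median"], ebitda=50, net_debt=100, shares=10)
print(stats["Median"], price)  # 14.0 60.0
```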

**Precedent Transactions (200-300 words, if applicable)**
- Transaction relevance
- Control premium analysis
- Precedent transactions value: $XX per share
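
A control premium is typically measured as the offer price over the unaffected (pre-announcement) price. A minimal sketch with hypothetical deal prices:

```python
import statistics


def control_premium(offer_price, unaffected_price):
    """Premium paid over the pre-announcement share price."""
    return offer_price / unaffected_price - 1


# Assumed (offer, unaffected) pairs for illustration only
deals = [(65.0, 50.0), (30.0, 25.0), (56.0, 40.0)]
median_premium = statistics.median(control_premium(o, u) for o, u in deals)
print(f"{median_premium:.0%}")  # 30%
```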

**Valuation Reconciliation (200-300 words)**
- Weighting rationale (e.g., DCF 50%, Comps 40%, Precedent 10%)
- Weighted average calculation
- Valuation range (low/base/high)
- Final price target: $XX
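
The weighted average and low/base/high range can be sketched using the example 50/40/10 weights. The per-share values are assumed, and rescaling the remaining weights when precedent transactions do not apply is an assumption, not a rule from Task 3.

```python
WEIGHTS = {"DCF": 0.50, "Comps": 0.40, "Precedent": 0.10}


def blend(values):
    """Hypothetical helper. `values` maps method -> (low, base, high) per share."""
    # Assumption: rescale weights so the methods actually used sum to 100%
    total = sum(WEIGHTS[m] for m in values)
    return tuple(
        sum(WEIGHTS[m] * v[i] for m, v in values.items()) / total for i in range(3)
    )


# Illustrative per-share values
low, base, high = blend(
    {"DCF": (55, 62, 70), "Comps": (50, 60, 68), "Precedent": (58, 66, 75)}
)
current_price = 50.0
print(f"${base:.2f} ({base / current_price - 1:.1%} upside)")  # $61.60 (23.2% upside)
```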

**Price Target & Recommendation (300-500 words)**
- Final recommendation (BUY/OUTPERFORM/HOLD/UNDERPERFORM/SELL)
- Price target: $XX (XX% upside from current $XX)
- Time horizon: 12 months
- Key catalysts (3-5 with specific timeframes)
- Key risks to price target (3-5 with impact quantification)

### Pages 41-50: Appendices

**Data Sources & References**
- All sources listed with dates
- Organized by category:
  - SEC Filings (with EDGAR links)
  - Earnings Calls (with transcript links)
  - Company Materials
  - Industry Reports
  - News Articles
- **ALL URLs must be clickable hyperlinks**
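
One way to test the hyperlink rule is to scan the finished DOCX for URL text that sits outside a hyperlink element. A minimal sketch; `unlinked_urls` is a hypothetical helper, and it assumes links are stored as `w:hyperlink` elements (links stored as field codes would be flagged even though they are clickable).

```python
import re
import xml.etree.ElementTree as ET
import zipfile

W = "{http://schemas.openxmlformats.org/wordprocessingml/2006/main}"
URL = re.compile(r"https?://\S+")


def unlinked_urls(path):
    """Hypothetical helper: return URLs that appear as plain text."""
    with zipfile.ZipFile(path) as docx:
        root = ET.fromstring(docx.read("word/document.xml"))

    # Text nodes that are already wrapped in a hyperlink element
    linked = {t for link in root.iter(f"{W}hyperlink") for t in link.iter(f"{W}t")}

    found = []
    for paragraph in root.iter(f"{W}p"):
        # Replace linked text with a space so only unlinked text is searched
        plain = "".join(
            " " if t in linked else (t.text or "") for t in paragraph.iter(f"{W}t")
        )
        found.extend(URL.findall(plain))
    return found
```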

**Detailed Financial Model Assumptions**
- Comprehensive assumptions detail
- Calculation methodologies
- Data sources for historical figures

**Additional Supporting Tables**
- Extended financial projections
- Detailed comparable companies data
- Sensitivity analyses

---

## Report Assembly Philosophy

**CRITICAL PRINCIPLE 1**: A good equity research report is **text-dense and heavily illustrated with charts and tables**.

**Target density**: 60-80% page coverage
- Every page should have BOTH text AND visuals
- Charts should be interspersed throughout text, not grouped
- Average 1 chart per page minimum (30-50 pages = 25-35+ charts)
- Tables should break up large text blocks

**CRITICAL PRINCIPLE 2**: Use Claude's DOCX and XLSX skills to programmatically create the report.

**REQUIRED TOOLS** (Claude has built-in skills for these):
- **DOCX skill** - To create and manipulate Word documents
  - Read Task 1 .md file → Convert to Word formatting
  - Insert images from Task 4 chart files
  - Create tables
  - Format text, headers, footers, page numbers
  - Add hyperlinks
- **XLSX skill** - To read data from Excel files
  - Extract tables from Task 2 financial model
  - Read Task 3 valuation tabs
  - Pull historical financials from Task 1
- **Direct file operations** - Work with actual files
  - Read: `[Company]_Research_Document_[Date].md`
  - Read: `[Company]_Financial_Model_[Date].xlsx`
  - Read: `chart_01.png`, `chart_02.png`, etc.
  - Write: `[Company]_Initiation_Report_[Date].docx`

**DO NOT**: Manually copy/paste or describe what should be done

**DO**: Use Claude's DOCX and XLSX skills to open files, extract data, and create the DOCX report

**Content Reuse Strategy**:
- **Task 1 content (40-50% of report)**: Read .md file → Convert to Word format → Add charts
- **Task 2/3 data (30-40% of report)**: Read .xlsx file → Extract tables → Write interpretation
- **Original writing (10-20% of report)**: Investment thesis, projection assumptions, scenario analysis

**This approach**:
- Maximizes efficiency (no rewriting 6-8K words that are already good)
- Maintains quality (Task 1 content is substantive, professional analysis)
- Focuses effort on value-add (quantitative interpretation and investment thesis)
- Uses actual files programmatically (not manual work)

---

## Step-by-Step Report Assembly Workflow

### Step 1: Organize All Inputs and Verify Files

**Verify all input files exist:**

Use Claude's file operations to check:
- `[Company]_Research_Document_[Date].md` (Task 1)
- `[Company]_Historical_Financials_[Date].xlsx` (Task 1)
- `[Company]_Financial_Model_[Date].xlsx` (Task 2 with Task 3 tabs)
- `[Company]_Valuation_Analysis_[Date].md` (Task 3)
- `[Company]_Charts_[Date].zip` (Task 4) - **Extract this first**

**Step 1a: Extract Charts from Zip File**

Before proceeding, extract all chart files from the Task 4 zip:
- Locate `[Company]_Charts_[Date].zip`
- Extract all contents to a working directory (e.g., `task4_charts/`)
- Verify 25-35 PNG files were extracted
- Verify chart_index.txt is present
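
The extraction and verification steps above can be sketched as follows. The `extract_charts` helper is hypothetical, and it assumes the 4 mandatory charts keep the descriptive filename fragments used in this document.

```python
import zipfile
from pathlib import Path

# Assumption: mandatory chart filenames contain these fragments
MANDATORY = ("revenue_by_product", "revenue_by_geography",
             "dcf_sensitivity", "valuation_football_field")


def extract_charts(zip_path, dest="task4_charts"):
    """Hypothetical helper: unzip Task 4 charts and return a list of problems."""
    dest = Path(dest)
    with zipfile.ZipFile(zip_path) as archive:
        archive.extractall(dest)

    # rglob also finds files if the zip contains a nested folder
    names = [p.name for p in dest.rglob("*.png")]
    problems = []
    if not 25 <= len(names) <= 35:
        problems.append(f"expected 25-35 PNG files, found {len(names)}")
    if not any(dest.rglob("chart_index.txt")):
        problems.append("chart_index.txt is missing")
    problems += [f"missing mandatory chart: {m}"
                 for m in MANDATORY if not any(m in n for n in names)]
    return problems
```

An empty list means Step 1a passed; anything else should stop the assembly.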

**Expected folder structure after extraction:**
```
[Company]_Report_Working/
├── [Company]_Research_Document_[Date].md
├── [Company]_Historical_Financials_[Date].xlsx
├── [Company]_Financial_Model_[Date].xlsx (includes Task 3 valuation tabs)
│   ├── [Task 2 tabs: Revenue Model, Income Statement, Scenarios, etc.]
│   └── [Task 3 tabs: DCF, Sensitivity, Comps, Valuation Summary]
├── [Company]_Valuation_Analysis_[Date].md
├── [Company]_Charts_[Date].zip
├── task4_charts/ (extracted from zip)
│   ├── chart_01_stock_price.png
│   ├── chart_02_revenue_growth.png
│   ├── chart_03_revenue_by_product.png ⭐
│   ├── chart_04_revenue_by_geography.png ⭐
│   ├── ... (21-31 more charts)
│   ├── chart_28_dcf_sensitivity.png ⭐
│   ├── chart_32_valuation_football_field.png ⭐
│   └── chart_index.txt
└── sources_and_urls.txt
```

**Open and inspect files using Claude skills:**

1. **Read Task 1 markdown file** - Use Read tool to view content
2. **Open Task 2/3 Excel file** - Use XLSX skill to inspect tabs:
   - Verify required tabs exist: Revenue Model, Income Statement, Scenarios, DCF, Sensitivity Analysis, Comparable Companies
3. **Read Task 3 markdown file** - Use Read tool to view valuation analysis
4. **Check chart files** - Verify that all 25-35 PNG files are present
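
The required-tab check in step 2 can be sketched without any spreadsheet library, since an XLSX file lists its sheet names in `xl/workbook.xml`. The `missing_tabs` helper is hypothetical and assumes the tab names match the list above exactly.

```python
import xml.etree.ElementTree as ET
import zipfile

S = "{http://schemas.openxmlformats.org/spreadsheetml/2006/main}"
REQUIRED_TABS = ["Revenue Model", "Income Statement", "Scenarios", "DCF",
                 "Sensitivity Analysis", "Comparable Companies"]


def missing_tabs(xlsx_path):
    """Hypothetical helper: return required tabs absent from the workbook."""
    with zipfile.ZipFile(xlsx_path) as workbook:
        root = ET.fromstring(workbook.read("xl/workbook.xml"))
    present = {sheet.get("name") for sheet in root.iter(f"{S}sheet")}
    # Assumption: exact, case-sensitive name match
    return [tab for tab in REQUIRED_TABS if tab not in present]
```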

**Note**: Task 2's financial model file now contains both the original modeling tabs (from Task 2) AND the valuation tabs (added by Task 3). This single Excel file contains all quantitative data needed for report assembly.

### Step 2: Extract Tables from Excel Using XLSX Skill

**Use Claude's XLSX skill to extract data from Excel files:**

#### Table 1: Page 1 Summary Financials

Use XLSX skill to:
1. Open `[Company]_Financial_Model_[Date].xlsx`
2. Read from `Income Statement` tab
3. Extract key rows: Revenue, Gross Profit, EBITDA, Net Income, EPS, FCF
4. Extract years: 2022A, 2023A, 2024A, 2025E, 2026E, 2027E
5. Create summary table with growth rates and margins
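
The growth and margin rows in step 5 can be derived from the extracted series. A minimal sketch, assuming the values have already been read into lists ordered by year; the figures and helper names are illustrative.

```python
YEARS = ["2022A", "2023A", "2024A", "2025E", "2026E", "2027E"]


def growth(series):
    """Year-over-year growth; the first year has no prior value, so it is None."""
    return [None] + [cur / prev - 1 for prev, cur in zip(series, series[1:])]


def margin(series, revenue):
    """Each value as a share of the same year's revenue."""
    return [value / rev for value, rev in zip(series, revenue)]


# Assumed values ($M) standing in for the Income Statement tab
revenue = [100, 120, 150, 180, 207, 230]
ebitda = [10, 15, 24, 36, 45, 55]

summary = {
    "Revenue": revenue,
    "YoY growth": growth(revenue),
    "EBITDA": ebitda,
    "EBITDA margin": margin(ebitda, revenue),
}
```

To show 2022A growth instead of a blank, also read 2021A revenue and drop that column after computing growth.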

#### Table 2: Full Income Statement (40-50 line items)

Use XLSX skill to:
1. Open `[Company]_Financial_Model_[Date].xlsx`
2. Read entire `Income Statement` tab
3. Extract all line items (40-50 rows)
4. Extract columns for historical (2020A-2024A) + projected years (2025E-2029E)
5. Include all margins and growth rates

#### Table 3: Revenue by Product (20-30 rows)

Use XLSX skill to:
1. Open `[Company]_Financial_Model_[Date].xlsx`
2. Read from `Revenue Model` tab
3. Navigate to product section (typically starts ~row 5)
4. Extract 20-30 rows showing each product category
5. Include columns: Product name, historical years, projected years, % of Total, YoY Growth

#### Table 4: Revenue by Geography (15-20 rows)

Use XLSX skill to:
1. Open `[Company]_Financial_Model_[Date].xlsx`
2. Read from `Revenue Model` tab
3. Navigate to geography section (typically starts ~row 40)
4. Extract 15-20 rows showing each geographic region
5. Include columns: Region, historical years, projected years, % of Total, YoY Growth
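
Because the starting rows for Tables 3 and 4 are only approximate, locating each block by its label is likely safer than hard-coding row numbers. A sketch assuming rows are tuples with the label in the first column; it ends each block at the "TOTAL REVENUE" row. The header labels, sample data, and helper names are hypothetical.

```python
def find_block(rows, header):
    """Hypothetical helper: rows after `header`, through the first 'TOTAL REVENUE' row."""
    labels = [str(row[0] or "").strip() for row in rows]
    start = labels.index(header) + 1  # raises ValueError if the header is absent
    block = []
    for row, label in zip(rows[start:], labels[start:]):
        if label:  # skip blank spacer rows
            block.append(row)
        if label.startswith("TOTAL REVENUE"):  # end-of-block marker
            return block
    raise ValueError(f"No total row found after {header!r}")


def share_of_total(block, col):
    """% of Total for one year column, using the last row as the total."""
    total = block[-1][col]
    return {row[0]: row[col] / total for row in block[:-1]}


# Assumed layout: (label, 2024A, 2025E)
rows = [
    ("Revenue by Product", None, None), ("Product A", 90, 110),
    ("Product B", 60, 70), ("TOTAL REVENUE", 150, 180), (None, None, None),
    ("Revenue by Geography", None, None), ("Region 1", 120, 135),
    ("Region 2", 30, 45), ("TOTAL REVENUE", 150, 180),
]
geo = find_block(rows, "Revenue by Geography")
print(share_of_total(geo, 2))  # {'Region 1': 0.75, 'Region 2': 0.25}
```

The product and geography totals should match in every year, which makes a useful cross-check.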

#### Table 5: Comparable Companies
**Extract from:** Task 3 valuation tabs in Task 2's financial model (`Comparable Companies` tab)

Use XLSX skill to:
1. Open `[Company]_Financial_Model_[Date].xlsx`
2. Read from `Comparable Companies` tab (added by Task 3)
3. Extract full table with company names as row headers
4. **CRITICAL**: Verify statistical summary rows are present at bottom:
   - Maximum
   - 75th Percentile
   - Median
   - 25th Percentile
   - Minimum
5. If statistical summary is missing, report ERROR
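
Steps 4 and 5 can be sketched as a single check. This assumes row labels sit in the first column and match the five names above, ignoring case; `require_stat_rows` is a hypothetical helper.

```python
STAT_ROWS = ["Maximum", "75th Percentile", "Median", "25th Percentile", "Minimum"]


def require_stat_rows(rows):
    """Hypothetical helper: raise if any statistical summary row is missing."""
    # Assumption: the label is in the first column of each row
    labels = {str(row[0]).strip().lower() for row in rows if row and row[0]}
    missing = [name for name in STAT_ROWS if name.lower() not in labels]
    if missing:
        raise ValueError(f"ERROR: comps table is missing {', '.join(missing)}")
    return True
```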

**Expected format:**
```
Company      Ticker  Mkt Cap  EV/Rev  EV/Rev  EV/EBITDA  EV/EBITDA  P/E   Rev     EBITDA
                     ($B)     LTM     NTM     LTM        NTM        NTM   Growth  Margin
[5-10 peers plus target, then statistical summary]
```

#### Additional Tables (7-15 more)
**Extract from Task 2 financial model (with Task 3 tabs):**

Use XLSX skill to extract these tables:

**DCF Assumptions Table** (Task 3 `DCF` tab)
- Open `[Company]_Financial_Model_[Date].xlsx`
- Read from DCF tab
- Extract columns A-C (Assumption, Value, Source)
- Extract first 20 rows

**DCF Sensitivity Matrix** (Task 3 `Sensitivity Analysis` tab)
- Read from Sensitivity Analysis tab
- Extract full sensitivity matrix
- WACC values as row headers
- Terminal growth rates as column headers
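
A quick sanity check can catch a transposed or misaligned matrix: with positive cash flows, value should fall as WACC rises and rise as terminal growth rises. A minimal sketch, assuming both sets of headers are in ascending order; the helper name and grid are illustrative.

```python
def sensitivity_is_consistent(matrix):
    """Hypothetical check: rows are ascending WACC, columns ascending growth."""
    rises_with_growth = all(
        a < b for row in matrix for a, b in zip(row, row[1:])
    )
    falls_with_wacc = all(
        a > b for col in zip(*matrix) for a, b in zip(col, col[1:])
    )
    return rises_with_growth and falls_with_wacc


# Assumed per-share values: WACC 9/10/11% down, growth 2/3/4% across
grid = [[66, 73, 82],
        [57, 62, 69],
        [50, 54, 59]]
print(sensitivity_is_consistent(grid))  # True
```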

**Scenario Comparison Table** (Task 2 `Scenarios` tab)
- Read from Scenarios tab
- Extract full scenario table
- Metrics as row headers (Revenue, EBITDA, Margins, etc.)
- Columns: Bull, Base, Bear

**Other supporting tables to extract:**
- Cash flow statement
- Balance sheet highlights
- Key metrics dashboard
- Margin bridge
- Working capital schedule
- TAM sizing table
- Market share table

**Create all 12-20 tables with proper formatting.**
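
Routing every extracted value through one formatter helps keep tables consistent. A minimal sketch; the conventions (one decimal, parentheses for negatives, "n/a" for blanks) and the `format_cell` helper are assumptions to adapt to house style.

```python
def format_cell(value, kind="number"):
    """Hypothetical helper: format a raw spreadsheet value for a Word table."""
    if value is None:
        return "n/a"  # assumed placeholder for empty cells
    templates = {"number": "{:,.1f}", "percent": "{:.1%}",
                 "multiple": "{:.1f}x", "per_share": "${:,.2f}"}
    text = templates[kind].format(abs(value))
    return f"({text})" if value < 0 else text  # parentheses mark negatives


print(format_cell(1234.5), format_cell(-0.032, "percent"), format_cell(14, "multiple"))
# 1,234.5 (3.2%) 14.0x
```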

### Step 3: Write Quantitative Sections

These sections interpret the financial model.

**Write in this order:**

#### A. Financial Analysis (1,200-1,800 words)
- Analyze historical performance from model
- Discuss trends in revenue, margins, cash flow
- Reference specific charts and tables
- Lead with numbers

#### B. Projection Assumptions (2,000-3,000 words) ⭐ CRITICAL
- Follow detailed structure from Report Structure section above
- Must be product-by-product (8-12 points per product)
- Must be region-by-region (6-8 points per region)
- Must include margin, opex, capex, working capital assumptions
- **This section separates amateur from professional analysis**

#### C. Scenario Analysis (1,500-2,000 words) ⭐ CRITICAL
- Follow detailed structure from Report Structure section above
- Bull case: specific parameters, catalysts, probability, valuation
- Base case: most likely scenario with rationale
- Bear case: downside triggers and parameters
- Comparison table and analysis
- **Must have specific quantified parameters for each scenario**

#### D. Growth Drivers (800-1,200 words)
- 3-5 key drivers with quantified opportunities
- Timeline and milestones
- Evidence from model

#### E. Valuation Methodology (800-1,200 words)
- DCF explanation with assumptions
- Comparables rationale
- Precedent transactions (if applicable)
- Reconciliation and weighting
- Price target derivation

### Step 4: Write Synthesis Sections

**Write in this order:**

#### A. Investment Thesis (800-1,200 words)
- 3-5 key pillars
- Each pillar: 200-300 words
- Lead with key statistic
- Quantify financial impact
- Include timeline

#### B. Risk Assessment (600-900 words)
- Pull from Task 1 research document
- Organize into 4 categories
- 8-12 risks total
- Each risk: 50-100 words

#### C. Price Target & Recommendation (300-500 words)
- Final recommendation
- Price target with upside %
- Key catalysts with timeframes
- Key risks to target

#### D. Investment Summary (500-700 words) - WRITE LAST
- Page 1 content
- 3-4 detailed bullets with bold headers
- Complete synthesis of all findings
- **Write this section LAST, after the full analysis is complete**

### Step 5: Integrate Company Content from Task 1

**CRITICAL INSTRUCTION**: Use the Task 1 research document almost verbatim. DO NOT rewrite it.

**The company research from Task 1 (6-8K words) is already professional, substantive analysis. Limit changes to the following:**
1. **Reformat for Word** - Convert markdown to DOCX formatting
2. **Insert charts inline** - Add relevant charts from Task 4 throughout the text
3. **Minor style adjustments** - Ensure consistent formatting with rest of report

**Extract these sections from Task 1 research document:**
- Company description (800-1,200 words) → **Use verbatim, insert company overview charts**
- Company history (800-1,200 words) → **Use verbatim, insert timeline chart**
- Management bios (1,000-1,400 words) → **Use verbatim, insert org chart if available**
- Products & services (700-1,000 words) → **Use verbatim, insert product portfolio charts**
- Customers & GTM (500-700 words) → **Use verbatim, insert customer segmentation charts**
- Industry overview (800-1,200 words) → **Use verbatim, insert market size evolution charts**
- Competitive landscape (700-1,000 words) → **Use verbatim, insert competitive positioning charts**
- TAM analysis (500-700 words) → **Use verbatim, insert TAM sizing charts**
- Risk assessment (600-900 words) → **Use verbatim, place in the Investment Thesis & Risks section**

**Chart Integration Strategy:**
- Every 200-300 words of text → Insert 1 chart
- Company 101 section (pages 6-17) should have 8-12 charts interspersed
- Place charts immediately after the paragraph that discusses the topic
- **Result**: Dense, visually rich pages (60-80% coverage)
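
The 200-300 word cadence can be sketched as a simple interleave. This assumes the charts are already ordered to follow the topics in the text, and uses 250 words as an assumed midpoint; the `interleave` helper is hypothetical.

```python
from collections import deque


def interleave(paragraphs, charts, every=250):
    """Hypothetical helper: place a chart after roughly every `every` words."""
    queue = deque(charts)
    layout, words = [], 0
    for paragraph in paragraphs:
        layout.append(("text", paragraph))
        words += len(paragraph.split())
        # Insert only at paragraph boundaries, then restart the word count
        if words >= every and queue:
            layout.append(("chart", queue.popleft()))
            words = 0
    return layout, list(queue)  # leftover charts still need a placement
```

Topic match takes priority over cadence: if a chart lands away from the paragraph that discusses it, move it.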

### Step 6: Assemble DOCX Report

**CRITICAL**: Create an actual DOCX file, NOT markdown.

**Assembly Order (Most Efficient):**

#### Phase A: Create Structure & Add Page 1
1. Create DOCX document
2. Set up professional styling (fonts, headers, footers)
3. Reserve Page 1 for the Investment Summary (write its content LAST, after all analysis is complete)
4. Add Table of Contents placeholder

#### Phase B: Copy Task 1 Content + Insert Charts
**This is 40-50% of the report - mostly programmatic conversion of Task 1 text plus chart insertion**

Use Claude's DOCX skill to:

1. **Initialize new DOCX document**
   - Create new Word document
   - Set professional styling (fonts, margins)

2. **Read Task 1 markdown file**
   - Use Read tool: `[Company]_Research_Document_[Date].md`
   - Identify sections by markdown headers (## Section Title)

3. **Extract and convert each section from Task 1 to Word format:**

**SECTION 1: Investment Thesis & Risks**
- Add heading: 'Investment Thesis & Risks' (level 1)
- Extract 'Risk Assessment' section from Task 1 markdown
- Convert markdown formatting to Word formatting (remove ##, **, etc.)
- Add paragraphs to Word document (split by blank lines)
- Add new 'Investment Thesis' heading (level 2)
- Write new investment thesis content (800-1,200 words based on all analysis)
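
The markdown conversion can be sketched as two steps: split the Task 1 file into sections and paragraphs, then split each paragraph into plain and bold runs for Word. This assumes sections use `## ` headers and handles only bold text (lists, links, and tables need extra handling); the helper names are hypothetical.

```python
import re


def split_sections(markdown):
    """Hypothetical helper: map each '## ' title to its paragraphs."""
    # re.split with one group yields [preamble, title1, body1, title2, body2, ...]
    parts = re.split(r"^## +(.+)$", markdown, flags=re.MULTILINE)
    return {
        title.strip(): [p.strip() for p in re.split(r"\n\s*\n", body) if p.strip()]
        for title, body in zip(parts[1::2], parts[2::2])
    }


def bold_runs(paragraph):
    """Return (text, is_bold) pairs; odd-indexed pieces were inside ** markers."""
    pieces = re.split(r"\*\*(.+?)\*\*", paragraph)
    return [(text, i % 2 == 1) for i, text in enumerate(pieces) if text]


# Illustrative input
sample = "# Title\n\n## Risk Assessment\n\n**Pricing.** Rivals may cut prices.\n\nSecond risk.\n"
sections = split_sections(sample)
print(bold_runs(sections["Risk Assessment"][0]))
# [('Pricing.', True), (' Rivals may cut prices.', False)]
```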

**SECTION 2: Company 101 (Pages 6-17)**
Copy each section from Task 1 verbatim with formatting conversion:

- **Company Overview**
  - Add heading: 'Company Overview' (level 1)
  - Extract 'Company Overview' section from Task 1
  - Convert to Word paragraphs
  - Insert chart: `task4_charts/chart_05_company_overview.png` (6 inches wide)

- **Company History**
  - Add heading: 'Company History' (level 1)
  - Extract 'Company History' section from Task 1
  - Convert to Word paragraphs
  - Insert chart: `task4_charts/chart_06_company_timeline.png` (6 inches wide)

- **Management Team**
  - Add heading: 'Management Team' (level 1)
  - Extract 'Management Team' section from Task 1
  - Convert to Word paragraphs
  - Insert chart: `task4_charts/chart_07_org_structure.png` (5 inches wide)

- **Products & Services**
  - Add heading: 'Products & Services' (level 1)
  - Extract 'Products & Services' section from Task 1
  - Add first paragraph
  - Insert chart: `task4_charts/chart_08_product_portfolio.png` (6 inches wide)
  - Add remaining paragraphs

- **Customers & Go-to-Market**
  - Add heading: 'Customers & Go-to-Market' (level 1)
  - Extract section from Task 1
  - Convert to Word paragraphs
  - Insert chart: `task4_charts/chart_09_customer_segments.png` (6 inches wide)

- **Industry Overview**
  - Add heading: 'Industry Overview' (level 1)
  - Extract section from Task 1
  - Add first paragraph
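  - Insert chart: `task4_charts/chart_10_market_size_evolution.png` (6 inches wide)
  - Add remaining paragraphs
  - Insert chart: `task4_charts/chart_11_industry_trends.png` (6 inches wide)
  - Chart numbers 10 and 11 are also used by the margin charts in Phase C, so confirm both filenames against `chart_index.txt`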

- **Competitive Landscape**
  - Add heading: 'Competitive Landscape' (level 1)
  - Extract section from Task 1
  - Add first paragraph
  - Insert chart: `task4_charts/chart_16_competitive_positioning.png` (6 inches wide)
  - Add remaining paragraphs
  - Insert chart: `task4_charts/chart_17_market_share.png` (5 inches wide)

- **Market Opportunity**
  - Add heading: 'Market Opportunity' (level 1)
  - Extract 'Market Opportunity' section from Task 1
  - Convert to Word paragraphs
  - Insert chart: `task4_charts/chart_15_TAM_sizing.png` (6 inches wide)

**Result after Phase B**: Pages 6-17 complete (~12 pages, 6-8K words, 8-12 charts embedded)

**Key Point**: READ Task 1's .md file programmatically and use the DOCX skill to INSERT the actual image files. No manual copy/paste is required.
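
Since `chart_10` and `chart_11` each appear with two different names in this workflow, looking charts up by descriptive name may be more reliable than by number. The sketch below also converts a width in inches to the EMU units DOCX uses (914,400 per inch) while preserving the aspect ratio. Both helpers are hypothetical and assume the `chart_NN_name.png` pattern.

```python
import struct
from pathlib import Path

EMU_PER_INCH = 914_400


def find_chart(name, folder="task4_charts"):
    """Hypothetical helper: resolve a chart by name, ignoring its number."""
    matches = sorted(Path(folder).glob(f"chart_*_{name}.png"))
    if len(matches) != 1:
        raise FileNotFoundError(f"{name}: expected 1 match, found {len(matches)}")
    return matches[0]


def size_in_emu(png_path, width_inches):
    """Return (width, height) in EMU, scaled to keep the aspect ratio."""
    with open(png_path, "rb") as png:
        header = png.read(24)
    # PNG stores pixel width and height as big-endian uint32 at bytes 16-23
    px_width, px_height = struct.unpack(">II", header[16:24])
    width = round(width_inches * EMU_PER_INCH)
    return width, round(width * px_height / px_width)
```

For example, `size_in_emu(find_chart("market_share"), 5)` would size the market share chart at 5 inches wide.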

#### Phase C: Add Financial Analysis with Data from Task 2
**This requires NEW WRITING interpreting quantitative data**

Use Claude's DOCX and XLSX skills to:

**SECTION 3: Financial Analysis (Pages 18-30)**

1. **Add section heading: 'Financial Analysis' (level 1)**

2. **Historical Financial Analysis (1,200-1,800 words) - NEW WRITING**
   - Add heading: 'Historical Performance' (level 2)
   - Use XLSX skill to open `[Company]_Financial_Model_[Date].xlsx`
   - Read `Income Statement` tab to extract historical data
   - Read `Revenue Model` tab to extract revenue trends
   - Calculate key metrics (e.g., revenue CAGR for 2020A-2024A, which spans four growth periods)
   - Write analytical paragraphs interpreting the trends (1,200-1,800 words)
   - Lead with specific numbers: "Revenue grew from $XXM in 2020 to $XXM in 2024, representing a XX% CAGR. This growth was driven by..."
   - Insert chart: `task4_charts/chart_02_revenue_growth_trajectory.png` (6 inches wide)

3. **Create Table: Full Income Statement**
   - Add heading: 'Historical Income Statement' (level 3)
   - Use XLSX skill to extract entire Income Statement tab (40-50 rows)
   - Create Word table with all columns (historical years 2020A-2024A + projected 2025E-2029E)
   - Include all line items: Revenue, COGS, Gross Profit, Operating Expenses, EBITDA, Net Income, etc.

4. **Add mandatory charts and tables for Revenue breakdown:**
   - Insert chart: `task4_charts/chart_03_revenue_by_product.png` (6.5 inches wide) ⭐ MANDATORY
   - **Create Table: Revenue by Product (20-30 rows)**
     - Use XLSX skill to extract from Revenue Model tab (product section, typically rows 5-35)
     - Create Word table showing each product category with historical and projected years
     - Include columns: Product name, historical years, projected years, % of Total, YoY Growth

   - Insert chart: `task4_charts/chart_04_revenue_by_geography.png` (6.5 inches wide) ⭐ MANDATORY
   - **Create Table: Revenue by Geography (15-20 rows)**
     - Use XLSX skill to extract from Revenue Model tab (geography section, typically rows 40-60)
     - Create Word table showing each geographic region with historical and projected years

5. **Add additional financial charts:**
   - Insert chart: `task4_charts/chart_10_gross_margin_evolution.png` (6 inches wide)
   - Insert chart: `task4_charts/chart_11_ebitda_margin_progression.png` (6 inches wide)
   - Insert chart: `task4_charts/chart_12_free_cash_flow_trend.png` (6 inches wide)

6. **Projection Assumptions (2,000-3,000 words) ⭐ CRITICAL - NEW WRITING**
   - Add heading: 'Projection Assumptions' (level 2)
   - Use XLSX skill to read Scenarios tab to inform assumptions
   - Use XLSX skill to read Revenue Model tab for specific product/geography projections
   - Add heading: 'Revenue Assumptions by Product' (level 3)
   - Write detailed product-by-product assumptions (8-12 points per major product)
   - Write detailed region-by-region assumptions (6-8 points per major region)
   - Include margin, opex, capex, working capital assumptions
   - **Total: 2,000-3,000 words of specific, quantified assumptions**

7. **Scenario Analysis (1,500-2,000 words) ⭐ CRITICAL - NEW WRITING**
   - Add heading: 'Scenario Analysis' (level 2)
   - Use XLSX skill to extract scenario data from Scenarios tab
   - Extract Bull/Base/Bear parameters for key metrics (2029E Revenue, EBITDA Margin, etc.)
   - Write Bull Case (500-700 words): specific parameters, catalysts, probability, valuation
   - Write Base Case (300-500 words): most likely scenario with rationale
   - Write Bear Case (500-700 words): downside triggers, parameters, probability, valuation
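   - Write Scenario Comparison (200-300 words)
   - Keep the four parts within 1,500-2,000 words combined (their upper bounds add up to 2,200, so not every part can run to its maximum)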
   - Insert chart: `task4_charts/chart_14_scenario_comparison.png` (6 inches wide)
   - **Create Table: Scenario Comparison**
     - Use XLSX skill to extract from Scenarios tab
     - Create Word table with Bull/Base/Bear columns and key metrics as rows

8. **Growth Drivers (800-1,200 words) - NEW WRITING**
   - Add heading: 'Key Growth Drivers' (level 2)
   - Write 3-5 key drivers with specific quantified opportunities
   - Include timelines and milestones
   - Reference specific data from financial model
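
The growth metrics in steps 2 and 4 (CAGR, YoY Growth, % of Total) are easy to get wrong by one period. A minimal sketch follows, assuming the values have already been read from the model; the function names and figures are hypothetical.

```python
def cagr(start: float, end: float, start_year: int, end_year: int) -> float:
    """Compound annual growth rate; 2020-2024 spans 4 periods, not 5."""
    periods = end_year - start_year
    if start <= 0 or end <= 0 or periods <= 0:
        raise ValueError("CAGR needs positive values and at least one period")
    return (end / start) ** (1 / periods) - 1


def yoy(values: list[float]) -> list[float]:
    """Year-over-year growth; the result is one item shorter than the input."""
    return [curr / prev - 1 for prev, curr in zip(values, values[1:])]


def share_of_total(segments: dict[str, float]) -> dict[str, float]:
    """Each segment as a fraction of the total for a single year."""
    total = sum(segments.values())
    return {name: value / total for name, value in segments.items()}


# Hypothetical revenue in $M, for illustration only.
print(f"{cagr(100.0, 207.36, 2020, 2024):.1%}")  # 20.0%
```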

**Result after Phase C**: Pages 18-30 complete (~13 pages, 5-7K words, 7-8 charts, 6-8 tables)
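
Before quoting scenario probabilities and valuations in the Scenario Analysis text, it helps to confirm they are internally consistent. This sketch assumes each of Bull/Base/Bear has one probability and one per-share value; the probability-weighted blend is an illustrative cross-check, and all names and numbers are hypothetical.

```python
import math


def probability_weighted_value(scenarios: dict[str, tuple[float, float]]) -> float:
    """scenarios maps 'Bull'/'Base'/'Bear' to (probability, value per share)."""
    total_probability = sum(p for p, _ in scenarios.values())
    if not math.isclose(total_probability, 1.0, abs_tol=1e-9):
        raise ValueError(f"Probabilities sum to {total_probability:.1%}, not 100%")
    # Valuations should be ordered Bear <= Base <= Bull.
    if not scenarios["Bear"][1] <= scenarios["Base"][1] <= scenarios["Bull"][1]:
        raise ValueError("Scenario values are out of order")
    return sum(p * value for p, value in scenarios.values())


# Hypothetical inputs; real values come from the Task 3 scenario-based valuations.
example = {"Bull": (0.25, 160.0), "Base": (0.50, 120.0), "Bear": (0.25, 70.0)}
print(probability_weighted_value(example))  # 117.5
```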

**Key Point**: Use the XLSX skill to READ data from Task 2's Excel file, base the NEW analytical writing on that data, and use the DOCX skill to turn the same data into Word tables.
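
The row ranges given for the Revenue Model tab (typically 5-35 and 40-60) vary by model, so locating each block by its label is usually safer than hard-coding rows. A minimal sketch, assuming the tab has been read into a list of row tuples with labels in the first column; the labels, figures, and `extract_section` helper are hypothetical.

```python
def extract_section(rows: list[tuple], start_label: str, end_label: str) -> list[tuple]:
    """Return rows from start_label through the next end_label, inclusive."""
    labels = [
        str(row[0]).strip().lower() if row and row[0] is not None else ""
        for row in rows
    ]
    start = labels.index(start_label.lower())
    # Search after the start row, since a label like "Total Revenue" can repeat.
    end = labels.index(end_label.lower(), start + 1)
    return rows[start : end + 1]


# Hypothetical sheet contents; adjust the labels to match the actual model.
sheet = [
    ("Revenue by Product", "2024A", "2025E"),
    ("Product A", 60, 72),
    ("Product B", 40, 46),
    ("Total Revenue", 100, 118),
    (None, None, None),
    ("Revenue by Geography", "2024A", "2025E"),
    ("North America", 70, 80),
    ("International", 30, 38),
    ("Total Revenue", 100, 118),
]
by_geography = extract_section(sheet, "Revenue by Geography", "Total Revenue")
```

A missing label raises `ValueError`, which is preferable to silently copying the wrong rows into a Word table.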

#### Phase D: Add Valuation Analysis from Task 3
**Mix of copying Task 3 analysis + inserting data from Excel**

Use Claude's DOCX and XLSX skills to:

**SECTION 4: Valuation Analysis (Pages 31-40)**

1. **Add section heading: 'Valuation Analysis' (level 1)**

2. **Read Task 3 markdown file**
   - Use Read tool: `[Company]_Valuation_Analysis_[Date].md`
   - Identify sections by markdown headers: DCF Analysis, Comparable Companies, Price Target

3. **DCF Analysis section**
   - Add heading: 'DCF Analysis' (level 2)
   - Extract 'DCF Analysis' section from Task 3 markdown
   - Convert markdown to Word paragraphs
   - Insert chart: `task4_charts/chart_28_dcf_sensitivity_heatmap.png` (6 inches wide) ⭐ MANDATORY

   - **Create Table: DCF Key Assumptions**
     - Add heading: 'DCF Key Assumptions' (level 3)
     - Use XLSX skill to open `[Company]_Financial_Model_[Date].xlsx`
     - Read DCF tab (columns A-C, first 20 rows: Assumption, Value, Source)
     - Create Word table from extracted data

   - **Create Table: DCF Sensitivity Matrix**
     - Use XLSX skill to read Sensitivity Analysis tab
     - Extract full sensitivity matrix (WACC values as rows, terminal growth as columns)
     - Create Word table showing valuation at different parameter combinations

   - Insert chart: `task4_charts/chart_29_dcf_waterfall.png` (6 inches wide)

4. **Comparable Companies section**
   - Add heading: 'Comparable Companies Analysis' (level 2)
   - Extract 'Comparable Companies' section from Task 3 markdown
   - Convert markdown to Word paragraphs

   - **Create Table: Comparable Companies ⭐ CRITICAL**
     - Add heading: 'Comparable Companies' (level 3)
     - Use XLSX skill to read Comparable Companies tab
     - Extract full table including:
       - 5-10 peer companies plus target company
       - Statistical summary rows (Maximum, 75th Percentile, Median, 25th Percentile, Minimum)
     - Create Word table with all columns: Ticker, Market Cap, EV/Revenue (LTM & NTM), EV/EBITDA (LTM & NTM), P/E (NTM), Revenue Growth, EBITDA Margin
     - **Verify statistical summary is included in table**

   - Insert chart: `task4_charts/chart_31_peer_multiples_comparison.png` (6 inches wide)

5. **Valuation Summary**
   - Insert chart: `task4_charts/chart_32_valuation_football_field.png` (6.5 inches wide) ⭐ MANDATORY

   - **Create Table: Valuation Summary**
     - Use XLSX skill to read Valuation Summary tab
     - Extract valuation methods (DCF, Comps, Precedent Transactions if applicable)
     - Create Word table showing: Method, Low Case, Base Case, High Case, Weight, Weighted Value

6. **Price Target & Recommendation**
   - Add heading: 'Price Target and Recommendation' (level 2)
   - Extract 'Price Target' section from Task 3 markdown
   - Convert markdown to Word paragraphs
   - Verify the section includes the final recommendation (BUY/HOLD/SELL), price target with % upside, key catalysts, and key risks
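
The Valuation Summary table (step 5) and the % upside (step 6) can be cross-checked with simple arithmetic. This sketch assumes Weighted Value means Base Case times Weight; confirm that against the Valuation Summary tab. The function names, weights, and prices are hypothetical.

```python
import math


def blended_value(methods: list[tuple[str, float, float]]) -> float:
    """methods holds (name, base case value per share, weight)."""
    total_weight = sum(weight for _, _, weight in methods)
    if not math.isclose(total_weight, 1.0, abs_tol=1e-9):
        raise ValueError(f"Weights sum to {total_weight:.1%}, not 100%")
    # Assumption: Weighted Value = Base Case x Weight for each method.
    return sum(base * weight for _, base, weight in methods)


def upside(target: float, current_price: float) -> float:
    """Upside (or downside, if negative) from the current share price."""
    return target / current_price - 1


# Hypothetical inputs, for illustration only.
methods = [("DCF", 125.0, 0.5), ("Comps", 115.0, 0.4), ("Precedent", 130.0, 0.1)]
value = blended_value(methods)
print(f"${value:.2f}, {upside(value, 100.0):.1%} upside")  # $121.50, 21.5% upside
```

If the recomputed value differs from the price target in the Task 3 markdown by more than rounding, resolve the gap before writing Page 1.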

**Result after Phase D**: Pages 31-40 complete (~10 pages, 3-4K words, 5-6 charts including the 4 listed above, 4-5 tables)
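
One way to verify the statistical summary rows in the comps table is to recompute them from the peer rows. This sketch assumes the model uses inclusive quartiles (Excel's `QUARTILE.INC` convention) and excludes the target company from the statistics; the `comps_summary` helper and the multiples are hypothetical.

```python
import statistics


def comps_summary(values: list) -> dict[str, float]:
    """Summary rows for one column of peer multiples; None marks NM/blank cells."""
    data = [v for v in values if v is not None]
    # method="inclusive" follows the same interpolation as QUARTILE.INC.
    q1, median, q3 = statistics.quantiles(data, n=4, method="inclusive")
    return {
        "Maximum": max(data),
        "75th Percentile": q3,
        "Median": median,
        "25th Percentile": q1,
        "Minimum": min(data),
    }


# Hypothetical peer EV/EBITDA multiples (target company excluded by assumption).
summary = comps_summary([8.0, 10.0, None, 12.0, 14.0, 20.0])
```

If the model uses `QUARTILE.EXC` instead, switch to `method="exclusive"` so the percentiles match.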

**Key Point**: Use the Read tool on Task 3's .md file for the written analysis, and use the XLSX skill to READ Task 3's valuation tabs (added to Task 2's model file) for the quantitative tables.
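
Pulling a named section out of the Task 3 markdown amounts to reading from its header until the next header of the same or higher level. A minimal sketch, assuming `#`-style headers and no `#` lines inside code fences; the helper name and sample text are hypothetical.

```python
import re

HEADING = re.compile(r"^(#{1,6})\s+(.*)$")


def extract_markdown_section(text: str, title: str) -> str:
    """Return the body under the first header containing title, subsections included."""
    collected = []
    level = None
    for line in text.splitlines():
        match = HEADING.match(line)
        if level is None:
            if match and title.lower() in match.group(2).lower():
                level = len(match.group(1))
            continue
        # Stop at the next header of equal or higher rank.
        if match and len(match.group(1)) <= level:
            break
        collected.append(line)
    if level is None:
        raise KeyError(f"Section not found: {title}")
    return "\n".join(collected).strip()


# Hypothetical file contents.
sample = "\n".join([
    "## DCF Analysis", "DCF text.", "### WACC", "WACC text.",
    "## Comparable Companies", "Comps text.",
])
dcf_section = extract_markdown_section(sample, "DCF Analysis")
```

The returned text still contains markdown syntax, which must be converted to Word styles before it goes into the report.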

#### Phase E: Add Appendices & Finalize

Use Claude's DOCX skill to:

**SECTION 5: Appendices (Pages 41-50)**

1. **Data Sources & References**
   - Add heading: 'Data Sources & References' (level 1)
   - List all sources used throughout the report
   - Organize by category:
     - SEC Filings (10-K, 10-Q, DEF 14A, 8-K with EDGAR links)
     - Earnings Calls (with transcript links)
     - Company Materials (investor presentations, press releases)
     - Industry Reports (Gartner, Forrester, etc.)
     - News Articles
   - **CRITICAL**: All URLs must be clickable hyperlinks (not plain text)
   - Include dates for all sources

2. **Additional Tables**
   - Add heading: 'Additional Tables' (level 1)
   - Add extended financial projections
   - Add detailed assumptions tables
   - Add any supporting tables that didn't fit in main sections
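
A clickable link in a DOCX file needs two pieces: an external relationship entry and a `w:hyperlink` element that points to it by ID. The DOCX skill may handle this for you; the sketch below only shows the underlying XML. The helper name, relationship ID, link color, and URL are hypothetical.

```python
from xml.sax.saxutils import escape, quoteattr

HYPERLINK_REL = (
    "http://schemas.openxmlformats.org/officeDocument/2006/relationships/hyperlink"
)


def hyperlink_parts(rel_id: str, url: str, text: str) -> tuple[str, str]:
    """Return (relationship XML, paragraph-level hyperlink XML)."""
    # Goes in word/_rels/document.xml.rels; quoteattr escapes & in query strings.
    relationship = (
        f'<Relationship Id={quoteattr(rel_id)} Type="{HYPERLINK_REL}" '
        f'Target={quoteattr(url)} TargetMode="External"/>'
    )
    # Goes inside a <w:p> in word/document.xml; blue underline is a style choice.
    element = (
        f"<w:hyperlink r:id={quoteattr(rel_id)}><w:r><w:rPr>"
        '<w:color w:val="0563C1"/><w:u w:val="single"/></w:rPr>'
        f'<w:t xml:space="preserve">{escape(text)}</w:t></w:r></w:hyperlink>'
    )
    return relationship, element


# Hypothetical ID and URL; the ID must be unique within the .rels file.
rel, link = hyperlink_parts("rId101", "https://example.com/f?type=10-K&y=2024", "10-K")
```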

#### Phase F: Write Page 1 Investment Summary
**Write Page 1 NOW, after all analysis is complete**
- INITIATING COVERAGE header
- Rating box
- 3-4 detailed bullets synthesizing entire report
- Financial summary table
- Stock price chart

#### Phase G: Add Table of Contents & Page Numbers
- Auto-generate TOC
- Add page numbers to all pages
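
In Word, both the TOC and page numbers are fields rather than static text. As a sketch of the XML involved, assuming section headings use the built-in Heading 1-3 styles; the `field_paragraph` helper and placeholder strings are hypothetical.

```python
from xml.sax.saxutils import escape


def field_paragraph(instruction: str, placeholder: str) -> str:
    """Build a paragraph holding a complex field (begin/separate/end markers)."""
    return (
        "<w:p>"
        '<w:r><w:fldChar w:fldCharType="begin"/></w:r>'
        f'<w:r><w:instrText xml:space="preserve"> {escape(instruction)} </w:instrText></w:r>'
        '<w:r><w:fldChar w:fldCharType="separate"/></w:r>'
        # The placeholder is the cached result shown until the field is updated.
        f"<w:r><w:t>{escape(placeholder)}</w:t></w:r>"
        '<w:r><w:fldChar w:fldCharType="end"/></w:r>'
        "</w:p>"
    )


# TOC over heading levels 1-3 with hyperlinked entries (assumes Heading 1-3 styles).
toc_xml = field_paragraph(r'TOC \o "1-3" \h \z \u', "Update field to build TOC")
# Current page number, placed in the footer part.
page_xml = field_paragraph("PAGE", "1")
```

The TOC shows only its placeholder until the field is updated, so update it before delivery and confirm the entries appear.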

**Key formatting requirements:**
- Professional fonts (Calibri, Arial, or similar)
- Proper headers and footers with page numbers
- Section breaks between major sections
- Embed all 25-35 charts inline throughout text
- Insert all 12-20 tables inline with text
- **All URLs as clickable hyperlinks** (NOT plain text)
- **60-80% page density** - Every page has text AND visuals

**Visual Density Strategy:**
```
Good page layout example:
┌─────────────────────────────┐
│ Section Header              │
│ Text paragraph (200 words)  │
│ [Chart embedded]            │
│ Text paragraph (200 words)  │
│ [Table embedded]            │
│ Text paragraph (200 words)  │
│ [Chart embedded]            │
└─────────────────────────────┘

BAD - Avoid:
- Full page with only one chart
- Multiple pages of pure text
- Charts grouped at end of sections
```

**Result**: A text-dense 30-50 page report with charts and tables interspersed throughout
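
The layout rules above can be roughly screened before rendering by walking the content in order. This sketch assumes the report is represented as `(kind, word_count)` pairs and uses 300 words as the cutoff; the representation and helper name are hypothetical, and it does not measure actual page density.

```python
def density_issues(blocks: list[tuple[str, int]], max_words: int = 300) -> list[str]:
    """Flag long text runs and back-to-back visuals; any non-'text' kind is a visual."""
    issues = []
    words_since_visual = 0
    previous_was_visual = False
    for index, (kind, words) in enumerate(blocks):
        if kind == "text":
            words_since_visual += words
            previous_was_visual = False
            continue
        if words_since_visual > max_words:
            issues.append(f"block {index}: {words_since_visual} words since last visual")
        if previous_was_visual:
            issues.append(f"block {index}: back-to-back visuals")
        words_since_visual = 0
        previous_was_visual = True
    # Catch a long text run at the very end of the report.
    if words_since_visual > max_words:
        issues.append(f"end: {words_since_visual} words since last visual")
    return issues


# Hypothetical content sequence.
layout = [("text", 200), ("chart", 0), ("text", 250), ("text", 180), ("table", 0), ("chart", 0)]
issues = density_issues(layout)
```

Treat the flags as prompts for review: a chart followed directly by its data table can be a deliberate pairing.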

---

## File Operations Summary

**Throughout the entire assembly process, use Claude's DOCX and XLSX skills with actual file operations:**

**Reading Input Files:**
- ✓ Use Read tool: `[Company]_Research_Document_[Date].md` - Read Task 1 research
- ✓ Use XLSX skill: Open `[Company]_Financial_Model_[Date].xlsx` and read tabs - Extract tables from Task 2/3
- ✓ Use Read tool: `[Company]_Valuation_Analysis_[Date].md` - Read Task 3 analysis
- ✓ Use DOCX skill: Insert images from `task4_charts/chart_XX.png` files

**Writing Output File:**
- ✓ Use DOCX skill: Create new Word document
- ✓ Use DOCX skill: Add paragraphs (text from input .md files)
- ✓ Use DOCX skill: Create tables (data from Excel files read via XLSX skill)
- ✓ Use DOCX skill: Insert images (chart .png files)
- ✓ Use DOCX skill: Save final file as `[Company]_Initiation_Report_[Date].docx`

**Do NOT manually copy/paste. Use Claude's built-in skills to:**
1. Read from .md files (Task 1, Task 3) using Read tool
2. Read from .xlsx files (Task 2 with Task 3 tabs) using XLSX skill
3. Read from .png files (Task 4) as image files
4. Write to .docx file (Task 5 output) using DOCX skill

This approach is efficient, reproducible, and ensures all data flows correctly from source files to final report.
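
A quick existence check on the input files catches a missing task before any writing starts. A minimal sketch, assuming all inputs sit in one folder and the charts zip has been extracted to `task4_charts/`; the `missing_inputs` helper is hypothetical.

```python
from glob import escape
from pathlib import Path


def missing_inputs(folder: Path, company: str) -> list[str]:
    """Return a list of problems; an empty list means all inputs were found."""
    name = escape(company)  # Neutralize glob characters such as [ in the name.
    patterns = {
        "Task 1 research": f"{name}_Research_Document_*.md",
        "Task 2 model": f"{name}_Financial_Model_*.xlsx",
        "Task 3 valuation": f"{name}_Valuation_Analysis_*.md",
    }
    problems = [label for label, pattern in patterns.items() if not any(folder.glob(pattern))]
    # Assumption: charts were extracted to task4_charts/ inside the same folder.
    chart_count = len(list(folder.glob("task4_charts/chart_*.png")))
    if not 25 <= chart_count <= 35:
        problems.append(f"Task 4 charts: found {chart_count}, expected 25-35")
    return problems
```

Call it as `missing_inputs(Path("."), "Tesla")` and stop if the list is not empty. It confirms that files exist, not that their contents are complete.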

### Step 7: Quality Check

**Run comprehensive verification:**

```
═══════════════════════════════════════════════════════════
REPORT QUALITY CHECKLIST
═══════════════════════════════════════════════════════════

LENGTH REQUIREMENTS:
- [ ] Report is 30-50 pages (count: ____ pages)
- [ ] Word count is 10,000-15,000 (count: ____ words)
- [ ] 25-35 charts embedded (count: ____ charts)
- [ ] 12-20 tables included (count: ____ tables)

PAGE 1 FORMAT:
- [ ] "INITIATING COVERAGE" header present
- [ ] Thesis-focused title (not generic)
- [ ] Rating box complete with all elements
- [ ] Stock price chart (Figure 1) embedded
- [ ] 3-4 detailed bullets with ■ character
- [ ] Each bullet has **bold header** + 3-5 sentences
- [ ] Financial summary table included
- [ ] Years noted as "A" (actual) and "E" (estimate)

SECTION WORD COUNTS:
- [ ] Investment Thesis: 800-1,200 words
- [ ] Risk Assessment: 600-900 words
- [ ] Company Description: 800-1,200 words
- [ ] Management Bios: 1,000-1,400 words (300-400 per exec for 3-4 execs)
- [ ] Products & Services: 700-1,000 words
- [ ] Financial Analysis: 1,200-1,800 words
- [ ] **Projection Assumptions: 2,000-3,000 words** ⭐ CRITICAL
- [ ] **Scenario Analysis: 1,500-2,000 words** ⭐ CRITICAL
- [ ] Growth Drivers: 800-1,200 words
- [ ] Valuation Methodology: 800-1,200 words

MANDATORY CHARTS (4 TOTAL):
- [ ] Revenue by Product (stacked area) embedded ⭐
- [ ] Revenue by Geography (stacked bar) embedded ⭐
- [ ] DCF Sensitivity (heatmap) embedded ⭐
- [ ] Valuation Football Field embedded ⭐

MANDATORY TABLES:
- [ ] Page 1 financial summary table
- [ ] Full income statement (40-50 line items)
- [ ] Revenue by product table (20-30 rows)
- [ ] Revenue by geography table (15-20 rows)
- [ ] Comparable companies table with statistical summary ⭐
- [ ] DCF assumptions table
- [ ] Scenario comparison table
- [ ] Additional 5-13 tables

CITATIONS & HYPERLINKS:
- [ ] All figures have source lines
- [ ] All tables have source lines
- [ ] All URLs are clickable hyperlinks (NOT plain text)
- [ ] Test 5-10 random hyperlinks to verify they work
- [ ] Data Sources & References page included
- [ ] All sources have dates

DATA ACCURACY:
- [ ] All numbers match financial model exactly
- [ ] Revenue figures consistent across all tables/text
- [ ] Price target matches valuation analysis
- [ ] All growth rates calculated correctly
- [ ] All percentages sum to 100% where applicable

CONTENT REUSE (CRITICAL):
- [ ] Task 1 content used almost verbatim (not rewritten)
- [ ] Company 101 sections (pages 6-17) copied from Task 1 with only formatting changes
- [ ] Writing effort focused on quantitative sections (financial analysis, projections, scenarios)

VISUAL DENSITY (CRITICAL):
- [ ] Every page has BOTH text AND visuals (not pure text pages)
- [ ] Charts interspersed throughout (not grouped at end)
- [ ] Average 1+ chart per page (30-50 pages = 25-35+ charts)
- [ ] Charts appear every 200-300 words of text
- [ ] 60-80% page density achieved across entire report

FORMATTING:
- [ ] No markdown syntax visible (no #, ##, **, etc.)
- [ ] Professional fonts throughout
- [ ] Headers and footers present
- [ ] Page numbers present
- [ ] Section breaks appropriate
- [ ] Charts embedded (not just file paths)
- [ ] Tables formatted professionally

WRITING QUALITY:
- [ ] Lead with numbers (not generic statements)
- [ ] Use "vs." not "versus"
- [ ] Quantify everything
- [ ] Professional tone throughout
- [ ] No typos or grammatical errors
- [ ] Specific examples (not vague statements)

═══════════════════════════════════════════════════════════
FINAL VERIFICATION
═══════════════════════════════════════════════════════════

IF ALL ITEMS CHECKED: ✓ READY FOR DELIVERY

IF ANY ITEMS UNCHECKED: ✗ FIX BEFORE DELIVERY

═══════════════════════════════════════════════════════════
```

**IF ANY ITEM FAILS, DO NOT DELIVER. Fix before proceeding.**
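
Several checklist counts can be read straight from the DOCX package, which is a zip of XML parts. A minimal sketch using only the standard library, assuming links are `w:hyperlink` elements and charts are embedded pictures; the `audit_docx` helper is hypothetical. Page count is left out because it depends on rendering.

```python
import re
import xml.etree.ElementTree as ET
import zipfile

W = "{http://schemas.openxmlformats.org/wordprocessingml/2006/main}"
A = "{http://schemas.openxmlformats.org/drawingml/2006/main}"
URL = re.compile(r"https?://\S+")
MARKDOWN = re.compile(r"\*\*|^#{1,6}\s")


def audit_docx(path) -> dict:
    """Count words, images, and tables; flag plain-text URLs and leftover markdown."""
    with zipfile.ZipFile(path) as archive:
        root = ET.fromstring(archive.read("word/document.xml"))
    # Text nodes inside w:hyperlink count as clickable (field-based links are not detected).
    linked = {t for link in root.iter(W + "hyperlink") for t in link.iter(W + "t")}
    words, plain_urls, markdown_paragraphs = 0, [], 0
    for paragraph in root.iter(W + "p"):
        nodes = list(paragraph.iter(W + "t"))
        text = "".join(t.text or "" for t in nodes)
        unlinked = "".join(t.text or "" for t in nodes if t not in linked)
        words += len(text.split())  # Includes text inside table cells.
        plain_urls.extend(URL.findall(unlinked))
        markdown_paragraphs += bool(MARKDOWN.search(text))
    return {
        "words": words,
        "images": sum(1 for _ in root.iter(A + "blip")),  # All pictures, not only charts.
        "tables": sum(1 for _ in root.iter(W + "tbl")),
        "plain_urls": plain_urls,
        "markdown_paragraphs": markdown_paragraphs,
    }
```

Run it on the saved report, e.g. `audit_docx("Tesla_Initiation_Report_2024-10-27.docx")`, and copy the counts into the checklist. It supplements the manual review rather than replacing it.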

---

## Writing Style Guidelines

### Lead with Numbers (CRITICAL)

✓ **CORRECT**: "Revenue increased 150% YoY to $250M in Q4 2024, driven by..."
✗ **INCORRECT**: "The company saw strong revenue growth this quarter..."

✓ **CORRECT**: "EBITDA margin expanded 500bps to 30% vs. 25% in FY2023"
✗ **INCORRECT**: "EBITDA margin expanded versus the prior year"

✓ **CORRECT**: "Market share increased 3 percentage points to 18% vs. 15% in 2023"
✗ **INCORRECT**: "Market share increased compared to last year"

✓ **CORRECT**: "Management expects 40-50% revenue growth in FY2025E"
✗ **INCORRECT**: "Management expects strong revenue growth"

### Professional Writing Standards

- **Front-load**: Most important information first
- **Data-driven**: Lead with numbers and metrics
- **Specific**: Concrete examples, not generic statements
- **Objective**: Present facts, acknowledge risks
- **Confident**: State views clearly with supporting evidence
- **Active voice**: "We estimate revenue will reach $500M"
- **Precise**: Avoid "might", "could", "possibly"

### Number Formatting

**Consistency:**
- Billions: $X.XB (e.g., "$2.5B")
- Millions: $XXXM (e.g., "$250M")
- Always specify: YoY, QoQ, CAGR
- Basis points for small margin changes: "500bps"
- Year format: "2024A" (actual), "2025E" (estimate)
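
Routing every figure through the same formatters keeps these conventions consistent across text and tables. A minimal sketch, assuming dollar amounts arrive in millions and margins as fractions; the function names are hypothetical.

```python
def fmt_dollars(millions: float) -> str:
    """$X.XB at or above $1,000M after rounding, otherwise $XXXM."""
    sign = "-" if millions < 0 else ""
    amount = abs(millions)
    if round(amount) >= 1000:
        return f"{sign}${amount / 1000:.1f}B"
    return f"{sign}${amount:.0f}M"


def fmt_bps(old_margin: float, new_margin: float) -> str:
    """Size of a margin change; the sentence supplies 'expanded' or 'contracted'."""
    return f"{round(abs(new_margin - old_margin) * 10_000)}bps"


def fmt_year(year: int, last_actual: int) -> str:
    """Append A for reported years and E for estimates."""
    return f"{year}{'A' if year <= last_actual else 'E'}"


print(fmt_dollars(2500), fmt_dollars(250))  # $2.5B $250M
print(fmt_bps(0.25, 0.30), fmt_year(2025, 2024))  # 500bps 2025E
```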

### Use "vs." not "versus"
✓ **CORRECT**: "Gross margin of 65% vs. 60% in prior year"
✗ **INCORRECT**: "Gross margin of 65% versus 60% in prior year"
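
The word-level rules in this section ("versus", "might", "could", "possibly") can be screened with a simple search. A sketch, assuming the report text is available as a list of paragraphs; the `style_flags` helper and sample sentences are hypothetical.

```python
import re

DISCOURAGED = re.compile(r"\b(versus|might|could|possibly)\b", re.IGNORECASE)


def style_flags(paragraphs: list[str]) -> list[tuple[int, str]]:
    """Return (paragraph index, matched word) for each discouraged word."""
    return [
        (index, match.group(1).lower())
        for index, text in enumerate(paragraphs)
        for match in DISCOURAGED.finditer(text)
    ]


# Hypothetical paragraphs.
flags = style_flags(["Margin of 65% vs. 60%", "Margin could rise versus peers"])
print(flags)  # [(1, 'could'), (1, 'versus')]
```

Review each match by hand, since direct quotes from management should keep their original wording.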

---

## Common Pitfalls to Avoid

**⚠️ MOST COMMON MISTAKE: TAKING SHORTCUTS DUE TO LENGTH**

Many reports fail because they use placeholders like "details would be included here" or "see model for data" instead of actually writing/extracting the content. **DO NOT DO THIS.** Write every section in full. Extract every table. Embed every chart. Use whatever tokens are needed.

1. **Rewriting Task 1 content**: DO NOT rewrite the 6-8K words from Task 1. Use almost verbatim - just reformat and add charts. Focus writing effort on quantitative sections (projections, scenarios, valuation).
2. **Sparse pages**: Every page must have BOTH text AND visuals. Target 60-80% page density. Insert charts every 200-300 words.
3. **Grouping charts at end**: Charts must be interspersed throughout text, not grouped. Place chart immediately after paragraph discussing that topic.
4. **Writing in markdown**: Use DOCX format, NOT markdown
5. **Skipping Page 1 format**: Must follow exact institutional format
6. **Generic bullets**: Page 1 bullets need bold headers + specific data
7. **Short sections**: Must meet minimum word counts
8. **Thin assumptions**: Projection Assumptions MUST be 2,000-3,000 words with product-by-product and region-by-region detail
9. **Vague scenarios**: Must have specific parameters for Bull/Base/Bear
10. **Plain text URLs**: All citations must be clickable hyperlinks
11. **Missing statistical summary**: Comps table must have max/75th/median/25th/min
12. **Charts not embedded**: All 25-35 charts must be IN document, not just referenced
13. **Numbers don't match model**: Verify all figures against source
14. **Skipping verification**: Quality check is NOT optional

---

## Success Criteria

A successful equity research report should:

1. **Meet all length requirements**
   - 30-50 pages (MINIMUM 30)
   - 10,000-15,000 words (MINIMUM 10,000)
   - 25-35 charts embedded
   - 12-20 tables included

2. **Have properly formatted Page 1**
   - "INITIATING COVERAGE" header
   - Rating box, analyst info, chart, bullets, table

3. **Meet all section word count minimums**
   - Especially Projection Assumptions (2,000-3,000) ⭐
   - And Scenario Analysis (1,500-2,000) ⭐

4. **Include all 4 mandatory charts**
   - Revenue by product (stacked area) ⭐
   - Revenue by geography (stacked bar) ⭐
   - DCF sensitivity (heatmap) ⭐
   - Valuation football field ⭐

5. **Have management bios**
   - 300-400 words each for 3-4 key executives

6. **Include comprehensive comps table**
   - With statistical summary (max/75th/median/25th/min)

7. **Have all citations as clickable hyperlinks**
   - Test multiple links to verify they work

8. **Be professionally formatted**
   - 60-80% page density
   - No markdown syntax visible
   - Charts and tables embedded properly

9. **Have numbers matching model exactly**
   - Verify all figures against Excel model

10. **Enable informed investment decision**
    - Client should understand the company, its valuation, and its risks
    - Report should be indistinguishable from JPM/GS/MS research

---

## Output Files

**Primary Deliverable:**
`[Company]_Initiation_Report_[Date].docx`

**Example**: `Tesla_Initiation_Report_2024-10-27.docx`

**Supporting Deliverable:**
`[Company]_Financial_Model_[Date].xlsx` (from Task 2, including the valuation tabs added in Task 3)

**Both files should be packaged together for final delivery.**

---

## Final Note

This is the culmination of all equity research work from Tasks 1-4. The output should be:
- **Comprehensive**: 30-50 pages covering all aspects
- **Professional**: Indistinguishable from major investment bank research
- **Actionable**: Enables reader to make informed investment decision
- **Publication-ready**: Can be delivered directly to clients

**Standard**: JPMorgan, Goldman Sachs, Morgan Stanley institutional equity research.

**Quality bar**: Client-ready initiation report suitable for publication.

---

## 🔥 FINAL REMINDER: NO SHORTCUTS, NO COMPROMISES

**Use whatever tokens are needed to deliver a complete, professional report.**

This is not a draft. This is not a summary. This is not an outline. This is the **FINAL PUBLICATION-READY REPORT**.

- Write every section in full (10,000-15,000 words; MINIMUM 10,000)
- Embed every chart (all 25-35 charts throughout)
- Extract and include every table (12-20 tables; MINIMUM 12)
- Copy all Company 101 content from Task 1 almost verbatim, with formatting changes only (6-8K words)
- Write detailed projection assumptions (2,000-3,000 words)
- Write comprehensive scenario analysis (1,500-2,000 words)
- Deliver 30-50 pages (MINIMUM 30) with 60-80% page density

**Running low on tokens is expected and acceptable for this task. Keep going.**

This represents the complete professional work product. Deliver institutional-quality research worthy of a $1M+ investment decision.
