# Valuation Methodologies for Equity Research

This reference document provides comprehensive guidance on the three primary valuation methodologies used in equity research: Discounted Cash Flow (DCF), Trading Comparables, and Precedent Transactions.

## Table of Contents

1. [Discounted Cash Flow (DCF) Analysis](#discounted-cash-flow-dcf-analysis)
2. [Trading Comparables Analysis](#trading-comparables-analysis)
3. [Precedent Transactions Analysis](#precedent-transactions-analysis)
4. [Valuation Reconciliation](#valuation-reconciliation)

---

## Discounted Cash Flow (DCF) Analysis

### Overview

DCF analysis values a company at the present value of its projected future cash flows. It is widely considered the most theoretically sound method because it ties value to the cash the business generates rather than to market prices.

### Step-by-Step DCF Process

#### 1. Historical Financial Analysis
- Collect 3-5 years of historical financials
- Calculate historical FCF = EBIT × (1 - Tax Rate) + D&A - CapEx - Increase in NWC
- Analyze historical growth rates and margins
- Identify trends and cyclicality

#### 2. Build Revenue Projections (5-10 years)
**Approaches:**
- **Top-down**: Start with market size (TAM) → Market share → Revenue
- **Bottom-up**: Units sold × Price per unit
- **Hybrid**: Combine multiple drivers

**Key Considerations:**
- Management guidance and historical growth
- Industry growth rates and market trends
- Competitive dynamics and market share evolution
- Product pipeline and new market opportunities
- Macroeconomic factors
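
The top-down and bottom-up approaches can be run side by side as a cross-check. This is a minimal sketch: the function names, market size, share, volume, price, and growth rates are all hypothetical.

```python
def top_down_revenue(tam: float, market_share: float) -> float:
    """Revenue as a share of the total addressable market."""
    return tam * market_share


def bottom_up_revenue(units: float, price: float) -> float:
    """Revenue as units sold times price per unit."""
    return units * price


# Hypothetical base-year inputs ($M; units in millions)
tam, tam_growth = 20_000.0, 0.06
share, share_gain = 0.10, 0.005  # share rises 0.5 points per year
units, unit_growth = 40.0, 0.08
price, price_growth = 50.0, 0.02

top_down, bottom_up = [], []
for t in range(1, 6):  # five forecast years
    top_down.append(
        top_down_revenue(tam * (1 + tam_growth) ** t, share + share_gain * t)
    )
    bottom_up.append(
        bottom_up_revenue(units * (1 + unit_growth) ** t, price * (1 + price_growth) ** t)
    )

# Relative gap between the two builds in each year
gaps = [td / bu - 1 for td, bu in zip(top_down, bottom_up)]
```

A wide or widening gap suggests that the share assumptions and the volume/price assumptions describe different scenarios and need reconciling.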

#### 3. Project Operating Expenses
- **COGS**: As % of revenue (analyze historical margins)
- **SG&A**: Often semi-fixed; model as % of revenue with scale effects
- **R&D**: Critical for tech/pharma; model as % of revenue
- **D&A**: Based on CapEx assumptions

**Calculate EBIT** = Revenue - COGS - Operating Expenses (SG&A, R&D, and any D&A not already included in COGS or SG&A)
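
One way to model the semi-fixed behavior of SG&A is a fixed base plus a variable percentage of revenue. The sketch below assumes that split, assumes COGS and SG&A exclude D&A, and uses hypothetical figures throughout.

```python
def project_ebit(revenue: float, cogs_pct: float, sga_fixed: float,
                 sga_variable_pct: float, rd_pct: float, da: float) -> float:
    """EBIT = Revenue - COGS - (SG&A + R&D + D&A)."""
    cogs = revenue * cogs_pct
    # Assumption: SG&A = fixed base + variable share of revenue
    sga = sga_fixed + revenue * sga_variable_pct
    rd = revenue * rd_pct
    # Assumption: D&A is reported separately, so it is deducted once here
    return revenue - cogs - (sga + rd + da)


# Hypothetical two-year comparison ($M)
ebit_y1 = project_ebit(2_000, 0.55, 100, 0.10, 0.08, da=80)
ebit_y2 = project_ebit(2_400, 0.55, 100, 0.10, 0.08, da=96)
margin_y1, margin_y2 = ebit_y1 / 2_000, ebit_y2 / 2_400
```

Because the fixed SG&A is spread over more revenue, the EBIT margin rises in the second year even though every percentage input is unchanged.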

#### 4. Calculate Unlevered Free Cash Flow
```
EBIT
× (1 - Tax Rate)
= NOPAT (Net Operating Profit After Tax)
+ Depreciation & Amortization
- Capital Expenditures
- Increase in Net Working Capital
= Unlevered Free Cash Flow (UFCF)
```
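
The same build as a small function, assuming a flat tax rate applied to EBIT; the function name and inputs are hypothetical.

```python
def unlevered_fcf(ebit: float, tax_rate: float, da: float,
                  capex: float, increase_in_nwc: float) -> float:
    """UFCF = NOPAT + D&A - CapEx - Increase in NWC."""
    nopat = ebit * (1 - tax_rate)  # tax on EBIT, so no interest tax shield
    return nopat + da - capex - increase_in_nwc


# Hypothetical inputs ($M)
ufcf = unlevered_fcf(ebit=360, tax_rate=0.25, da=80, capex=100, increase_in_nwc=20)
print(ufcf)  # 230.0
```

The interest tax shield is left out here because the after-tax cost of debt in WACC already captures it.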

**CapEx Assumptions:**
- Maintenance CapEx: Required to maintain current operations (typically 2-4% of revenue)
- Growth CapEx: Required for expansion
- Consider industry benchmarks and company guidance

**Net Working Capital:**
- NWC = (Accounts Receivable + Inventory) - Accounts Payable
- Model as % of revenue or days (DSO, DIO, DPO)
- An increase in NWC is a use of cash
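
The days-based approach can be sketched as follows, assuming a 365-day year, DSO measured on revenue, and DIO and DPO measured on COGS. All figures are hypothetical.

```python
def nwc_from_days(revenue: float, cogs: float, dso: float, dio: float,
                  dpo: float, days_in_year: int = 365) -> float:
    """NWC = (Accounts Receivable + Inventory) - Accounts Payable."""
    receivables = revenue * dso / days_in_year
    inventory = cogs * dio / days_in_year
    payables = cogs * dpo / days_in_year  # assumption: DPO is based on COGS
    return receivables + inventory - payables


# Hypothetical: revenue and COGS grow 10% while the days stay constant ($M)
prior_nwc = nwc_from_days(2_000, 1_100, dso=45, dio=60, dpo=30)
current_nwc = nwc_from_days(2_200, 1_210, dso=45, dio=60, dpo=30)
increase_in_nwc = current_nwc - prior_nwc  # positive, so it reduces UFCF
```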

#### 5. Determine Terminal Value

**Method A: Perpetuity Growth Method**
```
Terminal Value = FCF(final year) × (1 + g) / (WACC - g)
```
- g = perpetual growth rate (typically 2-3%, not exceeding long-term nominal GDP growth); the formula is valid only when g < WACC
- Use when the company has reached stable, mature growth

**Method B: Exit Multiple Method**
```
Terminal Value = EBITDA(final year) × Exit Multiple
```
- Exit multiple based on current trading comps
- More appropriate for cyclical businesses
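
Each method implies a value for the other's key input, which makes a useful consistency check. The sketch below rearranges the perpetuity formula to solve for g; the function names and inputs are hypothetical.

```python
def tv_perpetuity(fcf: float, wacc: float, g: float) -> float:
    """Method A: FCF x (1 + g) / (WACC - g)."""
    if g >= wacc:
        raise ValueError("g must be below WACC")
    return fcf * (1 + g) / (wacc - g)


def tv_exit_multiple(ebitda: float, multiple: float) -> float:
    """Method B: EBITDA x exit multiple."""
    return ebitda * multiple


def implied_growth(tv: float, fcf: float, wacc: float) -> float:
    """Solve TV = FCF x (1 + g) / (WACC - g) for g."""
    return (tv * wacc - fcf) / (tv + fcf)


# Hypothetical final-year figures ($M)
fcf, ebitda, wacc = 300.0, 500.0, 0.09
tv_a = tv_perpetuity(fcf, wacc, g=0.025)
tv_b = tv_exit_multiple(ebitda, multiple=11.0)

implied_multiple = tv_a / ebitda             # about 9.5x
implied_g = implied_growth(tv_b, fcf, wacc)  # about 3.4%
```

With these inputs, the 11.0x exit multiple implies perpetual growth above the 2-3% range, a prompt to revisit the multiple.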

#### 6. Calculate Weighted Average Cost of Capital (WACC)

```
WACC = (E/V × Cost of Equity) + (D/V × Cost of Debt × (1 - Tax Rate))
```

**Cost of Equity (using CAPM):**
```
Cost of Equity = Risk-Free Rate + Beta × Equity Risk Premium
```
- Risk-Free Rate: 10-year Treasury yield
- Beta: Regression of stock returns vs. market (or use comparable beta)
- Equity Risk Premium: Historical average ~5-6%

**Cost of Debt:**
```
Cost of Debt = Risk-Free Rate + Credit Spread
```
- Use the company's current borrowing rate or the yield implied by its traded bonds
- If no bonds are outstanding, estimate the spread from the company's credit rating or from similarly rated issuers

**Capital Structure:**
- E/V = Market value of equity / Total value
- D/V = Market value of debt / Total value
- Use target capital structure, not current (if significantly different)
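
Putting the three pieces together, a minimal sketch assuming a capital structure of only common equity and debt; the rates and market values are hypothetical placeholders, not current market data.

```python
def cost_of_equity(risk_free: float, beta: float, erp: float) -> float:
    """CAPM: Risk-Free Rate + Beta x Equity Risk Premium."""
    return risk_free + beta * erp


def wacc(equity: float, debt: float, ke: float, kd: float, tax_rate: float) -> float:
    """Market-value-weighted cost of equity and after-tax cost of debt."""
    total = equity + debt  # assumption: no preferred stock in the structure
    return equity / total * ke + debt / total * kd * (1 - tax_rate)


# Hypothetical inputs
risk_free, credit_spread = 0.04, 0.02
ke = cost_of_equity(risk_free, beta=1.2, erp=0.055)
kd = risk_free + credit_spread  # pre-tax cost of debt
discount_rate = wacc(equity=4_000, debt=1_000, ke=ke, kd=kd, tax_rate=0.25)
print(f"{discount_rate:.2%}")  # 9.38%
```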

#### 7. Discount Cash Flows to Present Value

```
PV = Σ [FCFt / (1 + WACC)^t] + [Terminal Value / (1 + WACC)^n]
```
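
A direct translation of the formula, assuming annual cash flows received at year-end; the cash flows, terminal value, and rate are hypothetical.

```python
def present_value(fcfs: list[float], terminal_value: float,
                  wacc: float) -> tuple[float, float]:
    """Return (PV of projected FCF, PV of terminal value)."""
    # Assumption: end-of-year discounting, first cash flow at t = 1
    pv_fcf = sum(fcf / (1 + wacc) ** t for t, fcf in enumerate(fcfs, start=1))
    pv_tv = terminal_value / (1 + wacc) ** len(fcfs)  # discounted from year n
    return pv_fcf, pv_tv


# Hypothetical inputs ($M)
pv_fcf, pv_tv = present_value([100.0, 110.0, 121.0], terminal_value=1_331.0, wacc=0.10)
total_pv = pv_fcf + pv_tv
tv_share = pv_tv / total_pv  # fraction of value coming from the terminal value
```

Reporting `tv_share` shows how much of the result depends on terminal assumptions rather than the explicit forecast.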

#### 8. Calculate Enterprise Value and Equity Value

```
Enterprise Value = PV of Projected FCF + PV of Terminal Value
Less: Net Debt (Total Debt - Cash)
Plus: Non-operating Assets
Less: Minority Interest
Less: Preferred Stock
= Equity Value

Price Per Share = Equity Value / Diluted Shares Outstanding
```
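
The bridge from enterprise value to price per share, sketched with hypothetical balance sheet items and a fixed diluted share count.

```python
def equity_value(ev: float, debt: float, cash: float, non_operating: float = 0.0,
                 minority_interest: float = 0.0, preferred: float = 0.0) -> float:
    """Deduct claims ranking ahead of common equity; add non-operating assets."""
    net_debt = debt - cash
    return ev - net_debt + non_operating - minority_interest - preferred


# Hypothetical inputs ($M; shares in millions)
equity = equity_value(ev=5_200, debt=1_200, cash=200, non_operating=50,
                      minority_interest=30, preferred=20)
price_per_share = equity / 100  # assumption: 100M diluted shares
print(price_per_share)  # 42.0
```

Cash is already netted against debt, so it should not be counted again under non-operating assets.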

### DCF Sensitivity Analysis

Always perform sensitivity analysis on key variables:

1. **Two-way sensitivity table**: WACC vs. Terminal Growth Rate
2. **Revenue growth scenarios**: Base / Bull / Bear cases
3. **Margin assumptions**: Operating leverage scenarios
4. **Terminal multiple sensitivity**: If using exit multiple method

**Example Sensitivity Table:**
```
           Terminal Growth Rate
WACC      2.0%    2.5%    3.0%
8.0%      $45     $48     $52
9.0%      $40     $43     $46
10.0%     $36     $39     $41
```
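
A table of this shape can be generated by re-running the valuation for each WACC and growth pair. The cash flows, net debt, and share count below are hypothetical, so the prices will not match the example table.

```python
def dcf_price(fcfs: list[float], wacc: float, g: float,
              net_debt: float, shares: float) -> float:
    """Price per share from a perpetuity-growth DCF with year-end discounting."""
    pv_fcf = sum(fcf / (1 + wacc) ** t for t, fcf in enumerate(fcfs, start=1))
    terminal_value = fcfs[-1] * (1 + g) / (wacc - g)
    ev = pv_fcf + terminal_value / (1 + wacc) ** len(fcfs)
    return (ev - net_debt) / shares


# Hypothetical inputs ($M; shares in millions)
fcfs = [230.0, 250.0, 270.0, 290.0, 310.0]
waccs = [0.08, 0.09, 0.10]
growth_rates = [0.02, 0.025, 0.03]

grid = {(w, g): dcf_price(fcfs, w, g, net_debt=1_000, shares=100)
        for w in waccs for g in growth_rates}

# One row per WACC, one column per terminal growth rate
print("WACC  " + "".join(f"{g:>8.1%}" for g in growth_rates))
for w in waccs:
    print(f"{w:<6.1%}" + "".join(f"{grid[w, g]:>8.2f}" for g in growth_rates))
```

Prices should rise left to right and fall top to bottom; any other pattern points to a model error.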

### Common DCF Pitfalls to Avoid

1. **Double-counting growth**: Don't project high growth without corresponding investment (CapEx, NWC)
2. **Unrealistic terminal growth**: Should not exceed long-term GDP growth
3. **Ignoring cyclicality**: Normalize earnings for cyclical businesses
4. **Wrong cash flow definition**: Use unlevered FCF, not net income
5. **Inconsistent assumptions**: Match discount rate to cash flows (unlevered FCF → WACC)

---

## Trading Comparables Analysis

### Overview

Trading comps analysis values a company based on how the public markets price similar companies. The result is a relative valuation that reflects current market sentiment.

### Step-by-Step Comps Process

#### 1. Select Comparable Companies

**Selection Criteria:**
- Same industry/sector (primary criterion)
- Similar business model and revenue streams
- Comparable size (market cap, revenue)
- Similar growth profile and margins
- Similar end markets and geographies

**Typical Universe:**
- Start with 8-15 companies
- Remove companies with unique circumstances
- Final set of 5-10 companies

#### 2. Gather Financial Information

**Required Data:**
- Current stock price and shares outstanding
- Latest fiscal year financial statements
- Next-twelve-months (NTM) consensus estimates
- Historical growth rates

**Calculate Market Metrics:**
- Market Cap = Share Price × Shares Outstanding
- Enterprise Value = Market Cap + Debt + Minority Interest + Preferred - Cash
- Net Debt = Total Debt - Cash & Equivalents

#### 3. Calculate Valuation Multiples

**Enterprise Value Multiples:**
- **EV/Revenue**: Good for early-stage/high-growth companies
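- **EV/EBITDA**: Most common; widely used for capital-intensive businesses because it is unaffected by depreciation policy
- **EV/EBIT**: Useful when capital intensity (and therefore D&A) varies significantly across comps, since EBIT is stated after D&A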

**Equity Value Multiples:**
- **P/E (Price/Earnings)**: Most widely used
- **P/B (Price/Book)**: Good for financial institutions
- **P/S (Price/Sales)**: For unprofitable companies

**Calculate for:**
- Last Twelve Months (LTM) - historical
- Next Twelve Months (NTM) - forward-looking (preferred)
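
The market metrics and multiples above can be computed per company as in this sketch. The `Comp` structure and its figures are hypothetical; call it once with LTM figures and once with NTM figures, without mixing periods.

```python
from dataclasses import dataclass
from typing import Optional


@dataclass
class Comp:  # hypothetical structure ($M, except per-share values)
    price: float
    diluted_shares: float
    debt: float
    cash: float
    minority_interest: float = 0.0
    preferred: float = 0.0

    @property
    def market_cap(self) -> float:
        return self.price * self.diluted_shares

    @property
    def enterprise_value(self) -> float:
        return (self.market_cap + self.debt + self.minority_interest
                + self.preferred - self.cash)


def ratio(value: float, metric: float) -> Optional[float]:
    """Return None (not meaningful) when the denominator is zero or negative."""
    return value / metric if metric > 0 else None


def multiples(comp: Comp, revenue: float, ebitda: float,
              ebit: float, eps: float) -> dict:
    ev = comp.enterprise_value
    return {
        "EV/Revenue": ratio(ev, revenue),  # EV pairs with pre-interest metrics
        "EV/EBITDA": ratio(ev, ebitda),
        "EV/EBIT": ratio(ev, ebit),
        "P/E": ratio(comp.price, eps),     # price pairs with post-interest earnings
    }


peer = Comp(price=50, diluted_shares=200, debt=2_500, cash=500)
ntm = multiples(peer, revenue=4_000, ebitda=1_000, ebit=750, eps=2.50)
```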

#### 4. Analyze and Select Multiples

**Create Comparable Company Table:**

| Company | Market Cap | EV/Revenue | EV/EBITDA | EV/EBIT | P/E (NTM) | Revenue Growth | EBITDA Margin |
|---------|-----------|------------|-----------|---------|-----------|----------------|---------------|
| Comp A  | $10B      | 3.5x       | 12.0x     | 18.0x   | 22.0x     | 15%            | 28%           |
| Comp B  | $8B       | 3.0x       | 10.5x     | 16.0x   | 19.0x     | 12%            | 27%           |
| ...     | ...       | ...        | ...       | ...     | ...       | ...            | ...           |
| Median  | -         | **3.2x**   | **11.0x** | **17.0x** | **20.5x** | 13%            | 27.5%         |

**Adjustments:**
- Remove outliers (typically >2 standard deviations)
- Consider using median instead of mean (less affected by outliers)
- Weight multiples if some comps are more comparable
- Adjust for differences in growth, margins, risk
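
The outlier screen and the median-versus-mean point can be sketched together. This assumes a single pass using the sample standard deviation, and the multiples are hypothetical.

```python
from statistics import mean, median, stdev


def drop_outliers(values: list[float], threshold: float = 2.0) -> list[float]:
    """Keep values within `threshold` sample standard deviations of the mean."""
    mu, sigma = mean(values), stdev(values)
    return [v for v in values if abs(v - mu) <= threshold * sigma]


# Hypothetical EV/EBITDA multiples, including one extreme value
ev_ebitda = [12.0, 10.5, 11.0, 11.5, 10.0, 9.5, 12.5, 25.0]
screened = drop_outliers(ev_ebitda)

print(mean(ev_ebitda), median(ev_ebitda))  # 12.75 11.25
print(mean(screened), median(screened))    # 11.0 11.0
```

With five or fewer comps, no value can lie more than 2 sample standard deviations from the mean, so the rule removes nothing and outliers need to be judged by inspection.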

#### 5. Apply Multiples to Target Company

**Example Calculation:**
```
Target Company NTM EBITDA = $500M
Selected EV/EBITDA Multiple = 11.0x
Implied Enterprise Value = $500M × 11.0x = $5,500M

Less: Net Debt = $1,000M
Equity Value = $4,500M

Shares Outstanding = 100M
Implied Price Per Share = $45.00
```
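
The same calculation as a reusable function, run across the Comp B, selected, and Comp A multiples to show the spread. It assumes net debt is the only claim ahead of equity, as in the example; the function name is hypothetical.

```python
def implied_price(ebitda: float, multiple: float,
                  net_debt: float, shares: float) -> float:
    """Implied share price from an EV/EBITDA multiple."""
    enterprise_value = ebitda * multiple
    # Assumption: no minority interest or preferred stock
    return (enterprise_value - net_debt) / shares


# $M; shares in millions
prices = {m: implied_price(500, m, net_debt=1_000, shares=100)
          for m in (10.5, 11.0, 12.0)}
print(prices)  # {10.5: 42.5, 11.0: 45.0, 12.0: 50.0}
```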

#### 6. Select Appropriate Multiple

**Choose based on:**
- **EV/Revenue**: High-growth, unprofitable companies (tech, biotech pre-profit)
- **EV/EBITDA**: Most common; capital-intensive industries (manufacturing, telecom)
- **P/E**: Profitable companies with a stable capital structure (consumer, retail)
- **Sector-specific**: P/B for banks, EV/Production for oil & gas, EV/Subscriber for media

### Premium/Discount Analysis

Apply premiums or discounts based on:
- **Growth premium**: Higher growth → higher multiple
- **Profitability**: Higher margins → higher multiple
- **Size**: Larger companies typically trade at premium (liquidity)
- **Market position**: Market leaders → premium
- **Geographic**: Developed vs. emerging markets

---

## Precedent Transactions Analysis

### Overview

Precedent transactions analysis values a company based on the prices paid for similar companies in M&A deals. Those prices include control premiums and strategic value.

### Step-by-Step Process

#### 1. Identify Relevant Transactions

**Selection Criteria:**
- Same or similar industry
- Similar size (within 0.5x to 2x target's size)
- Similar business characteristics
- Recent transactions (last 3-5 years preferred)
- Announced and closed deals (avoid withdrawn deals)

**Typical Universe:**
- 5-10 transactions minimum
- Focus on recent deals and weight them more heavily

#### 2. Gather Transaction Details

**Required Information:**
- Transaction date (announcement and close)
- Acquisition price and structure (cash, stock, mixed)
- Target's financials at time of transaction
- Strategic rationale and synergies
- Control premium paid

**Sources:**
- SEC filings (S-4, 8-K, proxy statements)
- Press releases and investor presentations
- M&A databases (CapIQ, FactSet, Bloomberg)

#### 3. Calculate Transaction Multiples

**Same multiples as trading comps, but based on transaction value:**

```
Transaction Value = Equity Purchase Price + Assumed Debt - Cash Acquired

EV/Revenue (LTM) = Transaction Value / Target's LTM Revenue
EV/EBITDA (LTM) = Transaction Value / Target's LTM EBITDA
EV/EBIT (LTM) = Transaction Value / Target's LTM EBIT
```

**Calculate Control Premium:**
```
Control Premium = (Offer Price - Unaffected Price) / Unaffected Price
```
- Unaffected Price = Target's stock price 1-2 days before announcement
- Typical range: 20-40%
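
Both calculations for a single deal, sketched for a hypothetical all-cash offer in which the equity purchase price is the offer price times diluted shares.

```python
def transaction_value(offer_price: float, diluted_shares: float,
                      assumed_debt: float, cash_acquired: float) -> float:
    """Equity purchase price + assumed debt - cash acquired."""
    # Assumption: all-cash offer, so consideration per share is fixed
    return offer_price * diluted_shares + assumed_debt - cash_acquired


def control_premium(offer_price: float, unaffected_price: float) -> float:
    """(Offer Price - Unaffected Price) / Unaffected Price."""
    return (offer_price - unaffected_price) / unaffected_price


# Hypothetical deal ($M, except per-share values)
tv = transaction_value(27.0, diluted_shares=160, assumed_debt=900, cash_acquired=220)
ev_revenue = tv / 1_250  # target's LTM revenue
ev_ebitda = tv / 400     # target's LTM EBITDA
premium = control_premium(27.0, unaffected_price=20.0)
print(tv, ev_revenue, ev_ebitda, f"{premium:.0%}")  # 5000.0 4.0 12.5 35%
```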

#### 4. Analyze Precedent Transactions

**Create Precedent Transactions Table:**

| Date | Target | Acquirer | Deal Value | EV/Revenue | EV/EBITDA | Premium | Rationale |
|------|--------|----------|------------|------------|-----------|---------|-----------|
| Q1'24 | CompX | BuyerA | $5.0B | 4.0x | 14.0x | 35% | Market consolidation |
| Q3'23 | CompY | BuyerB | $3.5B | 3.5x | 12.5x | 28% | Strategic fit |
| Median | - | - | - | **3.8x** | **13.0x** | **31%** | - |

#### 5. Apply to Target Company

**Important Considerations:**
- Precedent multiples are typically higher than trading multiples because they include a control premium
- Adjust for differences in transaction rationale
- Consider market conditions at time of transactions vs. current
- Weight recent transactions more heavily

**Example Calculation:**
```
Target Company LTM EBITDA = $450M
Selected EV/EBITDA Multiple = 13.0x (precedent)
vs Trading Comps Multiple = 11.0x

Implied EV (Precedent) = $450M × 13.0x = $5,850M
Implied EV (Trading) = $450M × 11.0x = $4,950M

Implied Control Premium = $5,850M / $4,950M - 1 = 18%
```
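
The 18% compares enterprise values, while the control premium defined in step 3 is measured on share price. This sketch converts between the two, assuming the $1,000M net debt from the trading comps example applies in both cases.

```python
ltm_ebitda = 450.0  # $M
net_debt = 1_000.0  # $M; assumption carried over from the trading comps example

ev_precedent = ltm_ebitda * 13.0
ev_trading = ltm_ebitda * 11.0

# Premium measured on enterprise value
ev_premium = ev_precedent / ev_trading - 1
# Premium measured on equity value (equals the per-share premium at a fixed share count)
equity_premium = (ev_precedent - net_debt) / (ev_trading - net_debt) - 1

print(f"{ev_premium:.1%} {equity_premium:.1%}")  # 18.2% 22.8%
```

With positive net debt, the same dollar uplift lands on a smaller equity base, so the equity premium is the figure to compare with the 20-40% range.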

### Adjustments to Transaction Multiples

**Consider adjusting for:**
- **Market conditions**: Bull vs. bear market (M&A activity levels)
- **Deal structure**: Strategic vs. financial buyer
- **Synergies**: Transactions with high synergies command premiums
- **Competitive dynamics**: Single vs. multiple bidders
- **Recency**: Older transactions are less relevant
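
One possible way to down-weight older deals is exponential decay. The scheme and the two-year half-life are assumptions for illustration; the multiples come from the CompX and CompY rows, which are two quarters apart.

```python
def recency_weighted(deals: list[tuple[float, float]], half_life: float) -> float:
    """Weighted mean of (multiple, age in years); weight halves every half_life."""
    weights = [0.5 ** (age / half_life) for _, age in deals]
    total = sum(w * multiple for w, (multiple, _) in zip(weights, deals))
    return total / sum(weights)


# Ages are measured from the most recent deal
deals = [(14.0, 0.0), (12.5, 0.5)]
weighted_multiple = recency_weighted(deals, half_life=2.0)  # hypothetical half-life
```

The result sits slightly above the 13.25x simple average because the newer deal carries the higher multiple.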

---

## Valuation Reconciliation

### Creating a Valuation Bridge

Present all three methods in a single framework:

**Example Valuation Summary:**

| Method | Enterprise Value | Equity Value | Price/Share | Weight | Weighted Price/Share |
|--------|------------------|--------------|-------------|--------|----------------------|
| DCF Analysis | $5,200M | $4,200M | $42.00 | 50% | $21.00 |
| Trading Comps | $5,500M | $4,500M | $45.00 | 30% | $13.50 |
| Precedent Trans. | $5,850M | $4,850M | $48.50 | 20% | $9.70 |
| **Weighted Avg** | - | - | **$44.20** | 100% | **$44.20** |
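
The table's arithmetic as a short sketch, with a guard that the weights sum to 100%; the function name is hypothetical.

```python
from math import isclose


def blended_price(methods: dict[str, tuple[float, float]]) -> float:
    """Weighted average of (price per share, weight) pairs."""
    if not isclose(sum(weight for _, weight in methods.values()), 1.0):
        raise ValueError("weights must sum to 100%")
    return sum(price * weight for price, weight in methods.values())


summary = {
    "DCF Analysis": (42.00, 0.50),
    "Trading Comps": (45.00, 0.30),
    "Precedent Trans.": (48.50, 0.20),
}
weighted_avg = blended_price(summary)
print(f"${weighted_avg:.2f}")  # $44.20
```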

### Weighting the Methods

**Typical Weighting:**
- **DCF**: 40-60% (fundamental value, but assumes accuracy of projections)
- **Trading Comps**: 25-40% (reflects current market sentiment)
- **Precedent Trans.**: 15-25% (less relevant unless M&A likely)

**Adjust weights based on:**
- **Confidence in forecasts**: Higher confidence → higher DCF weight
- **Market conditions**: Bull/bear market affects comps reliability
- **M&A likelihood**: Higher if company in play or industry consolidating
- **Company maturity**: Mature companies → higher weight on comps; growth → higher DCF weight

### Valuation Range

Always present a valuation range, not a point estimate:

**Approach:**
- **Base Case**: Most likely scenario
- **Bull Case**: Optimistic assumptions (revenue growth, margins)
- **Bear Case**: Conservative assumptions

**Example:**
```
Bear Case: $38 - $40
Base Case: $42 - $46
Bull Case: $48 - $52

Recommendation: BUY with target price of $45 (midpoint of base case)
```

### Sanity Checks

**Cross-check valuation with:**
1. **Historical multiples**: Is current valuation in line with history?
2. **Peer comparison**: Justified premium/discount vs. peers?
3. **Implied growth**: What growth is market pricing in?
4. **Implied returns**: IRR from current price to target price
5. **Market cap analysis**: Does total market cap make sense?
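
Checks 3 and 4 can be approximated quickly. This sketch assumes a single-stage perpetuity for implied growth and ignores dividends for implied return; all inputs are hypothetical.

```python
def market_implied_growth(ev: float, fcf: float, wacc: float) -> float:
    """Solve EV = FCF x (1 + g) / (WACC - g) for g."""
    # Assumption: one constant growth rate forever (single-stage model)
    return (ev * wacc - fcf) / (ev + fcf)


def implied_return(current_price: float, target_price: float, years: float) -> float:
    """Annualized return; equals the IRR when there are no interim dividends."""
    return (target_price / current_price) ** (1 / years) - 1


# Hypothetical inputs ($M for EV and FCF)
g_market = market_implied_growth(ev=5_000, fcf=300, wacc=0.09)
irr = implied_return(current_price=40.0, target_price=44.0, years=1)
print(f"{g_market:.1%} {irr:.1%}")  # 2.8% 10.0%
```

Comparing the implied return with the cost of equity indicates whether the target price compensates for the risk taken.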

---

## Conclusion

Using all three valuation methods provides a robust framework for determining fair value:

- **DCF** provides intrinsic value based on fundamentals
- **Trading Comps** reflect current market valuation
- **Precedent Transactions** indicate M&A value and control premium

The key is to understand the assumptions driving each method and to present a well-reasoned valuation range that considers multiple scenarios and methodologies.
