---
name: thesis-tracker
description: Maintain and update investment theses for portfolio positions and watchlist names. Track key data points, catalysts, and thesis milestones over time. Use when updating a thesis with new information, reviewing position rationale, or checking if a thesis is still intact. Triggers on "update thesis for [company]", "is my thesis still intact", "thesis check", "add data point to [company]", or "review my positions".
---

# Thesis Tracker

## Workflow

### Step 1: Define or Load Thesis

If creating a new thesis, capture:
- **Company**: Name and ticker
- **Position**: Long or Short
- **Thesis statement**: The core thesis in 1-2 sentences (e.g., "Long ACME: margin expansion from pricing power + operating leverage as mix shifts to software")
- **Key pillars**: 3-5 supporting arguments
- **Key risks**: 3-5 risks that would invalidate the thesis
- **Catalysts**: Upcoming events that could confirm or disprove the thesis (earnings, product launches, regulatory decisions)
- **Target price / valuation**: What the stock is worth if the thesis plays out
- **Stop-loss trigger**: The condition that would make you exit the position

If updating an existing thesis, load it first, then ask the user for the new data point or development.
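
A minimal sketch of the new-thesis fields as a record, with a check that reports what still needs to be collected from the user. The `Thesis` class, its field names, the `gaps` helper, and all ACME values are hypothetical; only the Long/Short choice and the 3-5 counts come from the list above.

```python
from dataclasses import dataclass


@dataclass
class Thesis:
    """Hypothetical thesis record; field names are illustrative assumptions."""
    company: str
    ticker: str
    position: str  # "Long" or "Short"
    statement: str
    pillars: list[str]
    risks: list[str]
    catalysts: list[str]
    target_price: float
    stop_loss: str

    def gaps(self) -> list[str]:
        """Return a message for each field that is incomplete."""
        problems = []
        if self.position not in ("Long", "Short"):
            problems.append("position must be Long or Short")
        for name in ("pillars", "risks"):
            count = len(getattr(self, name))
            if not 3 <= count <= 5:
                problems.append(f"{name}: expected 3-5, got {count}")
        if not self.catalysts:
            problems.append("no catalysts listed")
        if not self.stop_loss.strip():
            problems.append("no stop-loss trigger")
        return problems


# Placeholder values, not real market data. Only two risks are listed.
draft = Thesis(
    company="ACME",
    ticker="ACME",
    position="Long",
    statement="Margin expansion from pricing power + operating leverage",
    pillars=["Revenue growth >20%", "Margin expansion", "New product launch"],
    risks=["Pricing pressure", "Launch slips"],
    catalysts=["Next earnings report"],
    target_price=100.0,
    stop_loss="Two straight quarters of margin contraction",
)
print(draft.gaps())  # ['risks: expected 3-5, got 2']
```

Returning a list of gaps instead of raising an error lets a half-finished draft be kept while the missing items are requested.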

### Step 2: Update Log

For each new data point or development, record:

- **Date**: When this happened
- **Data point**: What changed (earnings beat, management departure, competitor move, etc.)
- **Thesis impact**: Does this strengthen, weaken, or neutralize a specific pillar?
- **Action**: No change / Increase position / Trim / Exit
- **Updated conviction**: High / Medium / Low
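
The log fields above can be sketched as an append-only list with fixed vocabularies, so entries stay comparable over time. The helpers `log_update` and `impact_counts` and the sample entries are hypothetical; the impact, action and conviction values come from the list above.

```python
from collections import Counter
from datetime import date

IMPACTS = {"strengthen", "weaken", "neutralize"}
ACTIONS = {"No change", "Increase position", "Trim", "Exit"}
CONVICTIONS = {"High", "Medium", "Low"}


def log_update(log, when, data_point, pillar, impact, action, conviction):
    """Hypothetical helper: validate one entry and append it to the log."""
    checks = ((impact, IMPACTS), (action, ACTIONS), (conviction, CONVICTIONS))
    for value, allowed in checks:
        if value not in allowed:
            raise ValueError(f"{value!r} is not one of {sorted(allowed)}")
    log.append({
        "date": when.isoformat(),
        "data_point": data_point,
        "pillar": pillar,
        "impact": impact,
        "action": action,
        "conviction": conviction,
    })


def impact_counts(log, pillar):
    """Hypothetical helper: count entries per impact label for one pillar."""
    return Counter(entry["impact"] for entry in log if entry["pillar"] == pillar)


# Placeholder entries, not real events.
log = []
log_update(log, date(2025, 1, 30), "Earnings beat", "Revenue growth",
           "strengthen", "No change", "High")
log_update(log, date(2025, 2, 12), "Competitor price cut", "Margin expansion",
           "weaken", "Trim", "Medium")
print(impact_counts(log, "Margin expansion")["weaken"])  # 1
```

Counting "weaken" entries per pillar keeps disconfirming evidence as visible as confirming evidence.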

### Step 3: Thesis Scorecard

Maintain a running scorecard:

| Pillar | Original Expectation | Current Status | Trend |
|--------|---------------------|----------------|-------|
| Revenue growth >20% | On track | Q3 was 22% | Stable |
| Margin expansion | Behind | Margins flat YoY | Concerning |
| New product launch | Pending | Delayed to Q2 | Watch |
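
One way to assign the On track / Behind / Pending labels consistently is to compare the latest reading against the pillar's threshold. This is a sketch under an assumed rule (strictly above the threshold is On track, no reading yet is Pending); the `pillar_status` helper and the numeric encoding of the rows are hypothetical.

```python
def pillar_status(threshold, actual):
    """Hypothetical rule: label a pillar from its latest reading."""
    if actual is None:
        return "Pending"  # nothing measurable has happened yet
    return "On track" if actual > threshold else "Behind"


# (threshold, latest reading); the encoding is an assumption based on the rows above.
pillars = {
    "Revenue growth >20%": (0.20, 0.22),  # Q3 was 22%
    "Margin expansion": (0.0, 0.0),       # margins flat YoY, so no expansion
    "New product launch": (None, None),   # delayed, so no reading yet
}
statuses = {name: pillar_status(*values) for name, values in pillars.items()}
for name, status in statuses.items():
    print(f"{name}: {status}")
```

The rule assumes higher is better; a pillar such as falling churn would need the comparison reversed. The trend column remains a judgment call.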

### Step 4: Catalyst Calendar

Track upcoming catalysts:

| Date | Event | Expected Impact | Notes |
|------|-------|-----------------|-------|
| | | | |
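
A minimal sketch of filling this table: drop past events, keep those inside a look-ahead window, and sort by date. The `upcoming` and `to_rows` helpers, the 90-day default window, and the sample events are assumptions.

```python
from datetime import date, timedelta


def upcoming(catalysts, today, days=90):
    """Hypothetical helper: catalysts from today through an assumed window, soonest first."""
    end = today + timedelta(days=days)
    in_window = (c for c in catalysts if today <= c["date"] <= end)
    return sorted(in_window, key=lambda c: c["date"])


def to_rows(catalysts):
    """Hypothetical helper: one markdown table row per catalyst."""
    return [
        f"| {c['date'].isoformat()} | {c['event']} | {c['impact']} | {c['notes']} |"
        for c in catalysts
    ]


# Placeholder events, not a real calendar.
calendar = [
    {"date": date(2025, 2, 20), "event": "Earnings", "impact": "High", "notes": "Watch margins"},
    {"date": date(2025, 1, 30), "event": "Regulatory decision", "impact": "Medium", "notes": ""},
    {"date": date(2025, 6, 1), "event": "Product launch", "impact": "High", "notes": ""},
    {"date": date(2025, 1, 5), "event": "Investor day", "impact": "Low", "notes": ""},
]
rows = to_rows(upcoming(calendar, today=date(2025, 1, 15)))
print("\n".join(rows))
```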

### Step 5: Output

Produce a thesis summary suitable for:
- Morning meeting discussion
- Portfolio review
- Risk committee presentation

Format: Concise markdown or Word doc with the scorecard, recent updates, and current conviction level.
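
For the markdown option, a sketch that assembles the three required parts. The `render_summary` helper, the section layout, the three-update limit, and the sample inputs are assumptions, as is taking current conviction from the newest update.

```python
def render_summary(ticker, scorecard, updates, limit=3):
    """Hypothetical helper: build a markdown thesis summary."""
    # ISO 8601 date strings sort chronologically as plain text.
    recent = sorted(updates, key=lambda u: u["date"], reverse=True)[:limit]
    # Assumption: the newest update carries the current conviction.
    conviction = recent[0]["conviction"] if recent else "Not set"

    lines = [f"# {ticker} Thesis Summary", "", f"**Conviction**: {conviction}", ""]
    lines += ["## Scorecard", "", "| Pillar | Status | Trend |", "|---|---|---|"]
    lines += [f"| {pillar} | {status} | {trend} |" for pillar, status, trend in scorecard]
    lines += ["", "## Recent Updates", ""]
    lines += [f"- {u['date']}: {u['data_point']} ({u['action']})" for u in recent]
    return "\n".join(lines)


# Placeholder inputs, not real data.
summary = render_summary(
    "ACME",
    scorecard=[("Margin expansion", "Behind", "Concerning")],
    updates=[
        {"date": "2025-01-30", "data_point": "Earnings beat",
         "action": "No change", "conviction": "High"},
        {"date": "2025-02-12", "data_point": "Competitor price cut",
         "action": "Trim", "conviction": "Medium"},
    ],
)
print(summary)
```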

## Important Notes

- A thesis should be falsifiable: if nothing could disprove it, it's not a thesis
- Track disconfirming evidence as rigorously as confirming evidence
- Review theses at least quarterly, even when nothing dramatic has happened
- If the user manages multiple positions, offer to do a full portfolio thesis review
- Store thesis data in a structured format so it can be referenced across sessions
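
The storage and quarterly-review notes can be sketched together, assuming one JSON file per ticker and treating a quarter as 90 days. The file layout, the `last_reviewed` key, and the helper names are hypothetical; any structured format that persists across sessions would serve.

```python
import json
import tempfile
from datetime import date
from pathlib import Path


def save_thesis(folder, thesis):
    """Hypothetical layout: write the thesis to <ticker>.json in folder."""
    path = Path(folder) / f"{thesis['ticker']}.json"
    path.write_text(json.dumps(thesis, indent=2), encoding="utf-8")


def load_all(folder):
    """Read every stored thesis, e.g. for a full portfolio review."""
    paths = sorted(Path(folder).glob("*.json"))
    return [json.loads(p.read_text(encoding="utf-8")) for p in paths]


def review_due(thesis, today, max_days=90):
    """True if the last review is at least max_days old (90 is an assumption)."""
    last = date.fromisoformat(thesis["last_reviewed"])
    return (today - last).days >= max_days


# Placeholder records in a temporary folder, removed when the block exits.
with tempfile.TemporaryDirectory() as folder:
    save_thesis(folder, {"ticker": "ACME", "last_reviewed": "2025-01-10"})
    save_thesis(folder, {"ticker": "XYZ", "last_reviewed": "2025-03-20"})
    theses = load_all(folder)

overdue = [t["ticker"] for t in theses if review_due(t, date(2025, 4, 15))]
print(overdue)  # ['ACME']
```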
