---
description: Fill out a 3-statement financial model template
argument-hint: "[path to template file]"
---

Load the `3-statement-model` skill and populate a 3-statement financial model (Income Statement, Balance Sheet, Cash Flow Statement).

If a file path is provided, use that file as the template. Otherwise, ask the user for their model template.
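
A minimal sketch of this template-selection rule. The `resolve_template` function, its `ask_user` callback, and the prompt wording are hypothetical names for illustration, not part of the `3-statement-model` skill.

```python
from typing import Callable, Optional


def resolve_template(path_arg: Optional[str], ask_user: Callable[[str], str]) -> str:
    """Hypothetical helper: decide which template file to populate."""
    # If a file path is provided, use it as the template.
    if path_arg is not None:
        return path_arg
    # No path, so ask the user (prompt wording is illustrative).
    return ask_user("Which model template should be filled out? ").strip()
```

For example, `resolve_template("template.xlsx", input)` (a hypothetical file name) returns the path without prompting, while `resolve_template(None, input)` asks the user first.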
