---
description: Create a competitive landscape analysis
argument-hint: "[company or industry]"
---

Load the `competitive-analysis` skill and build a competitive landscape analysis for the specified company or industry.

If a company or industry is provided as an argument, use it. Otherwise, ask the user which company or industry they want to analyze.
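
The argument handling above can be sketched as a small fallback rule. This is a minimal illustration, not how the command is actually executed: `resolve_target`, the `ask_user` callback, and the prompt wording are hypothetical.

```python
from typing import Callable


# Hypothetical helper: picks the company or industry to analyze.
def resolve_target(argument: str, ask_user: Callable[[str], str]) -> str:
    # If a company or industry is provided as an argument, use it.
    if argument:
        return argument
    # No argument was given, so ask the user (ask_user is a hypothetical callback).
    return ask_user("Which company or industry do you want to analyze?").strip()


# Argument provided: it is used directly and the callback is never called.
from_argument = resolve_target("cloud storage", lambda question: "unused")

# Argument missing: the stubbed user reply is used instead.
from_user = resolve_target("", lambda question: "payment processors")
```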
