---
description: Build a comparable company analysis with trading multiples
argument-hint: "[company name or ticker]"
---

# Comparable Company Analysis Command

Build an institutional-grade comparable company analysis with operating metrics, valuation multiples, and statistical benchmarking.

## Workflow

### Step 1: Gather Company Information

If a company name or ticker is provided, use it. Otherwise ask:
- "What company would you like to analyze?"

### Step 2: Load Comps Analysis Skill

Use `skill: "comps-analysis"` to build the analysis:

1. **Clarify the analysis purpose**:
   - "What's the key question?" (valuation, efficiency, growth comparison)
   - "Who is the audience?" (IC, board, quick reference)
   - "Do you have a preferred format or template?"

2. **Identify peer group** (4-6 comparable companies):
   - Similar business model
   - Similar scale/market cap range
   - Same industry/sector
   - Comparable geographic exposure

3. **Gather data** (prioritize MCP sources if available):
   - Operating metrics: Revenue, Revenue Growth, Gross Margin, EBITDA, EBITDA Margin
   - Valuation: Market Cap, Enterprise Value, EV/Revenue, EV/EBITDA, P/E
   - Industry-specific metrics, such as Rule of 40 for SaaS (see Industry-Specific Metrics)

4. **Build the analysis**:
   - Operating Statistics section with company data plus summary statistics (Max, 75th percentile, Median, 25th percentile, Min)
   - Valuation Multiples section with the same statistical summary
   - Notes & Methodology documentation
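
The data-gathering and build steps can be sketched as follows. This is a minimal illustration, not the skill's implementation: `Company`, `ratio`, `metrics`, `summary_stats`, and all figures are hypothetical. It assumes a simplified Enterprise Value (market cap plus net debt, ignoring preferred equity and minority interest), treats multiples with a non-positive denominator as not meaningful, and uses inclusive quartiles.

```python
from dataclasses import dataclass
from statistics import quantiles
from typing import Optional


@dataclass
class Company:
    """Hypothetical input record; LTM figures in USD millions."""
    name: str
    revenue: float
    prior_revenue: float
    gross_profit: float
    ebitda: float
    net_income: float
    market_cap: float
    net_debt: float  # negative when the company holds net cash


def ratio(numerator: float, denominator: float) -> Optional[float]:
    # Assumption: a non-positive denominator makes the multiple not meaningful.
    return numerator / denominator if denominator > 0 else None


def metrics(c: Company) -> dict:
    # Assumption: EV = market cap + net debt (simplified bridge).
    ev = c.market_cap + c.net_debt
    return {
        "growth": c.revenue / c.prior_revenue - 1,
        "gross_margin": c.gross_profit / c.revenue,
        "ebitda_margin": c.ebitda / c.revenue,
        "ev": ev,
        "ev_revenue": ratio(ev, c.revenue),
        "ev_ebitda": ratio(ev, c.ebitda),
        "pe": ratio(c.market_cap, c.net_income),
    }


def summary_stats(values: list) -> dict:
    # Drop not-meaningful entries; at least two values must remain.
    clean = [v for v in values if v is not None]
    q1, mid, q3 = quantiles(clean, n=4, method="inclusive")
    return {"max": max(clean), "p75": q3, "median": mid, "p25": q1, "min": min(clean)}


# Placeholder peers for illustration only, not real companies.
peers = [
    Company("Peer A", 1000, 800, 700, 250, 150, 4500, 500),
    Company("Peer B", 2000, 1600, 1200, 400, 210, 4200, -200),
    Company("Peer C", 1500, 1400, 900, 300, 160, 4000, 500),
    Company("Peer D", 800, 750, 500, 200, -20, 2000, 400),
]
rows = [metrics(p) for p in peers]
ev_ebitda_stats = summary_stats([r["ev_ebitda"] for r in rows])
print(ev_ebitda_stats)
```

Excluding not-meaningful multiples (such as the P/E of a loss-making peer) keeps a negative value from distorting the minimum and quartiles.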

### Step 3: Create Excel Output

Generate an Excel file with:
- Header block (analysis title, companies, date, units)
- Operating Statistics & Financial Metrics section
- Valuation Multiples section
- Statistical summary for each metric
- Notes section documenting sources and methodology
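
One possible way to lay out the header block and operating section is sketched below as a library-neutral map from cell address to content. `Cell`, `operating_section`, the row and column positions, the helper input columns (H and I), the hex colors, and the sample figures are all assumptions for illustration.

```python
from typing import NamedTuple, Optional, Union

# Assumed hex colors for the blue-input, black-formula convention.
BLUE, BLACK = "0000FF", "000000"


class Cell(NamedTuple):
    """Hypothetical cell description: content, font color, optional comment."""
    value: Union[str, float]
    color: str = BLACK
    comment: Optional[str] = None


def operating_section(sector: str, as_of: str, companies: list) -> dict:
    # Header block: title, company list, date and units, section label.
    cells = {
        "A1": Cell(f"{sector} - COMPARABLE COMPANY ANALYSIS"),
        "A2": Cell(" • ".join(c["name"] for c in companies)),
        "A3": Cell(f"As of {as_of} | All figures in USD Millions"),
        "A4": Cell("OPERATING STATISTICS & FINANCIAL METRICS"),
    }
    headers = {
        "A": "Company", "B": "Revenue (LTM)", "C": "Growth (YoY)",
        "D": "Gross Margin", "E": "EBITDA (LTM)", "F": "EBITDA Margin",
        "H": "Prior Revenue", "I": "Gross Profit",  # assumed helper columns
    }
    for col, label in headers.items():
        cells[f"{col}5"] = Cell(label)

    inputs = {"B": "revenue", "E": "ebitda", "H": "prior_revenue", "I": "gross_profit"}
    for row, c in enumerate(companies, start=6):
        cells[f"A{row}"] = Cell(c["name"])
        # Hardcoded inputs are blue and carry a source comment.
        for col, key in inputs.items():
            cells[f"{col}{row}"] = Cell(c[key], BLUE, f"Source: {c['source']}")
        # Derived metrics are black formulas that reference the input cells.
        cells[f"C{row}"] = Cell(f"=B{row}/H{row}-1")
        cells[f"D{row}"] = Cell(f"=I{row}/B{row}")
        cells[f"F{row}"] = Cell(f"=E{row}/B{row}")
    return cells


# Placeholder inputs for illustration only.
sheet = operating_section("[SECTOR]", "[Date]", [
    {"name": "Peer A", "revenue": 1000, "prior_revenue": 800,
     "gross_profit": 700, "ebitda": 250, "source": "[filing]"},
])
print(sheet["C6"].value)  # =B6/H6-1
```

Each entry can then be written with any .xlsx library that supports formulas, font colors, and cell comments.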

### Step 4: Deliver Output

Provide:
1. **Excel file** (.xlsx) - the comps analysis
2. **Summary** highlighting:
   - Peer group selection rationale
   - Key insights (which companies trade at a premium or discount to peers)
   - Median multiples for reference
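
The premium or discount insight can be computed in a few lines. This sketch assumes the peer median is the benchmark; `premium_discount` and the sample multiples are hypothetical.

```python
from statistics import median


def premium_discount(multiples: dict) -> tuple:
    """Return the peer median and each company's relative gap to it."""
    # Skip companies whose multiple is not meaningful (None).
    valid = {name: m for name, m in multiples.items() if m is not None}
    mid = median(valid.values())  # assumption: median is the benchmark
    return mid, {name: m / mid - 1 for name, m in valid.items()}


# Placeholder EV/EBITDA multiples for illustration only.
ev_ebitda = {"Peer A": 8.0, "Peer B": 10.0, "Peer C": 12.5, "Peer D": 15.0, "Peer E": 9.0}
peer_median, gaps = premium_discount(ev_ebitda)

print(f"Median EV/EBITDA: {peer_median:.1f}x")
# List companies from largest premium to largest discount.
for name, gap in sorted(gaps.items(), key=lambda item: item[1], reverse=True):
    print(f"{name}: {gap:+.0%} vs. median")
```

With only 4-6 peers, the median is less sensitive to a single outlier than the mean.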

## Output Format Reference

```
┌─────────────────────────────────────────────────────────────────┐
│ [SECTOR] - COMPARABLE COMPANY ANALYSIS                          │
│ [Company 1] • [Company 2] • [Company 3] • [Company 4]           │
│ As of [Date] | All figures in USD Millions                      │
├─────────────────────────────────────────────────────────────────┤
│ OPERATING STATISTICS & FINANCIAL METRICS                        │
├──────────┬─────────┬─────────┬──────────┬─────────┬─────────────┤
│ Company  │ Revenue │ Growth  │ Gross    │ EBITDA  │ EBITDA      │
│          │ (LTM)   │ (YoY)   │ Margin   │ (LTM)   │ Margin      │
├──────────┼─────────┼─────────┼──────────┼─────────┼─────────────┤
│ [Data rows for each company]                                    │
│                                                                 │
│ Maximum  │ =MAX    │ =MAX    │ =MAX     │ =MAX    │ =MAX        │
│ 75th %   │ =QUART  │ =QUART  │ =QUART   │ =QUART  │ =QUART      │
│ Median   │ =MEDIAN │ =MEDIAN │ =MEDIAN  │ =MEDIAN │ =MEDIAN     │
│ 25th %   │ =QUART  │ =QUART  │ =QUART   │ =QUART  │ =QUART      │
│ Minimum  │ =MIN    │ =MIN    │ =MIN     │ =MIN    │ =MIN        │
├─────────────────────────────────────────────────────────────────┤
│ VALUATION MULTIPLES                                             │
├──────────┬──────────┬──────────┬──────────┬───────────┬─────────┤
│ Company  │ Mkt Cap  │ EV       │ EV/Rev   │ EV/EBITDA │ P/E     │
├──────────┼──────────┼──────────┼──────────┼───────────┼─────────┤
│ [Data rows + statistics]                                        │
└─────────────────────────────────────────────────────────────────┘
```
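
The formulas in the layout are abbreviated. A minimal sketch of the full strings follows, assuming `=QUART` stands for Excel's `QUARTILE` function; `stat_formulas` and the row range are hypothetical.

```python
def stat_formulas(column: str, first_row: int, last_row: int) -> dict:
    """Build the five summary-statistic formulas for one column of data rows."""
    rng = f"{column}{first_row}:{column}{last_row}"
    return {
        "Maximum": f"=MAX({rng})",
        # Assumption: =QUART means QUARTILE; quart 3 is the 75th percentile.
        "75th %": f"=QUARTILE({rng},3)",
        "Median": f"=MEDIAN({rng})",
        # Quart 1 is the 25th percentile.
        "25th %": f"=QUARTILE({rng},1)",
        "Minimum": f"=MIN({rng})",
    }


# Hypothetical layout: five companies in rows 6-10, metrics in columns B-F.
formulas = {col: stat_formulas(col, 6, 10) for col in "BCDEF"}
print(formulas["B"]["75th %"])  # =QUARTILE(B6:B10,3)
```

The same helper can serve the Valuation Multiples section by passing that section's row range.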

## Industry-Specific Metrics

| Industry | Additional Metrics |
|----------|-------------------|
| Software/SaaS | ARR, Net Dollar Retention, Rule of 40 |
| Retail | Same-Store Sales, Inventory Turns |
| Financials | ROE, ROA, Efficiency Ratio |
| Manufacturing | Asset Turnover, CapEx/Revenue |
| Healthcare | R&D/Revenue, Pipeline Value |
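
Several of these metrics have more than one definition in practice. The sketch below uses common versions as assumptions (EBITDA margin in Rule of 40, average balances for turnover and return ratios); the function names and sample figures are hypothetical.

```python
def rule_of_40(revenue_growth: float, margin: float) -> float:
    # Assumption: margin is EBITDA margin; FCF margin is a common alternative.
    return (revenue_growth + margin) * 100  # in percentage points


def net_dollar_retention(start_arr: float, expansion: float,
                         contraction: float, churn: float) -> float:
    # Covers the starting customer cohort only; new-customer ARR is excluded.
    return (start_arr + expansion - contraction - churn) / start_arr


def over_average(flow: float, opening: float, closing: float) -> float:
    # Assumption: divide by the average of opening and closing balances.
    return flow / ((opening + closing) / 2)


def efficiency_ratio(noninterest_expense: float, revenue: float) -> float:
    # Revenue here is net interest income plus noninterest income.
    return noninterest_expense / revenue


# Placeholder figures in USD millions, for illustration only.
r40 = rule_of_40(0.25, 0.20)
ndr = net_dollar_retention(100, 25, 5, 8)
inventory_turns = over_average(600, 90, 110)    # COGS / average inventory
roe = over_average(120, 950, 1050)              # net income / average equity
asset_turnover = over_average(1500, 900, 1100)  # revenue / average assets
efficiency = efficiency_ratio(550, 1000)
```

Whichever definitions are chosen, apply them uniformly across peers and record them in the Notes section.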

## Quality Checklist

Before delivery:
- [ ] 4-6 truly comparable companies
- [ ] Consistent time periods (all LTM or all FY)
- [ ] All formulas reference cells (no hardcoded values inside formulas)
- [ ] Every hardcoded input has a cell comment citing its source
- [ ] Statistics include Max, 75th, Median, 25th, Min
- [ ] Notes section documents sources and methodology
- [ ] Font colors follow the convention: blue = hardcoded inputs, black = formulas
- [ ] Sanity checks pass (margins logical, multiples reasonable)
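
Some of these checks can be automated. A minimal sketch covering peer count, period consistency, and sanity checks follows; `quality_flags`, the field names, the 50x ceiling, and the sample rows are assumptions, and a flag is a prompt for review rather than proof of an error.

```python
def quality_flags(peers: list, max_multiple: float = 50.0) -> list:
    """Return human-readable warnings; an empty list means no flags."""
    flags = []
    if not 4 <= len(peers) <= 6:
        flags.append(f"Expected 4-6 peers, found {len(peers)}")

    periods = sorted({p["period"] for p in peers})
    if len(periods) > 1:
        flags.append(f"Mixed periods: {', '.join(periods)}")

    for p in peers:
        if p["gross_margin"] > 1:
            flags.append(f"{p['name']}: gross margin exceeds 100%")
        # Usually an input error, though possible when COGS includes heavy D&A.
        if p["ebitda_margin"] > p["gross_margin"]:
            flags.append(f"{p['name']}: EBITDA margin exceeds gross margin")
        m = p["ev_ebitda"]
        # Assumption: max_multiple is an arbitrary ceiling to tune per sector.
        if m is not None and not 0 < m <= max_multiple:
            flags.append(f"{p['name']}: EV/EBITDA of {m:.1f}x needs review")
    return flags


# Placeholder rows for illustration only.
sample = [
    {"name": "Peer A", "period": "LTM", "gross_margin": 0.70, "ebitda_margin": 0.25, "ev_ebitda": 20.0},
    {"name": "Peer B", "period": "LTM", "gross_margin": 0.60, "ebitda_margin": 0.20, "ev_ebitda": 10.0},
    {"name": "Peer C", "period": "FY", "gross_margin": 0.60, "ebitda_margin": 0.20, "ev_ebitda": 15.0},
    {"name": "Peer D", "period": "LTM", "gross_margin": 0.62, "ebitda_margin": 0.05, "ev_ebitda": 80.0},
]
flags = quality_flags(sample)
for flag in flags:
    print(flag)
```

Whether peers are truly comparable remains a judgment call that no threshold captures.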
