---
description: Build a DCF valuation model with comps-informed terminal multiples
argument-hint: "[company name or ticker]"
---

# DCF Valuation Command

Build an institutional-quality DCF model that uses comparable company analysis to inform valuation ranges.

## Workflow

### Step 1: Gather Company Information

If a company name or ticker is provided, use it. Otherwise, ask:
- "What company would you like to value?"

### Step 2: Run Comparable Company Analysis

**First, load the comps-analysis skill** to build trading comps:

Use `skill: "comps-analysis"` to:
1. Identify 4-6 comparable public companies
2. Pull operating metrics (revenue, EBITDA, margins, growth)
3. Pull valuation multiples (EV/Revenue, EV/EBITDA, P/E)
4. Calculate statistical summary (median, 25th/75th percentiles)
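
The summary statistics in step 4 can be sketched as below. This is a minimal illustration, not the skill's own code: `summarize_multiple` and the peer values are hypothetical, and dropping non-positive multiples is an assumption.

```python
from statistics import median, quantiles


def summarize_multiple(values: list[float]) -> dict[str, float]:
    """Hypothetical helper: 25th percentile, median, and 75th percentile."""
    # Assumption: non-positive multiples (e.g. from negative EBITDA) are excluded.
    usable = [v for v in values if v > 0]
    if len(usable) < 2:
        raise ValueError("need at least two positive multiples")
    # The "inclusive" method interpolates like Excel's QUARTILE.INC.
    p25, _, p75 = quantiles(usable, n=4, method="inclusive")
    return {"p25": p25, "median": median(usable), "p75": p75}


# Hypothetical EV/EBITDA multiples for five peers.
peer_ev_ebitda = [10.0, 11.0, 12.0, 14.0, 16.0]
print(summarize_multiple(peer_ev_ebitda))
# {'p25': 11.0, 'median': 12.0, 'p75': 14.0}
```

With only 4-6 peers, the median and quartiles are less sensitive to a single outlier than the mean.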

**Key outputs to capture from comps:**
- Median EV/EBITDA multiple → informs terminal value exit multiple
- Median EV/Revenue multiple → sanity check on DCF output
- Peer growth rates → benchmark for revenue projections
- Peer margins → benchmark for margin assumptions

### Step 3: Build DCF Model

**Load the dcf-model skill** to construct the valuation:

Use `skill: "dcf-model"` to:
1. Gather historical financials and market data
2. Build revenue projections (Bear/Base/Bull cases)
3. Model operating expenses and unlevered free cash flow (FCF)
4. Calculate WACC, using CAPM for the cost of equity
5. Discount cash flows and calculate terminal value
6. Bridge to equity value and implied share price
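
Steps 3-6 can be sketched as the chain below, assuming end-of-year discounting, a perpetuity-growth terminal value, and a bridge that subtracts net debt only. All function names and inputs are hypothetical; the skill may use different conventions.

```python
def unlevered_fcf(ebit, tax_rate, d_and_a, capex, increase_in_nwc):
    """Hypothetical helper: after-tax EBIT plus D&A, less reinvestment."""
    return ebit * (1 - tax_rate) + d_and_a - capex - increase_in_nwc


def wacc(risk_free, beta, equity_premium, cost_of_debt, tax_rate, equity, debt):
    """Hypothetical helper: weight CAPM cost of equity and after-tax cost of debt."""
    cost_of_equity = risk_free + beta * equity_premium  # CAPM
    total = equity + debt
    return (equity / total) * cost_of_equity + (debt / total) * cost_of_debt * (1 - tax_rate)


def enterprise_value(fcfs, rate, terminal_growth):
    """Hypothetical helper: PV of projected FCF plus PV of terminal value."""
    if rate <= terminal_growth:
        raise ValueError("discount rate must exceed terminal growth")
    # Assumption: each cash flow arrives at the end of its year.
    pv_fcf = sum(f / (1 + rate) ** t for t, f in enumerate(fcfs, start=1))
    # Assumption: perpetuity-growth terminal value at the end of the last year.
    terminal_value = fcfs[-1] * (1 + terminal_growth) / (rate - terminal_growth)
    return pv_fcf + terminal_value / (1 + rate) ** len(fcfs)


def implied_share_price(ev, net_debt, diluted_shares):
    """Hypothetical helper. Assumption: no preferred stock or minority interest."""
    return (ev - net_debt) / diluted_shares


# Hypothetical base-case inputs.
rate = wacc(0.04, 1.2, 0.05, 0.06, 0.25, equity=800, debt=200)
fcfs = [unlevered_fcf(ebit, 0.25, 30, 50, 10) for ebit in (200, 215, 230, 245, 260)]
ev = enterprise_value(fcfs, rate, terminal_growth=0.025)
print(f"WACC {rate:.1%}, EV {ev:,.0f}, price {implied_share_price(ev, 150, 100):.2f}")
```

Bear and Bull cases would reuse the same functions with different projection inputs.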

**Use comps to inform DCF assumptions:**

| Comps Output | DCF Input |
|--------------|-----------|
| Peer median EV/EBITDA | Terminal exit multiple range |
| Peer 25th-75th EV/EBITDA | Sensitivity analysis range |
| Peer median growth rate | Benchmark for revenue assumptions |
| Peer median EBITDA margin | Target margin in terminal year |
| Peer median P/E | Cross-check on the DCF-implied P/E |
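
One way the margin and multiple rows of this table might feed the model is sketched below. The straight-line margin fade, the helper names, and every number are assumptions for illustration.

```python
def fade_margin(start, target, years):
    """Hypothetical helper. Assumption: margin moves linearly to the target."""
    step = (target - start) / years
    return [start + step * t for t in range(1, years + 1)]


def pv_exit_terminal_value(terminal_ebitda, multiple, rate, years):
    """Hypothetical helper: exit-multiple terminal value, discounted to today."""
    return terminal_ebitda * multiple / (1 + rate) ** years


# Hypothetical comps outputs and model inputs.
peer_multiples = {"p25": 11.0, "median": 12.0, "p75": 14.0}
peer_median_margin = 0.25
years, rate, terminal_revenue = 5, 0.10, 1000.0

# The terminal-year margin lands on the peer median.
margins = fade_margin(0.20, peer_median_margin, years)
terminal_ebitda = terminal_revenue * margins[-1]

# The median gives the base case; the quartiles bound the sensitivity range.
pv_tv = {
    label: pv_exit_terminal_value(terminal_ebitda, multiple, rate, years)
    for label, multiple in peer_multiples.items()
}
for label, value in pv_tv.items():
    print(f"{label}: {value:,.0f}")
```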

### Step 4: Cross-Check Valuation

After the DCF is complete, validate:
1. **Implied EV/EBITDA** from DCF vs peer median
   - For example, if the DCF implies 25x but peers trade at 12x, identify which assumptions drive the gap
2. **Implied P/E** from DCF vs peer median
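3. **Terminal value as % of EV**, using the present value of the terminal value (expect 50-70%; investigate results outside that range)
4. **Implied growth** embedded in the valuation (e.g., the perpetual growth rate implied by the terminal value) vs peer growth rates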
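
These four checks can be sketched as below. The sketch assumes that implied growth means the rate `g` that makes `TV = FCF * (1 + g) / (WACC - g)` hold; the function name, the inputs, and the 25% deviation threshold are hypothetical.

```python
def cross_check(ev, equity_value, ebitda, net_income, terminal_value,
                final_fcf, wacc, years, peer_ev_ebitda, peer_pe, tolerance=0.25):
    """Hypothetical helper: return DCF-implied metrics and a list of warnings."""
    metrics = {
        "ev_ebitda": ev / ebitda,
        "pe": equity_value / net_income,
        # Share of EV contributed by the discounted terminal value.
        "tv_share": terminal_value / (1 + wacc) ** years / ev,
        # Assumption: the perpetuity-growth formula, solved for g.
        "implied_growth": (terminal_value * wacc - final_fcf) / (terminal_value + final_fcf),
    }
    flags = []
    # Assumption: flag multiples more than `tolerance` away from the peer median.
    if abs(metrics["ev_ebitda"] / peer_ev_ebitda - 1) > tolerance:
        flags.append("EV/EBITDA far from peer median")
    if abs(metrics["pe"] / peer_pe - 1) > tolerance:
        flags.append("P/E far from peer median")
    if not 0.50 <= metrics["tv_share"] <= 0.70:
        flags.append("terminal value outside 50-70% of EV")
    return metrics, flags


# Hypothetical DCF outputs and peer medians.
metrics, flags = cross_check(
    ev=1320, equity_value=1120, ebitda=100, net_income=50,
    terminal_value=1940, final_fcf=120, wacc=0.09, years=10,
    peer_ev_ebitda=12.5, peer_pe=20.1,
)
print(metrics, flags)
```

The comparison is only meaningful when EBITDA and net income are on the same basis (trailing or forward) as the peer multiples.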

### Step 5: Deliver Output

Provide:
1. **Comps analysis spreadsheet** (.xlsx) with peer trading multiples
2. **DCF model** (.xlsx) with:
   - Bear/Base/Bull scenarios
   - Sensitivity tables (WACC vs Terminal Growth, etc.)
   - Valuation summary with implied upside/downside
3. **Summary** explaining:
   - Key valuation drivers
   - How comps informed the analysis
   - Risks and sensitivities to watch
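
A minimal sketch of the calculation behind a WACC vs terminal growth sensitivity table, assuming end-of-year discounting and a perpetuity-growth terminal value. The helper names and all inputs are hypothetical.

```python
def share_price(fcfs, wacc, growth, net_debt, shares):
    """Hypothetical helper: implied price for one (WACC, growth) pair."""
    # Assumption: end-of-year cash flows and a perpetuity-growth terminal value.
    pv_fcf = sum(f / (1 + wacc) ** t for t, f in enumerate(fcfs, start=1))
    terminal_value = fcfs[-1] * (1 + growth) / (wacc - growth)
    ev = pv_fcf + terminal_value / (1 + wacc) ** len(fcfs)
    return (ev - net_debt) / shares


def sensitivity_grid(fcfs, waccs, growths, net_debt, shares):
    """Hypothetical helper: one row per WACC, one column per growth rate."""
    if min(waccs) <= max(growths):
        raise ValueError("every WACC must exceed every growth rate")
    return [[share_price(fcfs, w, g, net_debt, shares) for g in growths] for w in waccs]


# Hypothetical inputs.
waccs, growths = [0.07, 0.08, 0.09], [0.02, 0.025, 0.03]
grid = sensitivity_grid([100, 103, 106.09], waccs, growths, net_debt=200, shares=90)

print("WACC\\g " + "".join(f"{g:>8.1%}" for g in growths))
for w, row in zip(waccs, grid):
    print(f"{w:>6.1%} " + "".join(f"{price:>8.2f}" for price in row))
```

Each cell recomputes the full valuation, so prices should fall down a column (higher WACC) and rise along a row (higher growth) when the projected cash flows are positive.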

## Example Output Summary

```
VALUATION SUMMARY: [Company] ([Ticker])

Comparable Companies Analysis:
- Peer Group: [List of 4-6 comps]
- Median EV/EBITDA: 12.5x (range: 10.2x - 15.8x)
- Median EV/Revenue: 3.2x (range: 2.1x - 4.5x)

DCF Valuation (Base Case):
- Implied Share Price: $XX.XX
- Current Price: $YY.YY
- Implied Upside: +XX%

Valuation Cross-Check:
- DCF Implied EV/EBITDA: 13.2x (vs peer median 12.5x)
- DCF Implied P/E: 22.4x (vs peer median 20.1x)
- Terminal Value: 62% of EV (within normal range)

Key Assumptions:
- Revenue CAGR: X% (vs peer median X%)
- Terminal EBITDA Margin: X% (vs peer median X%)
- WACC: X.X%
- Terminal Growth: X.X%
```
