---
description: Debug and audit a financial model for errors
argument-hint: "[path to .xlsx model file]"
---

Load the `audit-xls` skill with scope **model** and audit the specified financial model for broken formulas, balance sheet imbalances, hardcoded overrides, circular references, and logic errors. Include the full model-integrity checks: balance sheet balance, cash tie-out, roll-forwards, and bugs specific to the model type.
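
A minimal sketch of the arithmetic behind the balance, cash tie-out, and roll-forward checks, assuming the per-period values have already been read out of the workbook. The `check_integrity` function, the field names, the tolerance, the choice of PP&E as the roll-forward account, and the sample figures are all hypothetical; this is not the `audit-xls` skill's implementation.

```python
# Assumption: absolute tolerance, in model units, to absorb rounding noise.
TOLERANCE = 0.5


def check_integrity(periods, tol=TOLERANCE):
    """Hypothetical helper: return (period, check, difference) per failed check.

    `periods` is a chronological list of dicts; all keys are hypothetical.
    """
    findings = []
    prev = None
    for p in periods:
        diffs = {
            # Assets must equal liabilities plus equity.
            "bs_balance": p["assets"] - (p["liabilities"] + p["equity"]),
            # Ending cash on the cash flow statement must match balance sheet cash.
            "cash_tie_out": p["cf_ending_cash"] - p["bs_cash"],
            # Simplified PP&E roll-forward (assumes no disposals or impairments).
            "ppe_roll_forward": p["ppe_close"]
            - (p["ppe_open"] + p["capex"] - p["depreciation"]),
        }
        if prev is not None:
            # Each opening balance must equal the prior period's closing balance.
            diffs["ppe_continuity"] = p["ppe_open"] - prev["ppe_close"]
        findings.extend(
            (p["label"], name, diff) for name, diff in diffs.items() if abs(diff) > tol
        )
        prev = p
    return findings


# Illustrative figures only; FY2 equity is deliberately understated by 10.
sample = [
    {"label": "FY1", "assets": 1000, "liabilities": 600, "equity": 400,
     "bs_cash": 100, "cf_ending_cash": 100,
     "ppe_open": 500, "capex": 80, "depreciation": 50, "ppe_close": 530},
    {"label": "FY2", "assets": 1100, "liabilities": 650, "equity": 440,
     "bs_cash": 120, "cf_ending_cash": 120,
     "ppe_open": 530, "capex": 60, "depreciation": 55, "ppe_close": 535},
]

print(check_integrity(sample))  # [('FY2', 'bs_balance', 10)]
```

Reporting the signed difference rather than a pass/fail flag can help trace a break: a gap that matches a known line item often points to the missing or double-counted link.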

If a file path is provided, use it. Otherwise, ask the user which model to review.
