---
description: Build an LBO model for a PE acquisition
argument-hint: "[company name or deal details]"
---

Load the `lbo-model` skill and build a leveraged buyout model for the specified company or deal.

If a company name or deal details are provided as an argument, use them. Otherwise, ask the user for the target company and deal parameters.
