---
description: Create a reusable PPT template skill from a PowerPoint template file
argument-hint: "[path to .pptx or .potx file]"
allowed-tools: ["Read", "Write", "Bash", "Glob"]
---

# PPT Template Creator Command

Create a self-contained PPT template skill from a user-provided PowerPoint template.

## Instructions

1. **Ask for the template file** if no path was passed as an argument:
   - "Please provide the path to your PowerPoint template file (.pptx or .potx)"
   - The template should contain the slide layouts and branding the user wants to reuse

2. **Load the ppt-template-creator skill**:
   - Invoke the skill with `skill: "ppt-template-creator"` to load its full instructions
   - Follow the workflow it describes to analyze the template and generate the new skill

3. **Gather additional information**:
   - Company or template name (used to name the skill)
   - Primary use cases (pitch decks, board materials, client presentations, etc.)

4. **Execute the skill workflow**:
   - Analyze the template structure (layouts, placeholders, dimensions)
   - Generate the skill directory with `assets/` and `SKILL.md`
   - Create an example presentation to validate the generated skill
   - Package the skill

5. **Deliver the packaged skill** to the user
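
The analyze, generate, and package parts of step 4 can be sketched as follows. This is a minimal illustration, not the workflow defined by `ppt-template-creator`, which takes precedence. It reads the template directly as an Office Open XML zip archive, which works for both `.pptx` and `.potx`. The helper names `analyze_template` and `build_skill` are hypothetical, and the `SKILL.md` contents and the zip packaging format are assumptions. Creating the example presentation is not covered.

```python
import re
import shutil
import xml.etree.ElementTree as ET
import zipfile
from pathlib import Path

# Assumption: the template uses the common (transitional) PresentationML namespace.
NS = {"p": "http://schemas.openxmlformats.org/presentationml/2006/main"}
EMU_PER_INCH = 914400  # Office Open XML stores slide dimensions in EMUs
LAYOUT_PART = re.compile(r"ppt/slideLayouts/slideLayout(\d+)\.xml")


def analyze_template(path):
    """Hypothetical helper: return slide size and the placeholders of each layout."""
    with zipfile.ZipFile(path) as archive:
        presentation = ET.fromstring(archive.read("ppt/presentation.xml"))
        size = presentation.find("p:sldSz", NS)

        # Sort numerically so slideLayout10 comes after slideLayout2.
        parts = sorted(
            (int(match.group(1)), name)
            for name in archive.namelist()
            if (match := LAYOUT_PART.fullmatch(name))
        )

        layouts = []
        for _, part in parts:
            root = ET.fromstring(archive.read(part))
            layouts.append({
                "name": root.find("p:cSld", NS).get("name", ""),
                # Missing attributes fall back to the schema defaults: "obj" and 0.
                "placeholders": [
                    (ph.get("type", "obj"), int(ph.get("idx", "0")))
                    for ph in root.iterfind(".//p:ph", NS)
                ],
            })

    return {
        "width_in": int(size.get("cx")) / EMU_PER_INCH,
        "height_in": int(size.get("cy")) / EMU_PER_INCH,
        "layouts": layouts,
    }


def build_skill(template, name, out_dir):
    """Hypothetical helper: write assets/ and SKILL.md, then zip the directory."""
    template = Path(template)
    info = analyze_template(template)

    skill_dir = Path(out_dir) / name
    (skill_dir / "assets").mkdir(parents=True, exist_ok=True)
    shutil.copy2(template, skill_dir / "assets" / template.name)

    # Assumption: this frontmatter and summary layout are illustrative only.
    lines = [
        "---",
        f"name: {name}",
        f"description: Build presentations from {template.name}",
        "---",
        "",
        f"Slide size: {info['width_in']:.2f} x {info['height_in']:.2f} in",
        "",
    ]
    for layout in info["layouts"]:
        slots = ", ".join(f"{kind}[{idx}]" for kind, idx in layout["placeholders"])
        lines.append(f"- {layout['name']}: {slots}")
    (skill_dir / "SKILL.md").write_text("\n".join(lines) + "\n", encoding="utf-8")

    # Assumption: the package is a zip archive whose top-level folder is the skill.
    return shutil.make_archive(str(skill_dir), "zip", root_dir=out_dir, base_dir=name)
```

With hypothetical inputs, `build_skill("template.potx", "acme-deck", "out")` writes `out/acme-deck/` and returns the path of the zip archive to deliver. Copying the template into `assets/` is what keeps the skill self-contained. Layouts are listed by file number, which can differ from the order PowerPoint displays.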
