---
name: clean-data-xls
description: Clean up messy spreadsheet data — trim whitespace, fix inconsistent casing, convert numbers-stored-as-text, standardize dates, remove duplicates, and flag mixed-type columns. Use when data is messy, inconsistent, or needs prep before analysis. Triggers on "clean this data", "clean up this sheet", "normalize this data", "fix formatting", "dedupe", "standardize this column", "this data is messy".
---

# Clean Data

Clean messy data in the active sheet or a specified range.

## Environment

- **If running inside Excel (Office Add-in / Office JS):** Use Office JS directly (`Excel.run(async (context) => {...})`). Read via `range.values` and write helper-column formulas via `range.formulas = [["=TRIM(A2)"]]`. The in-place vs. helper-column decision in Step 4 still applies.
- **If operating on a standalone .xlsx file:** Use Python with openpyxl. openpyxl stores formulas as text and does not evaluate them, so helper columns have no computed values until the file is recalculated in Excel.
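
For the standalone case, a minimal sketch of the read-then-write-formula pattern, assuming a header in row 1 and an empty column B. The `Country` column and its values are hypothetical.

```python
from openpyxl import Workbook

# Hypothetical in-memory data; for a real file use openpyxl.load_workbook(path).
wb = Workbook()
ws = wb.active
ws.append(["Country"])
ws.append(["  usa "])
ws.append(["USA"])

# Read the raw values below the header, one tuple per row.
rows = list(ws.iter_rows(min_row=2, values_only=True))

# Assumption: column B is empty. Column A is left untouched.
ws["B1"] = "Country (clean)"
for r in range(2, ws.max_row + 1):
    ws.cell(row=r, column=2, value=f"=UPPER(TRIM(A{r}))")
```

If the adjacent column is occupied, writing to the first free column is safer than `ws.insert_cols`, which does not update references in existing formulas.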

## Workflow

### Step 1: Scope

- If a range is given (e.g. `A1:F200`), use it
- Otherwise use the full used range of the active sheet
- Profile each column: detect its dominant type (text / number / date) and identify outliers
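
One way to profile a column is a majority vote over cell types. This is a sketch, assuming values arrive as Python objects (as openpyxl returns them) and data starts on row 2. The helpers `cell_type` and `profile_column` and the sample values are hypothetical.

```python
from collections import Counter
from datetime import date


def cell_type(value):
    """Hypothetical helper: map a cell value to a coarse type name."""
    if value is None or value == "":
        return "blank"
    if isinstance(value, bool):  # checked first: bool is a subclass of int
        return "boolean"
    if isinstance(value, date):  # also matches datetime
        return "date"
    if isinstance(value, (int, float)):
        return "number"
    return "text" if isinstance(value, str) else "other"


def profile_column(values, first_row=2):
    """Return (dominant type, sheet rows whose type differs from it)."""
    types = [cell_type(v) for v in values]
    counts = Counter(t for t in types if t != "blank")  # blanks do not vote
    if not counts:
        return "blank", []
    dominant = counts.most_common(1)[0][0]
    outliers = [
        first_row + i
        for i, t in enumerate(types)
        if t not in ("blank", dominant)
    ]
    return dominant, outliers


# Hypothetical column: the "n/a" entry sits on sheet row 4.
dominant, outliers = profile_column([120, 98.5, "n/a", None, 47])
print(dominant, outliers)  # number [4]
```

In Office JS, `range.values` returns dates as serial numbers, so the same check there also needs `range.numberFormat` to tell dates from numbers.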

### Step 2: Detect issues

| Issue | What to look for |
|---|---|
| Whitespace | leading/trailing spaces, double spaces |
| Casing | inconsistent casing in categorical columns (`usa` / `USA` / `Usa`) |
| Number-as-text | numeric values stored as text; stray `$`, `,`, `%` in number cells |
| Dates | mixed formats in the same column (`3/8/26`, `2026-03-08`, `March 8 2026`) |
| Duplicates | exact-duplicate rows and near-duplicates (case/whitespace differences) |
| Blanks | empty cells in otherwise-populated columns |
| Mixed types | a column that's 98% numbers but has 3 text entries |
| Encoding | mojibake (`Ã©`, `â€™`), non-printing characters |
| Errors | `#REF!`, `#N/A`, `#VALUE!`, `#DIV/0!` |
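
Several of these checks can be sketched as simple heuristics. The helpers `cell_issues` and `duplicate_rows`, the numeric pattern, and the mojibake markers are assumptions for illustration and cover only the whitespace, number-as-text, encoding, error, and duplicate rows of the table.

```python
import re

ERRORS = {"#REF!", "#N/A", "#VALUE!", "#DIV/0!"}
# Assumption: US-style numbers with optional sign, $, thousands commas, and %.
NUMERIC_TEXT = re.compile(r"-?\$?\d[\d,]*(\.\d+)?%?")
# Assumption: common prefixes of UTF-8 text misread as Windows-1252.
MOJIBAKE_MARKERS = ("Ã", "â€")


def cell_issues(value):
    """Hypothetical helper: return the set of issues found in one cell."""
    issues = set()
    if not isinstance(value, str):
        return issues
    if value != value.strip() or "  " in value:
        issues.add("whitespace")
    if NUMERIC_TEXT.fullmatch(value.strip()):
        issues.add("number-as-text")
    # isprintable() is also False for line breaks and non-breaking spaces.
    if any(m in value for m in MOJIBAKE_MARKERS) or not value.isprintable():
        issues.add("encoding")
    if value in ERRORS:
        issues.add("error")
    return issues


def duplicate_rows(rows):
    """Hypothetical helper: return (index, first index, "exact" or "near")."""
    first_seen, found = {}, []
    for i, row in enumerate(rows):
        # Collapse whitespace and ignore case so near-duplicates share a key.
        key = tuple(
            " ".join(v.split()).casefold() if isinstance(v, str) else v
            for v in row
        )
        if key in first_seen:
            j = first_seen[key]
            # Each repeat is compared with the first occurrence only.
            found.append((i, j, "exact" if row == rows[j] else "near"))
        else:
            first_seen[key] = i
    return found
```

These checks produce candidates for review, not verdicts. An identifier such as `02139` matches the numeric pattern but would lose its leading zero if converted, and `Ã` is a legitimate letter in words like `SÃO`.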

### Step 3: Propose fixes

Show a summary table before changing anything:

| Column | Issue | Count | Proposed Fix |
|---|---|---|---|
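
A small sketch of filling in this table, assuming detection yields one `(column, issue)` pair per affected cell. The `summary_table` helper, the findings, and the fix descriptions are hypothetical.

```python
from collections import Counter


def summary_table(findings, fixes):
    """Hypothetical helper: render one Markdown row per (column, issue) pair."""
    lines = ["| Column | Issue | Count | Proposed Fix |", "|---|---|---|---|"]
    for (column, issue), count in sorted(Counter(findings).items()):
        # Issues with no known fix are surfaced for the user to decide.
        fix = fixes.get(issue, "Flag for review")
        lines.append(f"| {column} | {issue} | {count} | {fix} |")
    return "\n".join(lines)


# Hypothetical findings and proposed fixes.
findings = [("A", "Whitespace"), ("A", "Whitespace"), ("B", "Mixed types")]
fixes = {"Whitespace": "TRIM in helper column"}
table = summary_table(findings, fixes)
print(table)
```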

### Step 4: Apply

- **Prefer formulas over hardcoded cleaned values.** Where the cleaned output can be expressed as a formula (e.g. `=TRIM(A2)`, `=VALUE(SUBSTITUTE(B2,"$",""))`, `=UPPER(C2)`, `=DATEVALUE(D2)`), write the formula in an adjacent helper column rather than computing the result in code and overwriting the original. This keeps the transformation transparent and auditable.
- Only overwrite in place with computed values when the user explicitly asks for it, or when no sensible formula equivalent exists (e.g. encoding/mojibake repair)
- For destructive operations (removing duplicates, filling blanks, overwriting originals), confirm with the user first
- After each category of fix (whitespace → casing → number conversion → dates → dedup), show the user a sample of what changed and get confirmation before moving to the next category
- Report a before/after summary of what changed
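
The two paths above (helper-column formulas and computed repairs) can be sketched as follows. The formula templates come from the list above; the helper names are hypothetical, and the repair assumes the text is UTF-8 that was misread as Windows-1252.

```python
# Formula templates keyed by fix category (key names are hypothetical).
TEMPLATES = {
    "whitespace": "=TRIM({cell})",
    "casing": "=UPPER({cell})",
    "number": '=VALUE(SUBSTITUTE({cell},"$",""))',
    "date": "=DATEVALUE({cell})",
}


def helper_formulas(category, column, first_row, last_row):
    """Build one helper-column formula per row, inclusive of both ends."""
    template = TEMPLATES[category]
    return [
        template.format(cell=f"{column}{r}")
        for r in range(first_row, last_row + 1)
    ]


def repair_mojibake(text):
    """Undo a UTF-8-as-Windows-1252 misread (assumed cause of the damage)."""
    try:
        return text.encode("cp1252").decode("utf-8")
    except UnicodeError:
        return text  # round trip failed: leave the value unchanged


def change_sample(before, after, limit=5):
    """Return up to `limit` (old, new) pairs that differ, for confirmation."""
    return [(b, a) for b, a in zip(before, after) if b != a][:limit]


# Hypothetical values: only the first one needs repair.
original = ["cafÃ©", "café", "plain"]
repaired = [repair_mojibake(v) for v in original]
print(change_sample(original, repaired))
```

Two formula caveats are worth raising at the confirmation step. `TRIM` does not remove non-breaking spaces (`CHAR(160)`), and `DATEVALUE` reads ambiguous text such as `3/8/26` according to the system's regional settings.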
