---
name: ppt-template-creator
description: Creates self-contained PPT template SKILLS (not presentations) from user-provided PowerPoint templates. Use ONLY when a user wants to create a reusable skill from their template. For creating actual presentations, use the pptx skill instead.
---

# PPT Template Creator

**This skill creates SKILLS, not presentations.** Use this when a user wants to turn their PowerPoint template into a reusable skill that can generate presentations later. If the user just wants to create a presentation, use the `pptx` skill instead.

The generated skill includes:
- `assets/template.pptx` - the template file
- `SKILL.md` - complete instructions (no reference to this meta skill needed)

**For general skill-building best practices**, refer to the `skill-creator` skill. This skill focuses on PPT-specific patterns.

## Workflow

1. **User provides template** (.pptx or .potx)
2. **Analyze template** - extract layouts, placeholders, dimensions
3. **Initialize skill** - use the `skill-creator` skill to set up the skill structure
4. **Add template** - copy .pptx to `assets/template.pptx`
5. **Write SKILL.md** - follow template below with PPT-specific details
6. **Create example** - generate sample presentation to validate
7. **Package** - use the `skill-creator` skill to package into a .skill file
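
`python-pptx` typically rejects `.potx` files because their main part declares a template content type, so a `.potx` from step 1 needs converting before analysis. A minimal sketch, assuming the content type is the only difference that matters (the helper name `potx_to_pptx` is hypothetical):

```python
import zipfile

TEMPLATE_CT = b"application/vnd.openxmlformats-officedocument.presentationml.template.main+xml"
PRESENTATION_CT = b"application/vnd.openxmlformats-officedocument.presentationml.presentation.main+xml"


def potx_to_pptx(src, dst):
    """Hypothetical helper: copy a .potx package, relabeling it as a .pptx."""
    with zipfile.ZipFile(src) as zin, zipfile.ZipFile(dst, "w", zipfile.ZIP_DEFLATED) as zout:
        for item in zin.infolist():
            data = zin.read(item.filename)
            # Assumption: only the declared content type needs to change
            if item.filename == "[Content_Types].xml":
                data = data.replace(TEMPLATE_CT, PRESENTATION_CT)
            zout.writestr(item, data)
```

Opening the template in PowerPoint and saving it as `.pptx` is an alternative if the converted file does not load.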

## Step 2: Analyze Template

**CRITICAL: Extract precise placeholder positions** - this determines content area boundaries.

```python
from pptx import Presentation

prs = Presentation(template_path)
print(f"Dimensions: {prs.slide_width/914400:.2f}\" x {prs.slide_height/914400:.2f}\"")
print(f"Layouts: {len(prs.slide_layouts)}")

for idx, layout in enumerate(prs.slide_layouts):
    print(f"\n[{idx}] {layout.name}:")
    for ph in layout.placeholders:
        try:
            ph_idx = ph.placeholder_format.idx
            ph_type = ph.placeholder_format.type
            # IMPORTANT: Extract exact positions in inches
            left = ph.left / 914400
            top = ph.top / 914400
            width = ph.width / 914400
            height = ph.height / 914400
            print(f"    idx={ph_idx}, type={ph_type}")
            print(f"        x={left:.2f}\", y={top:.2f}\", w={width:.2f}\", h={height:.2f}\"")
        except:
            pass
```

**Key measurements to document:**
- **Title position**: Where does the title placeholder sit?
- **Subtitle/description**: Where is the subtitle line?
- **Footer placeholders**: Where do footers/sources appear?
- **Content area**: At most the space BETWEEN the subtitle's bottom edge and the footer's top edge
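
Placeholders store a position and a size, so bottom and right edges have to be derived before the gap between subtitle and footer can be measured. A small sketch of that arithmetic; the helper name and all EMU values are illustrative assumptions, not measurements from a real template:

```python
EMU_PER_INCH = 914400


def edges_in_inches(left, top, width, height):
    """Hypothetical helper: convert EMU geometry to edge positions in inches."""
    return {
        "x": round(left / EMU_PER_INCH, 2),
        "y": round(top / EMU_PER_INCH, 2),
        "right": round((left + width) / EMU_PER_INCH, 2),
        "bottom": round((top + height) / EMU_PER_INCH, 2),
    }


# Assumed sample geometry (left, top, width, height) in EMU
subtitle = edges_in_inches(457200, 914400, 8229600, 347472)
footer = edges_in_inches(457200, 6309360, 8229600, 274320)

# Vertical space from the subtitle's bottom edge to the footer's top edge
gap = round(footer["y"] - subtitle["bottom"], 2)
print(subtitle["bottom"], footer["y"], gap)  # 1.38 6.9 5.52
```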

### Finding the True Content Start Position

**CRITICAL:** The content area does NOT always start immediately after the subtitle placeholder. Many templates have a visual border, line, or reserved space between the subtitle and content area.

**Best approach:** Find a "content" layout that has an OBJECT placeholder (for example Layout 2; the index varies by template) - this placeholder's `y` position indicates where content should actually start.

```python
# Find the OBJECT placeholder to determine true content start
for idx, layout in enumerate(prs.slide_layouts):
    for ph in layout.placeholders:
        try:
            if ph.placeholder_format.type == 7:  # OBJECT type
                top = ph.top / 914400
                print(f"Layout [{idx}] {layout.name}: OBJECT starts at y={top:.2f}\"")
                # This y value is where your content should start!
        except:
            pass
```

**Example:** A template might have:
- Subtitle ending at y=1.38"
- But OBJECT placeholder starting at y=1.90"
- The gap (0.52") is reserved for a border/line - **do not place content there**

Use the OBJECT placeholder's `y` position as your content start, not the subtitle's end position.
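
This rule can be sketched as a small function, using the 1.38" and 1.90" values from the example. The function name, the 6.90" footer position, the second OBJECT at 4.30", and the fallback to the subtitle's end when no OBJECT placeholder exists are all assumptions:

```python
def content_band(subtitle_bottom, footer_top, object_tops):
    """Hypothetical helper: vertical content bounds in inches."""
    # Consider only OBJECT placeholders that start between subtitle and footer
    candidates = [y for y in object_tops if subtitle_bottom <= y < footer_top]
    # Assumption: fall back to the subtitle's end if no OBJECT qualifies
    top = min(candidates) if candidates else subtitle_bottom
    return {
        "top": top,
        "height": round(footer_top - top, 2),
        "reserved_gap": round(top - subtitle_bottom, 2),
    }


band = content_band(1.38, 6.90, [1.90, 4.30])  # 6.90 and 4.30 are assumed values
print(band)  # {'top': 1.9, 'height': 5.0, 'reserved_gap': 0.52}
```

When the fallback applies, inspect a rendered slide for borders or lines before trusting the result.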

## Step 5: Write SKILL.md

The generated skill should have this structure:
```
[company]-ppt-template/
├── SKILL.md
└── assets/
    └── template.pptx
```
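
The `skill-creator` skill sets up the directory; the sketch below only illustrates how the template lands at `assets/template.pptx` in this layout. The helper name and the lowercase-hyphen naming rule for `[company]` are assumptions:

```python
import shutil
from pathlib import Path


def add_template(parent, company, template_path):
    """Hypothetical helper: ensure the skill layout exists and bundle the template."""
    slug = company.strip().lower().replace(" ", "-")  # assumed naming rule
    skill_dir = Path(parent) / f"{slug}-ppt-template"
    assets = skill_dir / "assets"
    assets.mkdir(parents=True, exist_ok=True)
    # Rename on copy so the generated SKILL.md can rely on a fixed path
    shutil.copyfile(template_path, assets / "template.pptx")
    # Create SKILL.md if missing; existing content is left untouched
    (skill_dir / "SKILL.md").touch(exist_ok=True)
    return skill_dir
```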

### Generated SKILL.md Template

The generated SKILL.md must be **self-contained** with all instructions embedded. Use this template, filling in the bracketed values from your analysis:

````markdown
---
name: [company]-ppt-template
description: [Company] PowerPoint template for creating presentations. Use when creating [Company]-branded pitch decks, board materials, or client presentations.
---

# [Company] PPT Template

Template: `assets/template.pptx` ([WIDTH]" x [HEIGHT]", [N] layouts)

## Creating Presentations

```python
from pptx import Presentation

prs = Presentation("path/to/skill/assets/template.pptx")

# DELETE all existing slides first
while len(prs.slides) > 0:
    rId = prs.slides._sldIdLst[0].rId
    prs.part.drop_rel(rId)
    del prs.slides._sldIdLst[0]

# Add slides from layouts
slide = prs.slides.add_slide(prs.slide_layouts[LAYOUT_IDX])
```

## Key Layouts

| Index | Name | Use For |
|-------|------|---------|
| [0] | [Layout Name] | [Cover/title slide] |
| [N] | [Layout Name] | [Content with bullets] |
| [N] | [Layout Name] | [Two-column layout] |

## Placeholder Mapping

**CRITICAL: Include exact positions (x, y coordinates) for each placeholder.**

### Layout [N]: [Name]
| idx | Type | Position | Use |
|-----|------|----------|-----|
| [idx] | TITLE (1) | y=[Y]" | Slide title |
| [idx] | BODY (2) | y=[Y]" | Subtitle/description |
| [idx] | BODY (2) | y=[Y]" | Footer |
| [idx] | BODY (2) | y=[Y]" | Source/notes |

### Content Area Boundaries

**Document the safe content area for custom shapes/tables/charts:**

```
Content Area (for Layout [N]):
- Left margin: [X]" (content starts here)
- Top: [Y]" (below subtitle placeholder)
- Width: [W]"
- Height: [H]" (ends before footer)

For 4-quadrant layouts:
- Left column: x=[X]", width=[W]"
- Right column: x=[X]", width=[W]"
- Top row: y=[Y]", height=[H]"
- Bottom row: y=[Y]", height=[H]"
```

**Why this matters:** Custom content (textboxes, tables, charts) must stay within these boundaries to avoid overlapping with template placeholders like titles, footers, and source lines.

## Filling Content

**Do NOT add manual bullet characters** - slide master handles formatting.

```python
# Fill title
for shape in slide.shapes:
    if hasattr(shape, 'placeholder_format'):
        if shape.placeholder_format.type == 1:  # TITLE
            shape.text = "Slide Title"

# Fill content with hierarchy (level 0 = header, level 1 = bullet)
for shape in slide.shapes:
    if hasattr(shape, 'placeholder_format'):
        idx = shape.placeholder_format.idx
        if idx == [CONTENT_IDX]:
            tf = shape.text_frame
            for para in tf.paragraphs:
                para.clear()

            content = [
                ("Section Header", 0),
                ("First bullet point", 1),
                ("Second bullet point", 1),
            ]

            tf.paragraphs[0].text = content[0][0]
            tf.paragraphs[0].level = content[0][1]
            for text, level in content[1:]:
                p = tf.add_paragraph()
                p.text = text
                p.level = level
```

## Example: Cover Slide

```python
slide = prs.slides.add_slide(prs.slide_layouts[[COVER_IDX]])
for shape in slide.shapes:
    if hasattr(shape, 'placeholder_format'):
        idx = shape.placeholder_format.idx
        if idx == [TITLE_IDX]:
            shape.text = "Company Name"
        elif idx == [SUBTITLE_IDX]:
            shape.text = "Presentation Title | Date"
```

## Example: Content Slide

```python
slide = prs.slides.add_slide(prs.slide_layouts[[CONTENT_IDX]])
for shape in slide.shapes:
    if hasattr(shape, 'placeholder_format'):
        ph_type = shape.placeholder_format.type
        idx = shape.placeholder_format.idx
        if ph_type == 1:
            shape.text = "Executive Summary"
        elif idx == [BODY_IDX]:
            tf = shape.text_frame
            for para in tf.paragraphs:
                para.clear()
            content = [
                ("Key Findings", 0),
                ("Revenue grew 40% YoY to $50M", 1),
                ("Expanded to 3 new markets", 1),
                ("Recommendation", 0),
                ("Proceed with strategic initiative", 1),
            ]
            tf.paragraphs[0].text = content[0][0]
            tf.paragraphs[0].level = content[0][1]
            for text, level in content[1:]:
                p = tf.add_paragraph()
                p.text = text
                p.level = level
```
````
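
The 4-quadrant values in the template's "Content Area Boundaries" block can be derived from the content area itself. A minimal sketch, assuming equal columns and rows with a 0.2" gutter; the function names, the gutter, and the sample area are hypothetical:

```python
def quadrants(left, top, width, height, gutter=0.2):
    """Hypothetical helper: split a content area (inches) into a 2x2 grid."""
    col_w = round((width - gutter) / 2, 2)
    row_h = round((height - gutter) / 2, 2)
    return {
        "left_col": (left, col_w),                          # (x, width)
        "right_col": (round(left + col_w + gutter, 2), col_w),
        "top_row": (top, row_h),                            # (y, height)
        "bottom_row": (round(top + row_h + gutter, 2), row_h),
    }


def fits(box, area, tol=0.01):
    """True if box (x, y, w, h) stays inside area, within a rounding tolerance."""
    x, y, w, h = box
    ax, ay, aw, ah = area
    return (x >= ax - tol and y >= ay - tol
            and x + w <= ax + aw + tol and y + h <= ay + ah + tol)


area = (0.5, 1.9, 9.0, 5.0)  # assumed content area: x, y, width, height
grid = quadrants(*area)
print(grid["right_col"], grid["bottom_row"])  # (5.1, 4.4) (4.5, 2.4)
```

Calling `fits` on each custom textbox, table, or chart is one way to catch overlap with titles, footers, and source lines before saving.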

## Step 6: Create Example Output

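Generate a sample presentation by following the generated SKILL.md, to confirm that its layout indices, placeholder idx values, and content boundaries are correct. Save the sample alongside the skill for reference.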
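
Some checks on the sample can be automated by reading the slide XML directly. A sketch that flags empty placeholders and manual bullet characters; the helper name and the list of bullet prefixes are assumptions, and it does not replace a visual review:

```python
import re
import zipfile
import xml.etree.ElementTree as ET

NS = {
    "a": "http://schemas.openxmlformats.org/drawingml/2006/main",
    "p": "http://schemas.openxmlformats.org/presentationml/2006/main",
}
BULLETS = ("\u2022", "- ", "* ")  # assumed manual-bullet prefixes


def check_deck(path):
    """Hypothetical helper: list empty placeholders and manual bullets."""
    problems = []
    with zipfile.ZipFile(path) as z:
        slides = sorted(n for n in z.namelist()
                        if re.fullmatch(r"ppt/slides/slide\d+\.xml", n))
        for name in slides:
            root = ET.fromstring(z.read(name))
            for sp in root.iterfind(".//p:sp", NS):
                # Join the text runs of each paragraph in this shape
                paras = ["".join(t.text or "" for t in p.iterfind(".//a:t", NS))
                         for p in sp.iterfind(".//a:p", NS)]
                ph = sp.find("p:nvSpPr/p:nvPr/p:ph", NS)
                if ph is not None and not any(s.strip() for s in paras):
                    # A missing idx attribute means idx 0
                    problems.append(f"{name}: empty placeholder idx={ph.get('idx', '0')}")
                for s in paras:
                    if s.lstrip().startswith(BULLETS):
                        problems.append(f"{name}: manual bullet in {s!r}")
    return problems
```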

## PPT-Specific Rules for Generated Skills

1. **Template in assets/** - always bundle the .pptx file
2. **Self-contained SKILL.md** - all instructions embedded, no external references
3. **No manual bullets** - use `paragraph.level` for hierarchy
4. **Delete slides first** - always clear existing slides before adding new ones
5. **Document placeholders by idx** - placeholder idx values are template-specific
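
Before packaging, a quick lint can confirm that the template is bundled and that no bracketed values were left unfilled. A sketch under the assumption that leftover values look like `[Company]` or `[BODY_IDX]`; the helper name is hypothetical, and code such as `items[i]` would be a false positive:

```python
import re
from pathlib import Path

# Assumed pattern: a bracketed word or phrase that is not a Markdown link label
LEFTOVER = re.compile(r"\[[A-Za-z][A-Za-z_ /-]*\](?!\()")


def lint_skill(skill_dir):
    """Hypothetical helper: report missing files and unfilled template values."""
    skill_dir = Path(skill_dir)
    problems = []
    if not (skill_dir / "assets" / "template.pptx").is_file():
        problems.append("missing assets/template.pptx")
    skill_md = skill_dir / "SKILL.md"
    if not skill_md.is_file():
        problems.append("missing SKILL.md")
        return problems
    # Report each distinct leftover token once
    tokens = set(LEFTOVER.findall(skill_md.read_text(encoding="utf-8")))
    problems.extend(f"unfilled value {t}" for t in sorted(tokens))
    return problems
```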
