---
name: skill-creator
description: Guide for creating effective skills. This skill should be used when users want to create a new skill (or update an existing skill) that extends Claude's capabilities with specialized knowledge, workflows, or tool integrations.
license: Complete terms in LICENSE.txt
---

# Skill Creator

This skill provides guidance for creating effective skills.

## About Skills

Skills are modular, self-contained packages that extend Claude's capabilities by providing
specialized knowledge, workflows, and tools. Think of them as "onboarding guides" for specific
domains or tasks: they transform Claude from a general-purpose agent into a specialized agent
equipped with procedural knowledge that no model can fully possess.

### What Skills Provide

1. Specialized workflows - Multi-step procedures for specific domains
2. Tool integrations - Instructions for working with specific file formats or APIs
3. Domain expertise - Company-specific knowledge, schemas, business logic
4. Bundled resources - Scripts, references, and assets for complex and repetitive tasks

## Core Principles

### Concision Is Key

The context window is a public good. Skills share it with everything else Claude needs: the system prompt, conversation history, other skills' metadata, and the actual user request.

**Default assumption: Claude is already very smart.** Only add context Claude doesn't already have. Challenge each piece of information: "Does Claude really need this explanation?" and "Does this paragraph justify its token cost?"

Prefer concise examples over verbose explanations.

### Set Appropriate Degrees of Freedom

Match the level of specificity to the task's fragility and variability:

**High freedom (text-based instructions)**: Use when multiple approaches are valid, decisions depend on context, or heuristics guide the approach.

**Medium freedom (pseudocode or scripts with parameters)**: Use when a preferred pattern exists, some variation is acceptable, or configuration affects behavior.

**Low freedom (specific scripts, few parameters)**: Use when operations are fragile and error-prone, consistency is critical, or a specific sequence must be followed.

Think of Claude as exploring a path: a narrow bridge with cliffs needs specific guardrails (low freedom), while an open field allows many routes (high freedom).
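
The gap between medium and low freedom is easiest to see in code. This is a minimal sketch; the helper names, the CSV layout, and the sample data are all hypothetical.

```python
import csv
import io


# Medium freedom (hypothetical helper): a preferred pattern, tuned by parameters.
def summarize(csv_text, column, agg=sum, delimiter=","):
    rows = csv.DictReader(io.StringIO(csv_text), delimiter=delimiter)
    return agg(float(row[column]) for row in rows)


# Low freedom (hypothetical helper): every choice is fixed, unexpected input is rejected.
def total_revenue(csv_text):
    rows = csv.DictReader(io.StringIO(csv_text))
    if rows.fieldnames != ["month", "revenue"]:
        raise ValueError("expected columns: month,revenue")
    return sum(float(row["revenue"]) for row in rows)


sample = "month,revenue\nJan,100\nFeb,250\n"  # made-up data
print(summarize(sample, "revenue", agg=max))  # 250.0
print(total_revenue(sample))  # 350.0
```

The high-freedom version of the same task needs no code, only an instruction such as "summarize the revenue data in whatever form suits the question."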

### Anatomy of a Skill

Every skill consists of a required SKILL.md file and optional bundled resources:

```
skill-name/
├── SKILL.md (required)
│   ├── YAML frontmatter metadata (required)
│   │   ├── name: (required)
│   │   └── description: (required)
│   └── Markdown instructions (required)
└── Bundled Resources (optional)
    ├── scripts/          - Executable code (Python/Bash/etc.)
    ├── references/       - Documentation intended to be loaded into context as needed
    └── assets/           - Files used in output (templates, icons, fonts, etc.)
```

#### SKILL.md (required)

Every SKILL.md consists of:

- **Frontmatter** (YAML): Contains the `name` and `description` fields. These are the only fields Claude reads to decide whether to use the skill, so describe clearly and comprehensively what the skill does and when to use it.
- **Body** (Markdown): Instructions and guidance for using the skill. Only loaded AFTER the skill triggers (if at all).
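
The boundary between the two parts can be sketched as a small parser. It is illustrative rather than Claude's actual loader: `split_skill_md` is a hypothetical name, and it assumes each frontmatter field fits on one `key: value` line.

```python
def split_skill_md(text):
    """Hypothetical helper: return (frontmatter dict, body) for a SKILL.md string."""
    lines = text.splitlines()
    if not lines or lines[0] != "---":
        raise ValueError("SKILL.md must start with a '---' line")
    end = lines.index("---", 1)  # closing delimiter; raises ValueError if missing

    # Assumption: single-line fields only. Use a YAML parser for anything richer.
    meta = {}
    for line in lines[1:end]:
        key, _, value = line.partition(":")
        meta[key.strip()] = value.strip()
    return meta, "\n".join(lines[end + 1:]).strip()


example = "---\nname: pdf-editor\ndescription: Rotate PDFs.\n---\n\n# PDF Editor\n"
meta, body = split_skill_md(example)
print(meta)  # {'name': 'pdf-editor', 'description': 'Rotate PDFs.'}
print(body)  # # PDF Editor
```

Only `meta` influences whether the skill triggers; `body` matters after that decision is made.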

#### Bundled Resources (optional)

##### Scripts (`scripts/`)

Executable code (Python/Bash/etc.) for tasks that require deterministic reliability or whose code would otherwise be rewritten repeatedly.

- **When to include**: When the same code keeps being rewritten or deterministic reliability is needed
- **Example**: `scripts/rotate_pdf.py` for PDF rotation tasks
- **Benefits**: Token-efficient, deterministic, and executable without being loaded into context
- **Note**: Scripts may still need to be read by Claude for patching or environment-specific adjustments
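
One possible shape for `scripts/rotate_pdf.py` is sketched here. It assumes the third-party `pypdf` package is installed; the function names and the argument order are hypothetical.

```python
import sys


def normalize_angle(angle):
    """Hypothetical helper: map a multiple of 90 degrees into the range [0, 360)."""
    if angle % 90 != 0:
        raise ValueError("angle must be a multiple of 90")
    return angle % 360


def rotate_pdf(src, dst, angle):
    """Hypothetical helper: rotate every page of src clockwise and write dst."""
    angle = normalize_angle(angle)  # fail before touching any file
    from pypdf import PdfReader, PdfWriter  # assumption: pypdf is installed

    writer = PdfWriter()
    for page in PdfReader(src).pages:
        writer.add_page(page.rotate(angle))
    with open(dst, "wb") as handle:
        writer.write(handle)


# Assumed usage: rotate_pdf.py <input.pdf> <output.pdf> <angle>
if __name__ == "__main__" and len(sys.argv) == 4:
    rotate_pdf(sys.argv[1], sys.argv[2], int(sys.argv[3]))
```

With a script like this bundled, SKILL.md needs only the usage line, and Claude can run it without reading the source.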

##### References (`references/`)

Documentation and reference material that Claude loads into context as needed to inform its work.

- **When to include**: For documentation that Claude should reference while working
- **Examples**: `references/finance.md` for financial schemas, `references/mnda.md` for a company NDA template, `references/policies.md` for company policies, `references/api_docs.md` for API specifications
- **Use cases**: Database schemas, API documentation, domain knowledge, company policies, detailed workflow guides
- **Benefits**: Keeps SKILL.md lean, loaded only when Claude determines it's needed
- **Best practice**: If files are large (>10k words), include grep search patterns in SKILL.md
- **Avoid duplication**: Put each piece of information in either SKILL.md or a reference file, not both. Keep only essential procedural instructions and workflow guidance in SKILL.md; move detailed reference material, schemas, and examples to reference files unless they are truly core to the skill. This keeps SKILL.md lean and the information discoverable without hogging the context window.
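
A search pattern lets Claude pull one section out of a large reference file instead of loading all of it. This sketch mimics `grep -A`; the function name, the `## Table:` heading convention, and the schema text are assumptions made for illustration.

```python
import re


def search_reference(text, pattern, after=1):
    """Hypothetical helper: return matching lines plus `after` trailing lines."""
    lines = text.splitlines()
    regex = re.compile(pattern)
    keep = set()  # a set avoids repeating lines when matches overlap
    for i, line in enumerate(lines):
        if regex.search(line):
            keep.update(range(i, min(len(lines), i + after + 1)))
    return [lines[i] for i in sorted(keep)]


# Made-up reference content; assumes one "## Table:" heading per table.
schema = "## Table: users\nid, email\n## Table: invoices\nid, amount\n"
hits = search_reference(schema, r"^## Table: invoices")
print(hits)  # ['## Table: invoices', 'id, amount']
```

Consistent headings in the reference file are what make a single pattern in SKILL.md reusable across sections.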

##### Assets (`assets/`)

Files that Claude uses in its output rather than loading into context.

- **When to include**: When the skill needs files that will be used in the final output
- **Examples**: `assets/logo.png` for brand assets, `assets/slides.pptx` for PowerPoint templates, `assets/frontend-template/` for HTML/React boilerplate, `assets/font.ttf` for typography
- **Use cases**: Templates, images, icons, boilerplate code, fonts, sample documents that get copied or modified
- **Benefits**: Separates output resources from documentation, enables Claude to use files without loading them into context
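
Using an asset usually means copying it, so its contents never enter the context window. A minimal sketch, assuming a hypothetical `copy_asset` helper and a throwaway skill directory built for the demo:

```python
import shutil
import tempfile
from pathlib import Path


def copy_asset(skill_dir, name, dest):
    """Hypothetical helper: copy a file or folder from assets/ to dest."""
    src = Path(skill_dir) / "assets" / name
    if src.is_dir():
        shutil.copytree(src, dest)  # dest must not exist yet
    else:
        shutil.copy2(src, dest)
    return Path(dest)


with tempfile.TemporaryDirectory() as tmp:
    # Stand-in skill with a one-file template (contents are made up).
    template = Path(tmp) / "skill" / "assets" / "frontend-template"
    template.mkdir(parents=True)
    (template / "index.html").write_text("<h1>Hello</h1>")

    out = copy_asset(Path(tmp) / "skill", "frontend-template", Path(tmp) / "app")
    copied = sorted(p.name for p in out.iterdir())

print(copied)  # ['index.html']
```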

#### What Not to Include in a Skill

A skill should contain only essential files that directly support its functionality. Do NOT create extraneous documentation or auxiliary files such as:

- README.md
- INSTALLATION_GUIDE.md
- QUICK_REFERENCE.md
- CHANGELOG.md

Include only the information an AI agent needs to do the job at hand. Leave out auxiliary context such as the process that went into creating the skill, setup and testing procedures, and user-facing documentation. Extra documentation files add clutter and confusion.
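
The listed files are easy to catch mechanically. This sketch uses a hypothetical `find_extraneous` helper and assumes only the top level needs checking, since a template under `assets/` may legitimately ship its own README.md.

```python
import tempfile
from pathlib import Path

EXTRANEOUS = {"readme.md", "installation_guide.md", "quick_reference.md", "changelog.md"}


def find_extraneous(skill_dir):
    """Hypothetical helper: list top-level files that match the names above."""
    # Assumption: nested files are output assets, so only the top level is scanned.
    return sorted(p.name for p in Path(skill_dir).iterdir() if p.name.lower() in EXTRANEOUS)


with tempfile.TemporaryDirectory() as tmp:
    root = Path(tmp)
    (root / "assets").mkdir()
    for name in ("SKILL.md", "README.md", "assets/README.md"):
        (root / name).write_text("")
    found = find_extraneous(root)

print(found)  # ['README.md']
```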

### Progressive Disclosure Design Principle

Skills use a three-level loading system to manage context efficiently:

1. **Metadata (name + description)** - Always in context (~100 words)
2. **SKILL.md body** - Loaded when the skill triggers (<5k words)
3. **Bundled resources** - Loaded as needed by Claude (effectively unlimited, because scripts can be executed without being read into the context window)
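
The three levels can be modeled as a function of two decisions: whether the skill triggered and which resources the task needs. This is a toy model, not the actual loading mechanism; `build_context` and the dictionary layout are hypothetical.

```python
def build_context(skill, triggered=False, needed=()):
    """Hypothetical model: return the pieces of a skill that occupy context."""
    parts = [skill["metadata"]]  # level 1: always present
    if triggered:
        parts.append(skill["body"])  # level 2: only after triggering
        parts.extend(skill["resources"][name] for name in needed)  # level 3: on demand
    return parts


# Placeholder strings stand in for real file contents.
skill = {
    "metadata": "META",
    "body": "BODY",
    "resources": {"sales.md": "SALES", "finance.md": "FINANCE"},
}
print(build_context(skill))  # ['META']
print(build_context(skill, True, ["sales.md"]))  # ['META', 'BODY', 'SALES']
```

Every installed skill pays the level 1 cost on every request.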

#### Progressive Disclosure Patterns

Keep the SKILL.md body to the essentials and under 500 lines to minimize context bloat. Split content into separate files when approaching this limit. Reference every split-out file from SKILL.md and state clearly when to read it; otherwise the reader of the skill will not know the file exists or when to use it.
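
The size limits and the referencing rule can be checked together. A minimal sketch, assuming a hypothetical `check_body` helper and treating any mention of a filename as a reference:

```python
def check_body(body, reference_files, max_lines=500, max_words=5000):
    """Hypothetical helper: report size overruns and unreferenced files."""
    problems = []
    if len(body.splitlines()) >= max_lines:
        problems.append("too many lines")
    if len(body.split()) >= max_words:
        problems.append("too many words")
    # Assumption: a plain substring match is enough to count as a reference.
    problems.extend(f"unreferenced: {name}" for name in reference_files if name not in body)
    return problems


body = "# PDF Processing\n\nFor form filling, see FORMS.md."
print(check_body(body, ["FORMS.md", "EXAMPLES.md"]))  # ['unreferenced: EXAMPLES.md']
```

The check cannot tell whether SKILL.md explains when to read each file; review that by hand.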

**Key principle:** When a skill supports multiple variations, frameworks, or options, keep only the core workflow and selection guidance in SKILL.md. Move variant-specific details (patterns, examples, configuration) into separate reference files.

**Pattern 1: High-level guide with references**

```markdown
# PDF Processing

## Quick start

Extract text with pdfplumber:
[code example]

## Advanced features

- **Form filling**: See [FORMS.md](FORMS.md) for complete guide
- **API reference**: See [REFERENCE.md](REFERENCE.md) for all methods
- **Examples**: See [EXAMPLES.md](EXAMPLES.md) for common patterns
```

Claude loads FORMS.md, REFERENCE.md, or EXAMPLES.md only when needed.

**Pattern 2: Domain-specific organization**

For skills with multiple domains, organize content by domain to avoid loading irrelevant context:

```
bigquery-skill/
├── SKILL.md (overview and navigation)
└── reference/
    ├── finance.md (revenue, billing metrics)
    ├── sales.md (opportunities, pipeline)
    ├── product.md (API usage, features)
    └── marketing.md (campaigns, attribution)
```

When a user asks about sales metrics, Claude only reads sales.md.

Similarly, for skills supporting multiple frameworks or variants, organize by variant:

```
cloud-deploy/
├── SKILL.md (workflow + provider selection)
└── references/
    ├── aws.md (AWS deployment patterns)
    ├── gcp.md (GCP deployment patterns)
    └── azure.md (Azure deployment patterns)
```

When the user chooses AWS, Claude only reads aws.md.

**Pattern 3: Conditional details**

Show basic content, link to advanced content:

```markdown
# DOCX Processing

## Creating documents

Use docx-js for new documents. See [DOCX-JS.md](DOCX-JS.md).

## Editing documents

For simple edits, modify the XML directly.

**For tracked changes**: See [REDLINING.md](REDLINING.md)
**For OOXML details**: See [OOXML.md](OOXML.md)
```

Claude reads REDLINING.md or OOXML.md only when the user needs those features.

**Important guidelines:**

- **Avoid deeply nested references** - Keep references one level deep from SKILL.md. Link every reference file directly from SKILL.md.
- **Structure longer reference files** - For files longer than 100 lines, include a table of contents at the top so Claude can see the full scope when previewing.
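
A table of contents can be generated from the file's own headings. This is one possible sketch: `table_of_contents` is a hypothetical name, and it assumes `#`-style headings with a single level-1 title that is left out of the list.

```python
import re

FENCE = "`" * 3


def table_of_contents(text, threshold=100):
    """Hypothetical helper: return a nested bullet list, or '' for short files."""
    lines = text.splitlines()
    if len(lines) <= threshold:
        return ""
    entries, in_code = [], False
    for line in lines:
        if line.startswith(FENCE):
            in_code = not in_code  # '#' inside a code fence is not a heading
            continue
        match = re.match(r"(#{2,6}) (.+)", line)  # assumption: skip the level-1 title
        if match and not in_code:
            indent = "  " * (len(match.group(1)) - 2)
            entries.append(f"{indent}- {match.group(2)}")
    return "\n".join(entries)


doc = "# API\n## Auth\n### Tokens\n## Errors\n" + "text\n" * 100  # made-up file
print(table_of_contents(doc))
# - Auth
#   - Tokens
# - Errors
```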

## Skill Creation Process

Skill creation involves these steps:

1. Understand the skill with concrete examples
2. Plan reusable skill contents (scripts, references, assets)
3. Initialize the skill (run init_skill.py)
4. Edit the skill (implement resources and write SKILL.md)
5. Package the skill (run package_skill.py)
6. Iterate based on real usage

Follow these steps in order, skipping only if there is a clear reason why they are not applicable.

### Step 1: Understanding the Skill with Concrete Examples

Skip this step only when the skill's usage patterns are already clearly understood. It remains valuable even when working with an existing skill.

To create an effective skill, gather concrete examples of how it will be used. These can come directly from the user, or be generated and then validated with user feedback.

For example, when building an image-editor skill, relevant questions include:

- "What functionality should the image-editor skill support? Editing, rotating, anything else?"
- "Can you give some examples of how this skill would be used?"
- "I can imagine users asking for things like 'Remove the red-eye from this image' or 'Rotate this image'. Are there other ways you imagine this skill being used?"
- "What would a user say that should trigger this skill?"

To avoid overwhelming users, do not ask too many questions in a single message. Start with the most important questions and follow up as needed.

Conclude this step when there is a clear sense of the functionality the skill should support.

### Step 2: Planning the Reusable Skill Contents

To turn concrete examples into an effective skill, analyze each example by:

1. Considering how to execute the example from scratch
2. Identifying which scripts, references, and assets would help when executing the workflow repeatedly

Example: When building a `pdf-editor` skill to handle queries like "Help me rotate this PDF," the analysis shows:

1. Rotating a PDF requires rewriting the same code each time
2. A `scripts/rotate_pdf.py` script would be helpful to store in the skill

Example: When designing a `frontend-webapp-builder` skill for queries like "Build me a todo app" or "Build me a dashboard to track my steps," the analysis shows:

1. Writing a frontend webapp requires the same boilerplate HTML/React each time
2. An `assets/hello-world/` template containing the boilerplate HTML/React project files would be helpful to store in the skill

Example: When building a `big-query` skill to handle queries like "How many users have logged in today?" the analysis shows:

1. Querying BigQuery requires rediscovering the table schemas and relationships each time
2. A `references/schema.md` file documenting the table schemas would be helpful to store in the skill

Conclude this step with a list of the reusable resources to include (scripts, references, and assets), drawn from the analysis of each concrete example.

### Step 3: Initializing the Skill

With the plan in place, create the skill.

Skip this step only if the skill already exists and needs iteration or packaging. In that case, continue to the next step.

When creating a new skill from scratch, always run the `init_skill.py` script. It generates a template skill directory containing everything a skill requires, which is faster and more reliable than building the structure by hand.

Usage:

```bash
scripts/init_skill.py <skill-name> --path <output-directory>
```

The script:

- Creates the skill directory at the specified path
- Generates a SKILL.md template with proper frontmatter and TODO placeholders
- Creates example resource directories: `scripts/`, `references/`, and `assets/`
- Adds example files in each directory that can be customized or deleted

After initialization, customize or remove the generated SKILL.md and example files as needed.

### Step 4: Edit the Skill

When editing the skill (newly generated or existing), remember that it is being written for another instance of Claude to use. Include information that is useful and non-obvious to Claude. Consider what procedural knowledge, domain-specific details, or reusable assets would help another Claude instance execute these tasks more effectively.

#### Learn Proven Design Patterns

Consult these helpful guides based on your skill's needs:

- **Multi-step processes**: See references/workflows.md for sequential workflows and conditional logic
- **Specific output formats or quality standards**: See references/output-patterns.md for template and example patterns

These files contain established best practices for effective skill design.

#### Start with Reusable Skill Contents

Begin implementation with the reusable resources identified above: `scripts/`, `references/`, and `assets/` files. This step may require user input. For example, when implementing a `brand-guidelines` skill, the user may need to provide brand assets or templates to store in `assets/`, or documentation to store in `references/`.

Test added scripts by actually running them to confirm they are free of bugs and produce the expected output. If there are many similar scripts, testing a representative sample balances confidence against time to completion.
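
A smoke test only needs to run the script and compare its exit code and output. A minimal sketch, assuming a Python script that prints its result; `smoke_test` and `double.py` are hypothetical.

```python
import subprocess
import sys
import tempfile
from pathlib import Path


def smoke_test(script, args, expected):
    """Hypothetical helper: True if the script exits 0 and prints `expected`."""
    result = subprocess.run(
        [sys.executable, str(script), *args],
        capture_output=True,
        text=True,
        timeout=30,  # assumed limit; raises TimeoutExpired if the script hangs
    )
    return result.returncode == 0 and result.stdout.strip() == expected


with tempfile.TemporaryDirectory() as tmp:
    script = Path(tmp) / "double.py"  # made-up script under test
    script.write_text("import sys\nprint(int(sys.argv[1]) * 2)\n")
    passed = smoke_test(script, ["21"], "42")
    passed_bad_input = smoke_test(script, ["abc"], "42")

print(passed, passed_bad_input)  # True False
```

Run such checks during development and leave them out of the skill itself.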

Delete any example files and directories the skill does not need. The initialization script creates example files in `scripts/`, `references/`, and `assets/` to demonstrate structure, but most skills won't need all of them.

#### Update SKILL.md

**Writing Guidelines:** Always use imperative/infinitive form.

##### Frontmatter

Write the YAML frontmatter with `name` and `description`:

- `name`: The skill name
- `description`: The primary triggering mechanism for the skill; it tells Claude when to use the skill.
  - Include both what the skill does and the specific triggers or contexts for using it.
  - Put all "when to use" information here, not in the body. The body is loaded only after triggering, so "When to Use This Skill" sections in the body do not help Claude.
  - Example description for a `docx` skill: "Comprehensive document creation, editing, and analysis with support for tracked changes, comments, formatting preservation, and text extraction. Use when Claude needs to work with professional documents (.docx files) for: (1) Creating new documents, (2) Modifying or editing content, (3) Working with tracked changes, (4) Adding comments, or any other document tasks"

Do not include any other fields in YAML frontmatter.
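
Descriptions like the `docx` example contain a colon followed by a space (`for: (1)`), which is not valid inside an unquoted YAML value. One way to stay safe is to always quote the description. This sketch uses a hypothetical `make_frontmatter` helper and relies on JSON string syntax being accepted as a YAML double-quoted string.

```python
import json


def make_frontmatter(name, description):
    """Hypothetical helper: emit frontmatter with a safely quoted description."""
    # json.dumps adds the quotes and escapes embedded quotes and newlines.
    quoted = json.dumps(description, ensure_ascii=False)
    return f"---\nname: {name}\ndescription: {quoted}\n---\n"


header = make_frontmatter("docx", "Edit .docx files. Use for: (1) tracked changes")
print(header)
# ---
# name: docx
# description: "Edit .docx files. Use for: (1) tracked changes"
# ---
```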

##### Body

Write instructions for using the skill and its bundled resources.

### Step 5: Packaging a Skill

Once development is complete, package the skill into a distributable .skill file to share with the user. The packaging script validates the skill first to ensure it meets all requirements:

```bash
scripts/package_skill.py <path/to/skill-folder>
```

Optional output directory specification:

```bash
scripts/package_skill.py <path/to/skill-folder> ./dist
```

The packaging script will:

1. **Validate** the skill automatically, checking:

   - YAML frontmatter format and required fields
   - Skill naming conventions and directory structure
   - Description completeness and quality
   - File organization and resource references

2. **Package** the skill if validation passes, creating a .skill file named after the skill (e.g., `my-skill.skill`) that includes all files and maintains the proper directory structure for distribution. The .skill file is a zip file with a .skill extension.

If validation fails, the script will report the errors and exit without creating a package. Fix any validation errors and run the packaging command again.
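
The validate-then-zip flow can be sketched with the standard library. This is not the source of `package_skill.py`: it checks only the required frontmatter fields, the function names are hypothetical, and keeping the skill folder as the archive's top-level entry is an assumption.

```python
import re
import tempfile
import zipfile
from pathlib import Path


def validate(skill_dir):
    """Hypothetical, partial validation: required file and fields only."""
    skill_md = skill_dir / "SKILL.md"
    if not skill_md.is_file():
        return ["missing SKILL.md"]
    parts = skill_md.read_text().split("---", 2)
    if len(parts) < 3 or parts[0]:
        return ["missing frontmatter"]
    return [
        f"missing {field}"
        for field in ("name", "description")
        if not re.search(rf"^{field}:[ \t]*\S", parts[1], re.MULTILINE)
    ]


def package(skill_dir, out_dir):
    """Hypothetical packager: write nothing unless validation passes."""
    errors = validate(skill_dir)
    if errors:
        raise ValueError("; ".join(errors))
    out_dir.mkdir(parents=True, exist_ok=True)
    target = out_dir / f"{skill_dir.name}.skill"
    with zipfile.ZipFile(target, "w", zipfile.ZIP_DEFLATED) as archive:
        for path in sorted(skill_dir.rglob("*")):
            if path.is_file():
                # Assumption: entries are stored under the skill's folder name.
                archive.write(path, path.relative_to(skill_dir.parent).as_posix())
    return target


with tempfile.TemporaryDirectory() as tmp:
    skill = Path(tmp) / "my-skill"
    (skill / "scripts").mkdir(parents=True)
    (skill / "SKILL.md").write_text("---\nname: my-skill\ndescription: Demo.\n---\n")
    (skill / "scripts" / "run.py").write_text("")  # made-up script
    target = package(skill, Path(tmp) / "dist")
    with zipfile.ZipFile(target) as archive:
        names = sorted(archive.namelist())
    empty_errors = validate(Path(tmp))  # a folder with no SKILL.md

print(target.name, names)
# my-skill.skill ['my-skill/SKILL.md', 'my-skill/scripts/run.py']
```

Because the result is an ordinary zip archive, any zip tool can list its contents to confirm what shipped.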

### Step 6: Iterate

After testing the skill, users may request improvements, often right after using it, while its performance is still fresh in context.

**Iteration workflow:**

1. Use the skill on real tasks
2. Notice struggles or inefficiencies
3. Identify how SKILL.md or bundled resources should be updated
4. Implement changes and test again
