# Output Patterns

Use these patterns when skills need to produce consistent, high-quality output.

## Template Pattern

Provide a template for the output format, and match its strictness to how much the output is allowed to vary.

**For strict requirements (such as API responses or data formats):**

```markdown
## Report structure

ALWAYS use this exact template structure:

# [Analysis Title]

## Executive summary
[One-paragraph overview of key findings]

## Key findings
- Finding 1 with supporting data
- Finding 2 with supporting data
- Finding 3 with supporting data

## Recommendations
1. Specific actionable recommendation
2. Specific actionable recommendation
```
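
Because a strict template fixes the structure, conformance can be checked mechanically. This is a minimal sketch of such a check, assuming the report is plain Markdown with no heading-like lines inside code fences. The name `matches_strict_template` is hypothetical; the section names come from the template above.

```python
# Section headings copied from the strict template, in the required order.
REQUIRED_SECTIONS = ["Executive summary", "Key findings", "Recommendations"]


def matches_strict_template(report: str) -> bool:
    """Hypothetical helper: check the title and section headings of a report."""
    # Assumption: no "#" lines appear inside code fences in the report.
    lines = [line for line in report.splitlines() if line.strip()]
    titles = [line for line in lines if line.startswith("# ")]
    sections = [line[3:].strip() for line in lines if line.startswith("## ")]

    # Exactly one title, and it must be the first non-blank line.
    if len(titles) != 1 or lines[0] != titles[0]:
        return False
    # List equality rejects missing, extra, renamed, and reordered sections.
    return sections == REQUIRED_SECTIONS
```

The sketch covers headings only; it says nothing about the quality of the text under them.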

**For flexible guidance (when adaptation is useful):**

```markdown
## Report structure

Here is a sensible default format, but use your best judgment:

# [Analysis Title]

## Executive summary
[Overview]

## Key findings
[Adapt sections based on what you discover]

## Recommendations
[Tailor to the specific context]

Adjust sections as needed for the specific analysis type.
```
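
With a flexible template, deviating from the default is allowed, so a pass/fail test would be too rigid. One option, sketched here under the assumption that sections are marked by `## ` headings, is to list the deviations for review instead. The name `compare_to_default` and its return keys are hypothetical.

```python
# Default section headings from the flexible template.
DEFAULT_SECTIONS = ["Executive summary", "Key findings", "Recommendations"]


def compare_to_default(report: str) -> dict:
    """Hypothetical helper: list sections omitted from or added to the default."""
    # Assumption: every section starts with a level-2 "## " heading.
    found = [
        line[3:].strip() for line in report.splitlines() if line.startswith("## ")
    ]
    return {
        # Default sections the report left out.
        "omitted": [name for name in DEFAULT_SECTIONS if name not in found],
        # Sections the report introduced for this analysis type.
        "added": [name for name in found if name not in DEFAULT_SECTIONS],
    }
```

Section order is deliberately ignored, since the template invites adaptation.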

## Examples Pattern

For skills where output quality depends on seeing examples, provide input/output pairs:

````markdown
## Commit message format

Generate commit messages following these examples:

**Example 1:**
Input: Added user authentication with JWT tokens
Output:
```
feat(auth): implement JWT-based authentication

Add login endpoint and token validation middleware
```

**Example 2:**
Input: Fixed bug where dates displayed incorrectly in reports
Output:
```
fix(reports): correct date formatting in timezone conversion

Use UTC timestamps consistently across report generation
```

Follow this style: type(scope): brief description, then detailed explanation.
````

Examples show Claude the desired style and level of detail more clearly than descriptions alone.
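
The shape shared by both commit examples can also be written down as a rough check. This is a minimal sketch, assuming lowercase types and scopes and a blank line between the header and the explanation (inferred from the two examples, not stated as rules). The name `follows_commit_style` is hypothetical.

```python
import re

# "type(scope): brief description"
# Assumption: type is lowercase letters; scope is lowercase letters, digits, or hyphens.
HEADER = re.compile(r"[a-z]+\([a-z0-9-]+\): \S.*")


def follows_commit_style(message: str) -> bool:
    """Hypothetical helper: check for a header, a blank line, then an explanation."""
    lines = message.strip().splitlines()
    if len(lines) < 3:
        return False
    return (
        HEADER.fullmatch(lines[0]) is not None  # header line has the expected shape
        and lines[1].strip() == ""  # blank separator line
        and lines[2].strip() != ""  # detailed explanation follows
    )
```

A pattern like this captures only the structure. Tone, verb choice, and level of detail are what the input/output pairs convey.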
