# Workflow Patterns

## Sequential Workflows

For complex tasks, break the work into clear, sequential steps. A numbered overview near the beginning of SKILL.md often helps, because it shows Claude the order of the steps and the script or file each one uses:

```markdown
Filling a PDF form involves these steps:

1. Analyze the form (run analyze_form.py)
2. Create field mapping (edit fields.json)
3. Validate mapping (run validate_fields.py)
4. Fill the form (run fill_form.py)
5. Verify output (run verify_output.py)
```
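Each step in this overview depends on the previous one succeeding, so the scripted steps can also be chained in a small driver. The following is a minimal sketch that passes each script its file arguments and treats a nonzero exit status as failure; `run_steps` and `AFTER_MAPPING` are hypothetical names, not part of the example skill.

```python
import subprocess
import sys


def run_steps(steps):
    """Hypothetical helper: run (label, argv) pairs in order.

    Returns the label of the first step that fails, or None if all succeed.
    """
    for label, argv in steps:
        # Treat a nonzero exit status as a failed step.
        if subprocess.run(argv).returncode != 0:
            return label  # Stop here so later steps never see bad input.
    return None


# Steps 3-5 from the overview, each with its file arguments.
AFTER_MAPPING = [
    ("Validate mapping", [sys.executable, "scripts/validate_fields.py", "fields.json"]),
    ("Fill the form", [sys.executable, "scripts/fill_form.py", "input.pdf", "fields.json", "output.pdf"]),
    ("Verify output", [sys.executable, "scripts/verify_output.py", "output.pdf"]),
]

# Demo with stand-in commands, so it runs without the real scripts.
demo = [
    ("Validate mapping", [sys.executable, "-c", "pass"]),
    ("Fill the form", [sys.executable, "-c", "raise SystemExit(1)"]),
    ("Verify output", [sys.executable, "-c", "pass"]),
]
print(run_steps(demo))  # prints "Fill the form"
```

Step 2 edits `fields.json` rather than running a script, so the chained run starts at step 3. Returning the failing label tells Claude which step to revisit.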

## Conditional Workflows

For tasks with branching logic, guide Claude through each decision point by stating the condition and naming the workflow to follow for each outcome:

```markdown
1. Determine the modification type:
   - **Creating new content?** → Follow "Creation workflow" below
   - **Editing existing content?** → Follow "Editing workflow" below

2. Creation workflow (new content only): [steps]
3. Editing workflow (existing content only): [steps]
```
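The two workflows are alternatives: the decision in step 1 selects exactly one of them. One way to make such a decision mechanical is sketched below, assuming that "editing" means the target file already exists. That criterion, the `choose_workflow` helper, and the file name are illustrative assumptions; a real skill may decide from the user's request instead.

```python
import tempfile
from pathlib import Path


def choose_workflow(target):
    """Hypothetical helper: return the name of the workflow to follow."""
    # Assumption: an existing file means edit, a missing file means create.
    if Path(target).exists():
        return "Editing workflow"
    return "Creation workflow"


# Demo in a temporary directory; "notes.md" is a placeholder name.
with tempfile.TemporaryDirectory() as tmp:
    doc = Path(tmp) / "notes.md"
    print(choose_workflow(doc))  # prints "Creation workflow"
    doc.write_text("draft")
    print(choose_workflow(doc))  # prints "Editing workflow"
```

Returning the same names used in SKILL.md lets Claude match the result directly to the workflow it should follow.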