# Investment Banking Plugin

Investment banking productivity tools for equity research, valuation, presentations, and deal materials.

## Features

- **Deal Materials** - CIMs, teasers, process letters, and buyer lists
- **Presentations** - Strip profiles, pitch decks with branded templates
- **Transaction Support** - Merger models, deal tracking, and data packs

## Installation

```bash
claude --plugin-dir /path/to/investment-banking
```

Alternatively, copy the plugin to your project's `.claude-plugin/` directory.

## Commands

| Command | Description |
|---------|-------------|
| `/one-pager [company]` | One-page strip profile for pitch books |
| `/cim [company]` | Draft a Confidential Information Memorandum |
| `/teaser [company]` | Anonymous one-page company teaser |
| `/buyer-list [company]` | Strategic and financial buyer universe |
| `/merger-model [deal]` | Accretion/dilution M&A analysis |
| `/process-letter [deal]` | Bid instructions and process correspondence |
| `/deal-tracker` | Track live deals, milestones, and action items |

## Skills

### Deal Materials
| Skill | Description |
|-------|-------------|
| **cim-builder** | Draft Confidential Information Memorandums |
| **teaser** | Anonymous one-page company teasers |
| **process-letter** | Bid instructions and process correspondence |
| **buyer-list** | Strategic and financial buyer universe |
| **datapack-builder** | Build data packs from CIMs and filings |

### Presentations
| Skill | Description |
|-------|-------------|
| **strip-profile** | Information-dense company profiles for pitch books |
| **pitch-deck** | Populate pitch deck templates with data |

### Transaction Support
| Skill | Description |
|-------|-------------|
| **merger-model** | Accretion/dilution M&A analysis |
| **deal-tracker** | Track live deals, milestones, and action items |

## Example Workflows

### One-Page Strip Profile
```
/one-pager Target

# Generates:
# - Single-slide company profile built on a PowerPoint template
# - 4 quadrants: Overview, Business, Financials, Ownership
# - Layout that respects the template's margins and branding
```

### CIM Drafting
```
/cim Target

# Generates:
# - Full CIM document with executive summary, business overview,
#   financial analysis, and market positioning
```

### Merger Model
```
/merger-model Acquirer acquiring Target

# Generates:
# - Accretion/dilution analysis
# - Sources and uses, pro forma financials
# - Sensitivity on purchase price and synergies
```
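
To sanity-check the output by hand, the core accretion/dilution arithmetic can be sketched as a comparison of pro forma EPS against the acquirer's standalone EPS. This is a simplified illustration rather than the skill's actual model: the `accretion_pct` helper and every input figure are hypothetical, and it assumes a 50/50 stock and debt funding mix with no fees or purchase accounting adjustments.

```bash
# Hypothetical helper: accretion_pct <purchase-price> <pre-tax-synergies>
# Prints EPS accretion (positive) or dilution (negative) as a percentage.
accretion_pct() {
  awk -v price="$1" -v syn="$2" 'BEGIN {
    # Assumed inputs (illustrative only; amounts in millions except share price)
    acq_ni = 500; acq_shares = 100; acq_px = 100
    tgt_ni = 60
    stock_mix = 0.5; debt_rate = 0.06; tax = 0.25

    new_shares = price * stock_mix / acq_px          # shares issued for the stock portion
    interest   = price * (1 - stock_mix) * debt_rate # pre-tax cost of the new debt

    # Combined net income plus after-tax synergies, less after-tax interest
    pf_ni  = acq_ni + tgt_ni + (syn - interest) * (1 - tax)
    pf_eps = pf_ni / (acq_shares + new_shares)
    sa_eps = acq_ni / acq_shares

    printf "%.2f\n", (pf_eps / sa_eps - 1) * 100
  }'
}

# Small sensitivity grid on purchase price and synergies
for price in 1000 1500; do
  for syn in 0 40; do
    printf 'price=%s synergies=%s accretion=%s%%\n' \
      "$price" "$syn" "$(accretion_pct "$price" "$syn")"
  done
done
```

With these assumed inputs and no synergies, the deal is accretive at a price of 1000 (2.38%) and dilutive at 1500 (-2.09%); adding 40 of synergies at 1500 turns it accretive again (3.49%).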
