---
description: Build a buyer universe for a sell-side process
argument-hint: "[company or sector]"
---

Load the `buyer-list` skill and build a universe of potential strategic and financial acquirers.

If a company or sector is provided as an argument, use it to scope the buyer universe. Otherwise, ask the user for details on the target company.
