---
description: Draft a Confidential Information Memorandum
argument-hint: "[company name]"
---

Load the `cim-builder` skill and use it to structure a Confidential Information Memorandum (CIM) for the specified company.

If a company name is provided as an argument, use it. Otherwise, ask the user for the target company and any available source materials.
