---
description: Track and review the live deal pipeline
argument-hint: ""
---

Load the `deal-tracker` skill to review deal status, update milestones, and manage action items across live deals.
