---
description: Build an accretion/dilution merger model
argument-hint: "[acquirer] acquiring [target]"
---

Load the `merger-model` skill and build a merger consequences analysis.

If the acquirer and target are provided as arguments, use them. Otherwise, ask the user for the deal details.
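
As a rough guide to how deal details feed an accretion/dilution result, here is a minimal sketch of the core earnings per share (EPS) comparison. It is not the `merger-model` skill's own logic: `Deal`, `accretion_dilution`, every field name, and all figures are hypothetical. It assumes the non-stock consideration is funded entirely with new debt, and it ignores fees and purchase accounting adjustments.

```python
from dataclasses import dataclass


@dataclass
class Deal:
    """Hypothetical deal inputs; the names are illustrative assumptions."""
    acquirer_net_income: float
    acquirer_shares: float
    acquirer_share_price: float
    target_net_income: float
    purchase_price: float       # equity value paid for the target
    stock_fraction: float       # share of the price paid in acquirer stock (0 to 1)
    cost_of_debt: float         # pre-tax interest rate on acquisition debt
    tax_rate: float
    pretax_synergies: float = 0.0


def accretion_dilution(deal: Deal) -> float:
    """Return the fractional EPS change: positive is accretive, negative is dilutive."""
    standalone_eps = deal.acquirer_net_income / deal.acquirer_shares

    # The stock portion is paid by issuing shares at the acquirer's current price.
    new_shares = deal.purchase_price * deal.stock_fraction / deal.acquirer_share_price

    # Assumption: the remainder is funded entirely with new debt.
    new_debt = deal.purchase_price * (1 - deal.stock_fraction)

    # Synergies and incremental interest are both tax-effected.
    adjustments = (deal.pretax_synergies - new_debt * deal.cost_of_debt) * (1 - deal.tax_rate)

    pro_forma_income = deal.acquirer_net_income + deal.target_net_income + adjustments
    pro_forma_eps = pro_forma_income / (deal.acquirer_shares + new_shares)
    return pro_forma_eps / standalone_eps - 1


# Made-up figures for illustration only.
example = Deal(
    acquirer_net_income=1000, acquirer_shares=500, acquirer_share_price=40,
    target_net_income=200, purchase_price=3000, stock_fraction=0.5,
    cost_of_debt=0.06, tax_rate=0.25,
)
print(f"{accretion_dilution(example):+.2%}")  # prints +5.35%
```

A useful sanity check: in an all-stock deal with no synergies, this calculation is accretive when the acquirer's P/E exceeds the P/E paid for the target, and dilutive when it is lower.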
