---
description: Create a one-page company strip profile using a branded PPT template
argument-hint: "[company name or ticker]"
---

# One-Pager Strip Profile Command

Create a professional one-page company strip profile for pitch books and deal materials.

## Workflow

### Step 1: Gather Company Information

If a company name or ticker is provided, use it. Otherwise ask:
- "What company would you like to profile?"

### Step 2: Check for Available PPT Template Skills

**First, check for existing `ppt-template` or `brand-guidelines` skills** in the `skills/` directory:

```bash
# Prints matching skill names; no output means no template skills are installed
ls skills/ | grep -E "ppt-template|brand-guidelines"
```

If template skills exist (e.g., `techcorp-ppt-template`, `gs-brand-guidelines`):
1. List the available templates for the user
2. Ask which template to use, or whether they prefer a clean professional format instead
3. Load the selected template skill with `skill: "[template-name]"`

If no template skills exist, ask:
- "Do you have a branded PowerPoint template file to use? If so, provide the path. Otherwise I'll use a clean professional format."
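
A minimal sketch of this branch, assuming each skill is a subdirectory of `skills/`. The helper name `list_templates` is hypothetical; it prints matching skills and uses its exit status to pick between the two paths above.

```bash
# Hypothetical helper: print template skills found in a directory.
# Assumption: one subdirectory per skill.
# Returns 0 if at least one matches, 1 otherwise.
list_templates() {
  local skills_dir="${1:-skills}"
  local status=1 dir name
  for dir in "$skills_dir"/*/; do
    # Skip the unexpanded glob when the directory is empty or missing
    [ -d "$dir" ] || continue
    name="$(basename "$dir")"
    case "$name" in
      *ppt-template*|*brand-guidelines*) echo "$name"; status=0 ;;
    esac
  done
  return "$status"
}

if templates="$(list_templates skills)"; then
  echo "Available templates:"
  printf '%s\n' "$templates" | nl
else
  echo "No template skills found; ask for a template file path."
fi
```

Looping over directories rather than parsing `ls` output means stray files with a matching name are not offered as skills.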

If a template file is provided:
1. Analyze the template structure to identify its slide layouts
2. Use the layout that best fits the one-pager content
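
One way to inspect the template, sketched below: a .pptx file is a ZIP archive, so its layout names, placeholder counts, and slide size can be read from the extracted XML. The helpers `list_layouts` and `slide_size` and the names `template.pptx` and `template_dir` are hypothetical, and the text matching assumes the usual `p:` namespace prefix and `cx` before `cy`.

```bash
# Hypothetical helper: one line per layout (file, name, placeholder count).
# Assumption: the XML uses the usual "p:" prefix.
list_layouts() {
  local dir="$1" f name count
  for f in "$dir"/ppt/slideLayouts/slideLayout*.xml; do
    [ -f "$f" ] || continue
    # The layout name is the name attribute of <p:cSld>
    name="$(grep -o '<p:cSld name="[^"]*"' "$f" | sed 's/.*name="//; s/"$//')"
    # Each <p:ph> element marks one placeholder
    count="$(grep -o '<p:ph[ />]' "$f" | wc -l | tr -d ' ')"
    printf '%s\t%s\t%s placeholders\n' "$(basename "$f")" "${name:-unnamed}" "$count"
  done
}

# Hypothetical helper: print slide width and height in EMU.
# Assumption: cx is written before cy.
slide_size() {
  sed -n 's/.*<p:sldSz cx="\([0-9]*\)" cy="\([0-9]*\)".*/\1 \2/p' "$1/ppt/presentation.xml"
}

# Usage (hypothetical file and directory names):
#   unzip -q -o template.pptx -d template_dir
#   list_layouts template_dir
#   slide_size template_dir
```

At 914400 EMU per inch, a 10" x 7.5" template reports `9144000 6858000`; any other size is worth raising with the user before building the slide.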

### Step 3: Load Strip Profile Skill

Use `skill: "strip-profile"` to build the profile:

1. **Clarify requirements**:
   - Confirm the single-slide (one-pager) format
   - Ask whether there are specific areas to emphasize

2. **Research company data**:
   - Company overview (HQ, founded, employees, leadership)
   - Business description and positioning
   - Key financials (Revenue, EBITDA, margins, growth)
   - Valuation metrics (Market Cap, EV, multiples)
   - Recent developments and news
   - Top shareholders (for public companies)

3. **Create the strip profile**:
   - Use a 4:3 aspect ratio (10" x 7.5")
   - Use a 4-quadrant layout:
     - Top-left: Company Overview (bullets)
     - Top-right: Business & Positioning (bullets)
     - Bottom-left: Key Financials (table)
     - Bottom-right: Stock chart plus top shareholders (public companies), OR Recent News
   - Apply company brand colors
   - Include accent bars on section headers
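
A rough sketch of the quadrant geometry on the 10" x 7.5" slide, in EMU (the unit PowerPoint files use, 914400 per inch). The 0.3" margin, the 3.0" top row at y=0.6", and the 3.5" bottom row at y=3.7" come from the `strip-profile` skill; the helper name `quadrants` is the example's own, and a branded template's own spacing should take precedence.

```bash
# Hypothetical helper: print "name x y width height" in EMU per quadrant.
quadrants() {
  local emu=914400                   # EMU per inch
  local slide_w=$((emu * 10))        # 10"
  local slide_h=$((emu * 15 / 2))    # 7.5"
  local margin=$((emu * 3 / 10))     # 0.3" outer margin
  local top=$((emu * 6 / 10))        # top row starts at y=0.6"
  local top_h=$((emu * 3))           # top row is 3.0" tall
  local bottom=$((emu * 37 / 10))    # bottom row starts at y=3.7"

  # Two equal 4.7" columns; the bottom row runs down to the margin (3.5" tall)
  local w=$(((slide_w - 2 * margin) / 2))
  local bottom_h=$((slide_h - margin - bottom))
  local right=$((margin + w))

  echo "top-left $margin $top $w $top_h"
  echo "top-right $right $top $w $top_h"
  echo "bottom-left $margin $bottom $w $bottom_h"
  echo "bottom-right $right $bottom $w $bottom_h"
}

quadrants
# First line: top-left 274320 548640 4297680 2743200
```

Deriving all four boxes from the same constants keeps the column edges and accent bars aligned when a margin changes.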

### Step 4: Visual Review

After creating the slide:
1. Convert the slide to an image for review
2. Check for overlapping or cut-off text
3. Verify all data is populated (no placeholders)
4. Show the preview to the user for approval
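
One possible way to do the image conversion, assuming LibreOffice (`soffice`) and Poppler (`pdftoppm`) are installed. The helper name `render_preview`, the `preview` output directory, the 150 DPI setting, and the file name `one-pager.pptx` are assumptions.

```bash
# Hypothetical helper: render a one-slide deck to PNG and print the image path.
# Assumption: soffice and pdftoppm are on PATH.
render_preview() {
  local pptx="$1" outdir="${2:-preview}" base
  base="$(basename "$pptx" .pptx)"
  mkdir -p "$outdir" || return 1
  # PPTX to PDF; the PDF keeps the input's base name
  soffice --headless --convert-to pdf --outdir "$outdir" "$pptx" >/dev/null || return 1
  # PDF to PNG; -singlefile writes only the first page, with no page-number suffix
  pdftoppm -png -r 150 -singlefile "$outdir/$base.pdf" "$outdir/$base" || return 1
  echo "$outdir/$base.png"
}

# Usage (hypothetical file name):
#   render_preview one-pager.pptx
```

LibreOffice substitutes fonts it does not have, so line breaks in the preview may differ from PowerPoint when the template uses brand fonts.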

### Step 5: Deliver Output

Provide:
1. **PowerPoint file** (.pptx) - the one-pager
2. **Image preview** - for quick review
3. **Summary** of key data points included

## One-Pager Layout Reference

```
┌─────────────────────────────────────────────────────────────────┐
│ Company Name (TICKER)                                    [Logo] │
├────────────────────────────┬────────────────────────────────────┤
│ COMPANY OVERVIEW           │ BUSINESS & POSITIONING             │
│ • HQ, Founded, Employees   │ • Core business description        │
│ • CEO, CFO                 │ • Key products/services            │
│ • Market cap, industry     │ • Competitive positioning          │
│ • Key stats                │ • Growth drivers                   │
├────────────────────────────┼────────────────────────────────────┤
│ KEY FINANCIALS             │ STOCK PERFORMANCE / OWNERSHIP      │
│ ┌──────────┬──────┬──────┐ │ [1Y Stock Chart]                   │
│ │ Metric   │ FY24 │ FY25E│ │                                    │
│ │ Rev      │ $XXB │ $XXB │ │ Top Shareholders:                  │
│ │ EBITDA   │ $XXB │ $XXB │ │ • Vanguard: X.X%                   │
│ │ Margin   │ XX%  │ XX%  │ │ • BlackRock: X.X%                  │
│ │ EV/EBITDA│ XXx  │ XXx  │ │ • State Street: X.X%               │
│ └──────────┴──────┴──────┘ │                                    │
└────────────────────────────┴────────────────────────────────────┘
Source: Company filings, FactSet
```
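
A minimal sketch of how the derived rows in the Key Financials table could be computed, assuming "Margin" means EBITDA margin and using a simplified EV (market cap plus debt minus cash, ignoring preferred stock and minority interest). The helper name `key_metrics` is hypothetical and the sample inputs are made-up figures in $B, not company data.

```bash
# Hypothetical helper. Arguments in $B: revenue EBITDA market_cap debt cash
key_metrics() {
  LC_ALL=C awk -v rev="$1" -v ebitda="$2" -v mcap="$3" -v debt="$4" -v cash="$5" 'BEGIN {
    # Assumption: simplified EV, no preferred stock or minority interest
    ev = mcap + debt - cash
    printf "EV: $%.1fB\n", ev

    # Assumption: Margin is EBITDA divided by revenue
    if (rev > 0) printf "Margin: %.1f%%\n", 100 * ebitda / rev
    else print "Margin: NM"

    # A multiple on zero or negative EBITDA is shown as not meaningful
    if (ebitda > 0) printf "EV/EBITDA: %.1fx\n", ev / ebitda
    else print "EV/EBITDA: NM"
  }'
}

# Made-up inputs for illustration only
key_metrics 50 12.5 140 20 10
# EV: $150.0B
# Margin: 25.0%
# EV/EBITDA: 12.0x
```

Run it once per column (FY24 and FY25E), changing revenue and EBITDA while holding the EV inputs fixed.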

## Quality Checklist

Before delivery:
- [ ] All 4 quadrants populated with real data
- [ ] No placeholder text remaining
- [ ] Company brand colors applied
- [ ] Accent bars on all section headers
- [ ] Financial table properly formatted
- [ ] Sources cited at bottom
- [ ] No text overflow or cutoff
- [ ] Meets investment banking quality standards (GS/MS/JPM level)
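
The placeholder and source items on this checklist can be partly automated. A minimal sketch, assuming the one-pager is `ppt/slides/slide1.xml` inside the .pptx and that leftover placeholders look like those in the layout reference; the helpers `slide_text`, `find_placeholders`, and `has_source` and the file name `one-pager.pptx` are hypothetical.

```bash
# Hypothetical helper: read slide XML on stdin, print one text run per line.
slide_text() {
  grep -oE '<a:t>[^<]*</a:t>' | sed -E 's#</?a:t>##g'
}

# Hypothetical helper: print leftover placeholders; returns 0 if any are found.
# Assumption: patterns mirror the layout reference ($XXB, XX%, XXx, X.X%, ...).
find_placeholders() {
  slide_text | grep -E 'XX[B%x]|X\.X%|\[(Logo|1Y Stock Chart)\]|TICKER'
}

# Hypothetical helper: returns 0 if a text run starts with "Source:".
has_source() {
  slide_text | grep -q '^Source:'
}

# Usage (hypothetical file name):
#   unzip -p one-pager.pptx ppt/slides/slide1.xml | find_placeholders
#   unzip -p one-pager.pptx ppt/slides/slide1.xml | has_source || echo "No source line"
```

PowerPoint can split a string across several text runs, and chart data lives in separate files, so this check supplements the visual review rather than replacing it.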
