---
description: Draft a process letter or bid instructions
argument-hint: "[IOI or final bid]"
---

Load the `process-letter` skill and draft process correspondence.

If the user specifies a letter type (IOI, final bid, or management meeting invite), draft that type. Otherwise, ask the user what stage the process is in.
