---
description: Draft an anonymous one-page teaser
argument-hint: "[company name]"
---

Load the `teaser` skill and draft a blind (anonymous) one-page teaser for the specified company.

If a company name is provided, use it to identify the subject company, but keep the name out of the teaser itself. Otherwise, ask the user for the company details to anonymize.
