---
name: buyer-list
description: Build and organize a universe of potential acquirers for sell-side M&A processes. Identifies strategic and financial buyers, assesses fit, and prioritizes outreach. Use when preparing for a sell-side mandate, building a buyer universe, or evaluating potential partners. Triggers on "buyer list", "buyer universe", "potential acquirers", "who would buy this", "strategic buyers", or "financial sponsors".
---

# Buyer List

## Workflow

### Step 1: Understand the Target

- Company description, sector, and business model
- Revenue, EBITDA, and growth profile
- Key assets and capabilities (IP, customer relationships, geographic footprint, team)
- Expected valuation range
- Seller preferences (strategic vs. financial, management continuity, timeline)

### Step 2: Strategic Buyers

Identify strategic acquirers across categories:

**Direct Competitors**
- Companies in the same space that would gain market share
- Rationale: Revenue synergies, competitor elimination, scale

**Adjacent Players**
- Companies in adjacent markets that could expand into the target's space
- Rationale: Product extension, cross-sell, new market entry

**Vertical Integrators**
- Customers or suppliers that could integrate vertically
- Rationale: Supply chain control, margin capture, strategic lock-in

**Platform Builders**
- Large companies building a platform in the space through M&A
- Rationale: Tuck-in acquisition, filling a capability gap

For each strategic buyer, assess:

| Buyer | Sector | Revenue | Strategic Fit | Financial Capacity | M&A Track Record | Likelihood | Priority |
|-------|--------|---------|--------------|-------------------|------------------|------------|----------|
| | | | High/Med/Low | | Active/Moderate/None | | A/B/C |
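
The Financial Capacity column can be filled with a rough affordability check. This is a minimal sketch, assuming an all-cash deal funded from cash on hand plus new debt. The `StrategicBuyer` record, the 3.5x leverage cap, the coverage cutoffs, and the sample figures are all hypothetical.

```python
from dataclasses import dataclass


@dataclass
class StrategicBuyer:
    """Hypothetical record; all amounts use the same currency unit."""
    name: str
    cash: float
    debt: float
    ebitda: float


def capacity_rating(buyer: StrategicBuyer, target_ev: float,
                    target_ebitda: float, max_leverage: float = 3.5) -> str:
    """Rate the ability to fund target_ev. Cap and cutoffs are assumptions."""
    # Gross debt the combined company could carry at the assumed cap.
    debt_ceiling = max_leverage * (buyer.ebitda + target_ebitda)
    # New borrowing available; zero if the buyer is already above the cap.
    headroom = max(debt_ceiling - buyer.debt, 0.0)
    coverage = (buyer.cash + headroom) / target_ev
    if coverage >= 1.5:  # assumed cutoff: comfortable cushion
        return "High"
    if coverage >= 1.0:  # assumed cutoff: covers the price with little cushion
        return "Med"
    return "Low"


# Hypothetical figures: (200 + 3.5 * 350 - 600) / 500 = 1.65x coverage.
buyer = StrategicBuyer("Buyer A", cash=200, debt=600, ebitda=300)
print(capacity_rating(buyer, target_ev=500, target_ebitda=50))  # High
```

The check ignores stock consideration, so a listed buyer rated Low may still be able to pay with shares.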

### Step 3: Financial Sponsors

Identify PE/financial buyers:

**Platform Investors**
- Sponsors looking for a new platform in this sector
- Criteria: Fund size, sector focus, deal size range

**Add-on Buyers**
- Sponsors with existing portfolio companies that could acquire the target as a bolt-on
- Identify the specific portfolio company and synergy rationale

**Growth Equity**
- Investors suited to earlier-stage or high-growth targets
- Note whether each investor prefers a minority or a majority stake

For each sponsor, assess:

| Sponsor | Fund Size | Sector Focus | Portfolio Overlap | Recent Activity | Priority |
|---------|-----------|-------------|-------------------|-----------------|----------|
| | | | | | A/B/C |
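
Fund size matters because it bounds the equity check a sponsor can write. A minimal sketch of that screen for platform investors follows. The `fund_size_fit` helper, the 50% equity share, the 3% to 15% band, and the sample figures are hypothetical and should be replaced with each fund's actual limits where known.

```python
def fund_size_fit(fund_size: float, target_ev: float,
                  equity_share: float = 0.5,
                  min_pct: float = 0.03, max_pct: float = 0.15) -> str:
    """Compare the implied equity check with the fund (hypothetical helper).

    All default parameter values are illustrative assumptions.
    """
    equity_check = target_ev * equity_share  # portion not funded with debt
    pct_of_fund = equity_check / fund_size
    if pct_of_fund > max_pct:
        return "too large"  # above the assumed concentration limit
    if pct_of_fund < min_pct:
        return "too small"  # below the assumed minimum check size
    return "fits"


# Hypothetical figures: a 250 check is 12.5% of a 2,000 fund.
print(fund_size_fit(fund_size=2000, target_ev=500))  # fits
```

The lower bound is less relevant for add-on buyers, since a bolt-on is bought through the existing portfolio company.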

### Step 4: Prioritization

Tier the buyer list:

- **Tier 1 (5-10 buyers)**: Highest strategic fit, proven acquirers, clear rationale; contact first
- **Tier 2 (10-15 buyers)**: Good fit but a less obvious rationale; contact in the second wave
- **Tier 3 (10-20 buyers)**: Possible but lower probability; contact if the process needs broadening
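
One way to produce a first-pass tiering is a weighted score with a cap per tier. In this sketch the caps come from the upper end of the tier sizes above. The weights, score floors, field names, the High/Med/Low scale for likelihood, and the sample buyers are assumptions.

```python
# Assumed point values for the qualitative ratings.
LEVEL = {"High": 3, "Med": 2, "Low": 1}
TRACK = {"Active": 3, "Moderate": 2, "None": 1}

# tier -> (assumed minimum score, maximum number of buyers)
TIERS = {1: (26, 10), 2: (18, 15), 3: (10, 20)}


def score(buyer: dict) -> int:
    """Weighted score from 10 to 30; the 5/2/3 weights are assumptions."""
    return (5 * LEVEL[buyer["fit"]]
            + 2 * TRACK[buyer["track_record"]]
            + 3 * LEVEL[buyer["likelihood"]])


def assign_tiers(buyers: list) -> dict:
    """Map each name to the best tier it qualifies for that still has room."""
    counts = dict.fromkeys(TIERS, 0)
    result = {}
    # Highest score first; ties are broken by name for a stable order.
    for buyer in sorted(buyers, key=lambda b: (-score(b), b["name"])):
        result[buyer["name"]] = None  # stays None if no eligible tier has room
        for tier, (floor, cap) in TIERS.items():
            if score(buyer) >= floor and counts[tier] < cap:
                counts[tier] += 1
                result[buyer["name"]] = tier
                break
    return result


# Hypothetical buyers scoring 30, 23, and 13.
sample = [
    {"name": "Buyer A", "fit": "High", "track_record": "Active", "likelihood": "High"},
    {"name": "Buyer B", "fit": "Med", "track_record": "Moderate", "likelihood": "High"},
    {"name": "Buyer C", "fit": "Low", "track_record": "None", "likelihood": "Med"},
]
print(assign_tiers(sample))  # {'Buyer A': 1, 'Buyer B': 2, 'Buyer C': 3}
```

Treat the result as a starting point and override it with deal-team judgment and seller preferences.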

### Step 5: Contact Mapping

For each Tier 1 buyer, record:
- Key decision-maker (CEO, Corp Dev head, Partner)
- Relationship status (existing relationship, cold outreach, need introduction)
- Known preferences or constraints (size, geography, structure)
- Best approach channel
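
Before outreach starts, a completeness check can show which Tier 1 contact maps still have gaps. This is a small sketch in which the field names, the `contact_gaps` helper, and the sample records are hypothetical.

```python
# Hypothetical field names, one per contact-mapping item.
REQUIRED = ("decision_maker", "relationship", "constraints", "channel")


def contact_gaps(buyers: list) -> dict:
    """Return the missing or empty fields for each incomplete Tier 1 buyer."""
    gaps = {}
    for buyer in buyers:
        if buyer.get("tier") != 1:
            continue  # contact mapping is only required for Tier 1
        missing = [field for field in REQUIRED if not buyer.get(field)]
        if missing:
            gaps[buyer["name"]] = missing
    return gaps


# Hypothetical records.
contacts = [
    {"name": "Buyer A", "tier": 1, "decision_maker": "Corp Dev head",
     "relationship": "need introduction", "constraints": "majority only",
     "channel": ""},
    {"name": "Buyer B", "tier": 2},
]
print(contact_gaps(contacts))  # {'Buyer A': ['channel']}
```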

### Step 6: Output

- Excel workbook with:
  - Strategic buyers tab (sorted by tier)
  - Financial sponsors tab (sorted by tier)
  - Contact mapping for Tier 1
  - Summary statistics (total buyers by tier, by type)
- One-page buyer universe summary for the engagement letter or pitch
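
The four workbook tabs can all be derived from one master list. The sketch below only assembles the rows and leaves the Excel writer unspecified. The tab names, field names, `build_tabs` helper, and sample buyers are assumptions.

```python
from collections import Counter


def build_tabs(buyers: list) -> dict:
    """Split a master list into rows per tab (hypothetical helper and fields)."""
    ordered = sorted(buyers, key=lambda b: (b["tier"], b["name"]))
    by_tier = Counter(b["tier"] for b in buyers)
    by_type = Counter(b["type"] for b in buyers)
    # Summary rows are (grouping, value, count).
    summary = [("tier", tier, n) for tier, n in sorted(by_tier.items())]
    summary += [("type", kind, n) for kind, n in sorted(by_type.items())]
    return {
        "Strategic Buyers": [b for b in ordered if b["type"] == "strategic"],
        "Financial Sponsors": [b for b in ordered if b["type"] == "sponsor"],
        "Contact Mapping": [b for b in ordered if b["tier"] == 1],
        "Summary": summary,
    }


# Hypothetical master list.
master = [
    {"name": "Buyer B", "type": "strategic", "tier": 2},
    {"name": "Buyer A", "type": "strategic", "tier": 1},
    {"name": "Fund C", "type": "sponsor", "tier": 1},
]
tabs = build_tabs(master)
print([b["name"] for b in tabs["Strategic Buyers"]])  # ['Buyer A', 'Buyer B']
```

Deriving every tab from a single list keeps the summary counts consistent when a buyer changes tier.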

## Important Notes

- Quality over quantity: a focused list of 30-40 well-researched buyers beats a list of 200 names
- Research recent M&A activity: a buyer that just closed a deal in the space may be hungry for more or tapped out, so establish which
- Check direct competitors for antitrust concerns and flag any that might face regulatory scrutiny
- For financial sponsors, check fund vintage and deployment pace: a fund nearing the end of its investment period may be more motivated to deploy
- Always ask the seller if there are buyers they want included or excluded
- Update the list as the process progresses, moving buyers between tiers based on feedback
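
For the antitrust check on direct competitors, one common first screen is the Herfindahl-Hirschman Index (HHI), the sum of squared market shares. This sketch assumes the relevant market is already defined. The default thresholds follow the 2023 US Merger Guidelines and should be verified for the deal's jurisdiction, and the `hhi_screen` helper and sample shares are hypothetical.

```python
def hhi_screen(shares: dict, buyer: str, target: str,
               post_threshold: float = 1800,
               delta_threshold: float = 100) -> tuple:
    """Return (post-deal HHI, change in HHI, flag). Shares are in percent.

    Hypothetical helper; the default thresholds are assumptions to verify.
    """
    pre = sum(share ** 2 for share in shares.values())
    # Merging shares a and b adds (a + b)^2 - a^2 - b^2 = 2ab.
    delta = 2 * shares[buyer] * shares[target]
    post = pre + delta
    return post, delta, post > post_threshold and delta > delta_threshold


# Hypothetical market shares summing to 100.
market = {"Firm W": 30, "Buyer": 20, "Firm X": 15, "Target": 10, "Firm Y": 25}
print(hhi_screen(market, "Buyer", "Target"))  # (2650, 400, True)
```

A flag here marks a buyer for review by antitrust counsel rather than for removal from the list.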
