---
name: cim-builder
description: Structure and draft a Confidential Information Memorandum for sell-side M&A processes. Organizes company information into a professional, investor-ready document with consistent formatting and narrative flow. Use when preparing sell-side materials, drafting a CIM, or organizing company data for a sale process. Triggers on "CIM", "confidential information memorandum", "offering memorandum", "info memo", "draft CIM", or "sell-side materials".
---

# CIM Builder

## Workflow

### Step 1: Gather Source Materials

Ask for whichever of these inputs are available:
- Management presentations
- Historical financials (3-5 years)
- Budget/forecast
- Company website and marketing materials
- Customer data (anonymized if needed)
- Org chart
- Prior presentations or board decks
- Quality of earnings report (if available)

### Step 2: CIM Structure

Standard CIM table of contents:

**I. Executive Summary** (2-3 pages)
- Company overview: what the company does and why it wins
- Investment highlights (5-7 key selling points)
- Financial summary: headline revenue, EBITDA, growth, and margins
- Transaction overview: what is being sold and the indicative timeline
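
The headline figures in the financial summary can be derived directly from the historical financials. A minimal sketch, assuming consecutive fiscal years and the same currency unit throughout; `headline_metrics` and all numbers are hypothetical.

```python
def headline_metrics(revenue: dict[int, float], ebitda: dict[int, float]) -> dict[int, dict]:
    """Hypothetical helper: revenue, EBITDA, YoY growth, and margin per fiscal year."""
    rows = {}
    prior = None
    for year in sorted(revenue):  # assumes consecutive fiscal years
        rev = revenue[year]
        rows[year] = {
            "revenue": rev,
            "ebitda": ebitda[year],
            # The first year has no prior period, so growth is undefined
            "growth": None if prior is None else rev / prior - 1,
            "margin": ebitda[year] / rev,
        }
        prior = rev
    return rows


# Illustrative inputs in $ millions, not real company data
summary = headline_metrics({2023: 80.0, 2024: 100.0}, {2023: 12.0, 2024: 18.0})
latest = summary[2024]
print(f"Growth {latest['growth']:.1%}, margin {latest['margin']:.1%}")  # Growth 25.0%, margin 18.0%
```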

**II. Company Overview** (3-5 pages)
- History and founding story
- Mission and value proposition
- Products and services description
- Business model and revenue streams
- Key differentiators and competitive advantages

**III. Industry Overview** (3-5 pages)
- Market size and growth dynamics: total addressable, serviceable addressable, and serviceable obtainable market (TAM/SAM/SOM)
- Key industry trends and tailwinds
- Competitive landscape
- Regulatory environment
- Barriers to entry
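
One common way to size the market is to build TAM bottom-up and then narrow it to SAM and SOM. A minimal sketch, assuming a single average spend per account; `market_size`, its parameters, and the inputs are hypothetical placeholders for sourced market data.

```python
def market_size(accounts: int, annual_spend: float,
                serviceable_share: float, obtainable_share: float) -> dict[str, float]:
    """Hypothetical helper: bottom-up TAM narrowed to SAM and SOM."""
    tam = accounts * annual_spend      # every potential buyer at average spend
    sam = tam * serviceable_share      # portion the current offering can serve
    som = sam * obtainable_share       # portion of SAM the company can realistically win
    return {"TAM": tam, "SAM": sam, "SOM": som}


# Illustrative assumptions, not real market data
sizes = market_size(accounts=50_000, annual_spend=40_000,
                    serviceable_share=0.30, obtainable_share=0.10)
for name, value in sizes.items():
    print(f"{name}: ${value / 1e6:,.0f}M")  # TAM: $2,000M, SAM: $600M, SOM: $60M (one per line)
```

Showing each input next to its source lets buyers test the shares rather than take the headline number on trust.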

**IV. Growth Opportunities** (2-3 pages)
- Organic growth levers (new products, markets, pricing)
- M&A / add-on opportunities
- Operational improvements
- Technology investments
- White space analysis (customers, geographies, or products not yet served)

**V. Customers & Sales** (3-5 pages)
- Customer overview (number, segments, geography)
- Top customer analysis (anonymized until a letter of intent, or LOI, is signed)
- Customer concentration and retention metrics
- Sales process and go-to-market strategy
- Pipeline and backlog
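
Concentration and retention metrics can be computed from revenue by customer for two consecutive periods. A minimal sketch using common definitions of logo, gross revenue, and net revenue retention (companies define these differently, so confirm with management); the function names, customer IDs, and figures are hypothetical.

```python
def top_n_share(revenue: dict[str, float], n: int) -> float:
    """Hypothetical helper: share of total revenue from the n largest customers."""
    top = sorted(revenue.values(), reverse=True)[:n]
    return sum(top) / sum(revenue.values())


def retention(prior: dict[str, float], current: dict[str, float]) -> dict[str, float]:
    """Hypothetical helper: retention of the prior-period cohort (new customers excluded)."""
    base = sum(prior.values())
    kept = [c for c in prior if current.get(c, 0) > 0]
    return {
        "logo": len(kept) / len(prior),
        # Gross retention caps each customer at prior spend, so upsell is ignored
        "gross": sum(min(rev, current.get(c, 0)) for c, rev in prior.items()) / base,
        # Net retention counts upsell as well as downsell and churn
        "net": sum(current.get(c, 0) for c in prior) / base,
    }


# Illustrative revenue in $ millions: c3 churned, c4 is new
prior = {"c1": 50.0, "c2": 30.0, "c3": 20.0}
current = {"c1": 60.0, "c2": 25.0, "c4": 15.0}
metrics = retention(prior, current)
print(f"Top 2 share: {top_n_share(current, 2):.0%}")  # Top 2 share: 85%
print(f"Gross {metrics['gross']:.0%}, net {metrics['net']:.0%}")  # Gross 75%, net 85%
```

State the definition used next to each metric, since gross and net retention can differ widely for the same cohort.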

**VI. Operations** (2-3 pages)
- Organizational structure
- Key personnel
- Facilities and geographic footprint
- Technology and systems
- Supply chain / vendor relationships

**VII. Financial Overview** (5-8 pages)
- Historical income statement (3-5 years)
- Revenue analysis by segment, geography, and customer type
- EBITDA bridge and margin analysis
- Balance sheet overview
- Cash flow summary
- Capital expenditure history
- Working capital analysis
- Management forecast / budget (if included)
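
The EBITDA bridge and working capital analysis both reduce to simple arithmetic that should tie out to the statements. A minimal sketch of a year-over-year bridge, assuming costs exclude depreciation and amortization and working capital excludes cash and debt; `PnL`, the helper names, and the figures are hypothetical.

```python
from dataclasses import dataclass
from math import isclose


@dataclass
class PnL:
    """Hypothetical simplified P&L; cogs and opex are assumed to exclude D&A."""
    revenue: float
    cogs: float
    opex: float

    @property
    def ebitda(self) -> float:
        return self.revenue - self.cogs - self.opex


def ebitda_bridge(prior: PnL, current: PnL) -> dict[str, float]:
    """Walk prior EBITDA to current EBITDA; cost increases appear as negative steps."""
    steps = {
        "Revenue": current.revenue - prior.revenue,
        "COGS": prior.cogs - current.cogs,
        "Opex": prior.opex - current.opex,
    }
    if not isclose(prior.ebitda + sum(steps.values()), current.ebitda, abs_tol=1e-9):
        raise ValueError("bridge does not tie to current EBITDA")
    return {"Prior EBITDA": prior.ebitda, **steps, "Current EBITDA": current.ebitda}


def net_working_capital(receivables: float, inventory: float,
                        payables: float, accrued: float) -> float:
    """Operating current assets less operating current liabilities (assumed cash-free, debt-free)."""
    return receivables + inventory - payables - accrued


# Illustrative figures in $ millions
fy23, fy24 = PnL(90.0, 50.0, 25.0), PnL(100.0, 54.0, 28.0)
bridge = ebitda_bridge(fy23, fy24)  # 15.0 + 10.0 - 4.0 - 3.0 = 18.0
nwc = net_working_capital(14.0, 9.0, 8.0, 3.0)
print(f"NWC {nwc:.1f} ({nwc / fy24.revenue:.0%} of revenue)")  # NWC 12.0 (12% of revenue)
```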

**VIII. Appendix**
- Detailed financial statements
- Customer list (anonymized)
- Product catalog
- Management bios
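
The anonymized customer list needs labels that stay consistent wherever a customer appears in the CIM. A minimal sketch that ranks customers by revenue and keeps the name-to-label key separate; `anonymize`, the label format, and the sample names are hypothetical.

```python
def anonymize(revenue: dict[str, float]) -> tuple[list[tuple[str, float]], dict[str, str]]:
    """Hypothetical helper: return (buyer-facing rows, internal name-to-label key)."""
    # Largest customer first; ties break on name so repeated runs give the same labels
    ranked = sorted(revenue.items(), key=lambda item: (-item[1], item[0]))
    key = {name: f"Customer {rank}" for rank, (name, _) in enumerate(ranked, start=1)}
    rows = [(key[name], amount) for name, amount in ranked]
    return rows, key


# Made-up names and revenue in $ millions
rows, key = anonymize({"Beta Co": 25.0, "Alpha Co": 60.0, "Gamma Co": 15.0})
print(rows)  # [('Customer 1', 60.0), ('Customer 2', 25.0), ('Customer 3', 15.0)]
```

Only the rows belong in the document; build the key once and reuse it across exhibits.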

### Step 3: Drafting Guidelines

- **Tone**: Professional, factual, compelling but not hyperbolic
- **Narrative**: Tell a story that explains why this business is attractive, defensible, and positioned for growth
- **Data-driven**: Support every claim with data. For example, replace "Strong growth" with "Revenue grew at a 15% CAGR from 2021 to 2024"
- **Visuals**: Charts and graphs for financial trends, market size, competitive positioning
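- **Length**: 40-60 pages in total (the page ranges in Step 2 sum to 20-32 pages before the appendix). Include enough detail to inform first-round bids, but keep it short enough that buyers will read it
- **Confidentiality**: Include a disclaimer page. Anonymize sensitive customer data unless the seller approves its disclosure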
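
A CAGR claim like the one in the data-driven guideline is easy to misstate because 2021 to 2024 covers four fiscal years but only three growth periods. A minimal sketch of the calculation; `cagr` and the revenue figures are hypothetical, chosen only to reproduce a 15% result.

```python
def cagr(start_value: float, end_value: float, start_year: int, end_year: int) -> float:
    """Hypothetical helper: compound annual growth rate between two fiscal years."""
    periods = end_year - start_year  # 2021 to 2024 is three periods, not four
    if periods <= 0 or start_value <= 0 or end_value <= 0:
        raise ValueError("CAGR needs positive values and end_year > start_year")
    return (end_value / start_value) ** (1 / periods) - 1


# Illustrative revenue in $ millions
rate = cagr(100.0, 152.1, 2021, 2024)
claim = f"Revenue grew at a {rate:.0%} CAGR from 2021 to 2024"
print(claim)  # Revenue grew at a 15% CAGR from 2021 to 2024
```

Using four periods by mistake would report roughly 11% for the same figures.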

### Step 4: Output

- Word document (.docx) with professional formatting
- Separate Excel appendix with detailed financials
- Charts and exhibits embedded in the document

## Important Notes

- The CIM is a sales document: lead with strengths, but don't hide material issues (buyers will find them in diligence)
- Investment highlights should address the three things every buyer cares about: growth potential, margin profile, and defensibility
- Clearly label and explain every normalization and pro forma adjustment to the financials
- Work with legal on the confidentiality disclaimer and any regulatory disclosures
- Have management review the draft for factual accuracy before distribution
- The CIM shapes buyers' valuation expectations, so make sure the narrative supports the price the seller is seeking
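
The notes on adjustments and valuation are linked, because the implied multiple depends on which EBITDA figure is used. A minimal sketch that labels each adjustment and shows the EV/EBITDA multiple at each level; `Adjustment`, the two category names, and all amounts are hypothetical.

```python
from dataclasses import dataclass


@dataclass
class Adjustment:
    """Hypothetical record: every adjustment carries a label and a category."""
    label: str
    amount: float  # positive increases EBITDA, negative reduces it
    kind: str      # assumed categories: "normalization" or "pro forma"


def ebitda_levels(reported: float, adjustments: list[Adjustment]) -> dict[str, float]:
    """Step from reported to adjusted EBITDA, then to pro forma adjusted EBITDA."""
    adjusted = reported + sum(a.amount for a in adjustments if a.kind == "normalization")
    pro_forma = adjusted + sum(a.amount for a in adjustments if a.kind == "pro forma")
    return {"Reported": reported, "Adjusted": adjusted, "Pro forma adjusted": pro_forma}


# Illustrative figures in $ millions
items = [
    Adjustment("Non-recurring legal fees", 1.2, "normalization"),
    Adjustment("Owner compensation above market", 0.5, "normalization"),
    Adjustment("One-time gain on asset sale", -0.3, "normalization"),
    Adjustment("Full-year impact of add-on acquisition", 0.6, "pro forma"),
]
levels = ebitda_levels(18.0, items)
enterprise_value = 160.0  # assumed valuation target
for name, ebitda in levels.items():
    # Reported: 18.0 (8.9x), Adjusted: 19.4 (8.2x), Pro forma adjusted: 20.0 (8.0x)
    print(f"{name}: {ebitda:.1f} ({enterprise_value / ebitda:.1f}x)")
```

Keeping the two categories separate lets a buyer accept the normalizations while discounting the pro forma items.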
