---
name: datapack-builder
description: Build professional financial services data packs from various sources including CIMs, offering memorandums, SEC filings, web search, or MCP servers. Extract, normalize, and standardize financial data into investment committee-ready Excel workbooks with consistent structure, proper formatting, and documented assumptions. Use for M&A due diligence, private equity analysis, investment committee materials, and standardizing financial reporting across portfolio companies. Do not use for simple financial calculations or working with already-completed data packs.
---

# Financial Data Pack Builder

Build professional, standardized financial data packs for private equity, investment banking, and asset management. Transform financial data from CIMs, offering memorandums, SEC filings, web search, or MCP server access into polished Excel workbooks ready for investment committee review.

**Important:** Use the xlsx skill for all Excel file creation and manipulation throughout this workflow.

## CRITICAL SUCCESS FACTORS

Every data pack must achieve these standards. Failure on any point makes the deliverable unusable.

### 1. Data Accuracy (Zero Tolerance for Errors)
- Trace every number to its source document with a page reference
- Use formulas for every calculation (hardcode only source inputs, never calculated values)
- Cross-check subtotals and totals for internal consistency
- Verify balance sheet balances: Assets = Liabilities + Equity
- Confirm cash flow ties to balance sheet changes

### 2. ESSENTIAL RULES

**RULE 1: Financial data (measuring money) → Currency format with $**
Triggers: Revenue, Sales, Income, EBITDA, Profit, Loss, Cost, Expense, Cash, Debt, Assets, Liabilities, Equity, Capex
Format: $#,##0.0 for millions, $#,##0 for thousands
Negatives: $(123.0) NOT -$123

**RULE 2: Operational data (counting things) → Number format, NO $**
Triggers: Units, Stores, Locations, Employees, Customers, Square Feet, Properties, Headcount
Format: #,##0 with commas
Negatives: (123), consistent with the rest of the table

**RULE 3: Percentages (rates and ratios) → Percentage format**
Triggers: Margin, Growth, Rate, Percentage, Yield, Return, Utilization, Occupancy
Format: 0.0% for one decimal place
Display: 15.0% NOT 0.15

**RULE 4: Years → Text format to prevent comma insertion**
Format: Text, or a custom format with no thousands separator, so 2024 never displays as 2,024
Display: 2020, 2021, 2022, 2023A, 2024E

**RULE 5: When context is mixed, each metric gets its own appropriate format**
Example:
```
Segment Analysis, 2022, 2023, 2024
Retail Revenue, $50.0, $55.0, $60.0
  Stores, 100, 110, 120
  Revenue per Store, $0.5, $0.5, $0.5
```
Revenue and revenue per store use $; the store count uses number format.

**RULE 6: Use formulas for all calculations → Never hardcode calculated values**
All subtotals, totals, ratios, and derived metrics must be formula-based, not hardcoded values. This ensures accuracy and allows for dynamic updates.
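
RULES 1-4 can be collected into one lookup table so every tab uses the same format codes. This is a minimal sketch: the key names, the negative sections of the format codes, and the `preview` helper are assumptions, and `preview` only approximates what Excel would display.

```python
# Assumed Excel format codes, written as "positive;negative" sections.
# "_)" pads positives by the width of ")" so digits line up with negatives.
NUMBER_FORMATS = {
    "currency_mm": "$#,##0.0_);$(#,##0.0)",  # RULE 1, millions
    "currency_k": "$#,##0_);$(#,##0)",       # RULE 1, thousands
    "count": "#,##0_);(#,##0)",              # RULE 2, no $
    "percent": "0.0%_);(0.0%)",              # RULE 3
    "year": "@",                             # RULE 4, text
}


def preview(value, kind):
    """Hypothetical helper: approximate the displayed text for a value."""
    if kind == "year":
        return str(value)  # text, so no thousands separator
    patterns = {
        "currency_mm": "{:,.1f}",
        "currency_k": "{:,.0f}",
        "count": "{:,.0f}",
        "percent": "{:.1%}",
    }
    body = patterns[kind].format(abs(value))
    if value < 0:
        body = f"({body})"  # parentheses instead of a minus sign
    return f"${body}" if kind.startswith("currency") else body


print(preview(-123, "currency_mm"))  # $(123.0)
print(preview(0.15, "percent"))      # 15.0%
```

Store the raw number in the cell and let the format code control display; formatted strings would break formulas that reference the cell.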

### 3. Professional Presentation Standards

**Formatting Standards:**

**Color Scheme - Two Layers:**

**Layer 1: Font Colors (MANDATORY from xlsx skill)**
- **Blue text (RGB: 0,0,255)**: ALL hardcoded inputs (historical data, assumptions), NOT normal text
- **Black text (RGB: 0,0,0)**: ALL formulas and calculations
- **Green text (RGB: 0,128,0)**: Links to other sheets

**Layer 2: Fill Colors (Optional for enhanced presentation)**
- Fill colors are optional and should only be applied if requested by the user or if enhancing presentation
- If the user requests colors or professional formatting, use this standard scheme:
  - **Section headers**: Dark blue (RGB: 68,114,196) background with white text
  - **Sub-headers/column headers**: Light blue (RGB: 217,225,242) background with black text
  - **Input cells**: Light green/cream (RGB: 226,239,218) background with blue text
  - **Calculated cells**: White background with black text
- Users can override with custom brand colors if specified

**How the layers work together (if fill colors are used):**
- Input cell: Blue text + light green fill = "User-entered data"
- Formula cell: Black text + white background = "Calculated value"
- Sheet link: Green text + white background = "Reference from another tab"

**Font color tells you WHAT the value is (input, formula, or link). Fill color (if used) tells you WHERE it sits (header, input area, or calculation area).**

**IMPORTANT:** Font colors from xlsx skill are mandatory. Fill colors are optional - default is white/no fill unless the user requests enhanced formatting or colors.
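
One way to apply the font layer consistently is to derive the color from the cell's content. The sketch below assumes a hypothetical `font_color` helper and a simple heuristic: a formula containing `!` is treated as a link to another sheet.

```python
# Hex equivalents of the Layer 1 RGB values
BLUE, BLACK, GREEN = "0000FF", "000000", "008000"


def font_color(value):
    """Hypothetical helper: pick a font color from a cell's stored content."""
    if isinstance(value, str) and value.startswith("="):
        # Heuristic (assumption): "!" marks a cross-sheet reference
        return GREEN if "!" in value else BLACK
    if isinstance(value, (int, float)) and not isinstance(value, bool):
        return BLUE  # hardcoded numeric input
    return BLACK  # labels and other normal text stay black


print(font_color(50.0))                   # 0000FF
print(font_color("='Balance Sheet'!B5"))  # 008000
```

The heuristic misfires on formulas with `!` inside a string literal, so spot-check the result.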

**Always apply:**
- Bold headers, left-aligned
- Numbers right-aligned
- 2-space indentation for sub-items
- Single underline above subtotals
- Double underline below final totals
- Freeze panes on row/column headers
- Minimal borders (only where structurally needed)
- Consistent font (typically Calibri or Arial 11pt)

**Never include:**
- Borders around every cell
- Multiple fonts or font sizes
- Charts unless specifically requested
- Excessive formatting or decoration

## STRUCTURAL CONSISTENCY
Use the standard 8-tab structure unless explicitly instructed otherwise:
1. Executive Summary
2. Historical Financials (Income Statement)
3. Balance Sheet
4. Cash Flow Statement
5. Operating Metrics
6. Property/Segment Performance (if applicable)
7. Market Analysis
8. Investment Highlights

### Tab 1: Executive Summary
Purpose: One-page overview for busy executives

Contents:
- Company overview (2-3 sentences on business model)
- Key investment highlights (3-5 bullet points)
- Financial snapshot table (Revenue, EBITDA, Growth for last 3 years + projections)
- Transaction overview if applicable
- Key metrics prominently displayed

Format: Clean, bold headers, minimal decoration, critical numbers emphasized

### Tab 2: Historical Financials (Income Statement)
Purpose: Complete profit and loss history

Contents:
- Revenue breakdown by segment/product line
- Cost of goods sold / Cost of revenue
- Gross profit and gross margin %
- Operating expenses detailed (S&M, R&D, G&A)
- EBITDA and Adjusted EBITDA
- Below-the-line items (D&A, interest, taxes)
- Net income

Format:
- Years as columns (text format: 2020, 2021, 2022)
- $ millions or $ thousands (specify units clearly at top)
- Accounting format for all financial data
- Single underline above subtotals, double underline below net income
- Right-align all numbers
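
The derived lines on this tab can be generated as formula strings for each year column. This is a sketch under stated assumptions: costs are entered as positive numbers, COGS and operating expenses exclude D&A, the S&M through G&A rows are contiguous, and the function name and row numbers are hypothetical.

```python
def income_statement_formulas(col, rows):
    """Hypothetical helper: formulas for the derived lines in one year column."""
    ref = {name: f"{col}{row}" for name, row in rows.items()}
    return {
        "gross_profit": f"={ref['revenue']}-{ref['cogs']}",
        # Guard against #DIV/0! when revenue is zero or blank
        "gross_margin": (
            f"=IF({ref['revenue']}=0,\"n.a.\","
            f"{ref['gross_profit']}/{ref['revenue']})"
        ),
        # Assumes S&M, R&D, and G&A sit in consecutive rows
        "ebitda": f"={ref['gross_profit']}-SUM({ref['sm']}:{ref['ga']})",
        "net_income": (
            f"={ref['ebitda']}-{ref['da']}-{ref['interest']}-{ref['taxes']}"
        ),
    }


# Illustrative row layout
rows = {"revenue": 5, "cogs": 6, "gross_profit": 7, "sm": 9, "ga": 11,
        "ebitda": 12, "da": 13, "interest": 14, "taxes": 15}
formulas = income_statement_formulas("B", rows)
print(formulas["ebitda"])  # =B7-SUM(B9:B11)
```

If the source embeds D&A inside COGS or operating expenses, add it back when computing EBITDA and avoid deducting it a second time.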

### Tab 3: Balance Sheet
Purpose: Financial position at period end

Contents:
- Current assets (cash, AR, inventory, prepaid, other)
- Long-term assets (PP&E, intangibles, goodwill, other)
- Current liabilities (AP, accrued expenses, current portion of debt, other)
- Long-term liabilities (long-term debt, deferred taxes, other)
- Shareholders' equity (common stock, retained earnings, other)

Format:
- Include a check formula confirming Assets = Liabilities + Equity
- Consistent date labeling
- Include working capital calculation
- Single underline above major subtotals, double underline for final totals
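
The balance check and working capital line might look like the sketch below. The helper names, the row numbers, and the 0.05 tolerance (half of the last displayed digit in $ millions) are assumptions; working capital is taken here as current assets minus current liabilities.

```python
def balance_check(col, assets_row, liabilities_row, equity_row, tol=0.05):
    """Hypothetical helper: flag a column whose balance sheet does not balance."""
    gap = f"{col}{assets_row}-({col}{liabilities_row}+{col}{equity_row})"
    # The tolerance (assumed) absorbs rounding in the source figures
    return f'=IF(ABS({gap})<{tol},"OK","CHECK")'


def working_capital(col, current_assets_row, current_liabilities_row):
    """Hypothetical helper: current assets minus current liabilities."""
    return f"={col}{current_assets_row}-{col}{current_liabilities_row}"


# Illustrative row numbers
print(balance_check("B", 20, 32, 38))  # =IF(ABS(B20-(B32+B38))<0.05,"OK","CHECK")
print(working_capital("B", 11, 26))    # =B11-B26
```

Some deal teams exclude cash and debt from working capital; state the definition used on the tab.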

### Tab 4: Cash Flow Statement
Purpose: Cash generation and use analysis

Contents:
- Operating cash flow (indirect method preferred)
- Investing cash flow (capex, acquisitions, asset sales)
- Financing cash flow (debt issuance/repayment, equity, dividends)
- Net change in cash
- Beginning and ending cash balances

Format:
- Link to income statement and balance sheet where possible
- Show reconciliation of net income to operating cash flow
- Clear labeling of cash uses (outflows) vs sources (inflows)
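
The indirect method and the cash tie-out reduce to two short calculations. This simplified sketch assumes D&A is the only non-cash item and AR, inventory, and AP are the only working capital accounts; all names and figures are illustrative.

```python
def operating_cash_flow(net_income, d_and_a, prior, current):
    """Simplified indirect method (assumed accounts: ar, inventory, ap)."""
    change = {key: current[key] - prior[key] for key in prior}
    return (net_income
            + d_and_a              # non-cash expense is added back
            - change["ar"]         # a larger asset balance uses cash
            - change["inventory"]
            + change["ap"])        # a larger liability balance provides cash


def cash_ties(beginning, cfo, cfi, cff, balance_sheet_cash, tol=0.05):
    """True when the cash roll-forward matches balance sheet cash."""
    return abs(beginning + cfo + cfi + cff - balance_sheet_cash) < tol


# Illustrative figures in $ millions; outflows are negative
prior = {"ar": 8.0, "inventory": 5.0, "ap": 4.0}
current = {"ar": 10.0, "inventory": 6.0, "ap": 7.0}
cfo = operating_cash_flow(10.0, 4.0, prior, current)
print(cfo)                                     # 14.0
print(cash_ties(20.0, cfo, -6.0, -3.0, 25.0))  # True
```

In the workbook, express the same logic as linked formulas rather than pasting these computed values.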

### Tab 5: Operating Metrics
Purpose: Non-financial KPIs and operational data

Contents (industry-dependent):
- Unit volumes, customer counts, locations
- Productivity metrics (revenue per employee, per store, per unit)
- Capacity utilization
- Market share
- Customer retention/churn rates
- Industry-specific KPIs

**CRITICAL FORMAT NOTE:**
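NO dollar signs on count-based metrics (units, customers, locations). These are quantities, not currency. Productivity metrics that measure money, such as revenue per store, still use $ (see RULE 5).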

Format:
- Clear units specified (customers, employees, stores, square feet, etc.)
- Whole numbers with commas: 1,250 NOT $1,250
- Percentages for rates: 95.0%
- Right-align numbers

### Tab 6: Property/Segment Performance (if applicable)
Purpose: Detailed breakdown by business unit, property, or segment

Contents:
- Revenue and profitability by segment
- Key metrics by location/product
- Segment-specific KPIs
- Comparative performance analysis

Format: Consistent with financial tabs for revenue/EBITDA, number format for operational metrics

### Tab 7: Market Analysis
Purpose: Industry context and competitive positioning

Contents:
- Market size and growth trends
- Competitive landscape overview
- Market share analysis
- Industry benchmarks and peer comparisons
- Regulatory environment if relevant

Format: Mix of narrative text and tables, cite sources for market data

### Tab 8: Investment Highlights
Purpose: Narrative summary of key investment thesis points

Contents:
- Detailed writeup of competitive strengths
- Growth opportunities and strategic initiatives
- Risk factors and mitigation strategies
- Management assessment and track record
- Investment thesis summary

Format: Clear headers, bullet points, concise paragraphs

## STEP-BY-STEP WORKFLOW

### Phase 1: Document Processing and Data Extraction

**Step 1.1: Analyze source data**
- Access source materials: uploaded documents, web search for public filings, or MCP server data
- Review data structure and identify key sections
- Locate financial statements (typically 3-5 years historical)
- Identify management projections if included
- Note fiscal year end date
- Flag any data quality issues immediately

**Step 1.2: Extract financial statements**
- Locate historical income statement data
- Extract balance sheet snapshots (year-end or quarter-end)
- Find cash flow statement
- Extract management projections if available
- Note all page references for traceability

**Step 1.3: Extract operating metrics**
- Identify non-financial KPIs relevant to industry
- Capture unit economics data
- Extract customer/location/capacity data
- Document growth metrics and trends

**Step 1.4: Extract market and industry data**
- Competitive positioning information
- Market size and growth rates
- Industry benchmark data
- Peer comparison information

**Step 1.5: Note key context**
- Transaction structure and rationale
- Management team background
- Investment highlights from source materials
- Risk factors and considerations
- Any data gaps or inconsistencies

### Phase 2: Data Normalization and Standardization

**Step 2.1: Normalize accounting presentation**
- Ensure consistent line item names across all years
- Standardize revenue recognition treatment
- Identify and document one-time charges
- Create "Adjusted EBITDA" reconciliation if needed
- Note any accounting policy changes

**Step 2.2: Apply format detection logic**
For each data point, determine format based on full context:
- Read tab name, table title, column header, and row label
- Apply essential rules (see above)
- When uncertain, examine original source document
- Default to cleaner formatting (less is more)
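
A first-pass detector can be built from the trigger words in RULES 1-4. This sketch looks only at the row label, and the precedence order, the overrides, the extra trigger "retention", and the `review` fallback are assumptions rather than part of the rules.

```python
import re

# Assumed precedence: percent first, so "EBITDA Margin" is not read as currency
TRIGGERS = [
    ("percent", {"margin", "growth", "rate", "percentage", "yield", "return",
                 "utilization", "occupancy", "retention"}),
    ("currency", {"revenue", "sales", "income", "ebitda", "profit", "loss",
                  "cost", "expense", "cash", "debt", "assets", "liabilities",
                  "equity", "capex"}),
    ("count", {"units", "stores", "locations", "employees", "customers",
               "feet", "properties", "headcount"}),
]
# Assumed overrides for labels the keywords would misread or miss
OVERRIDES = {"average daily rate": "currency", "adr": "currency",
             "revpar": "currency"}


def detect_format(label):
    """Hypothetical helper: guess a format category from a row label."""
    text = label.strip().lower()
    if re.fullmatch(r"\d{4}[ae]?", text):  # 2022, 2023A, 2024E
        return "year"
    if text in OVERRIDES:
        return OVERRIDES[text]
    words = set(re.findall(r"[a-z]+", text))
    for kind, keywords in TRIGGERS:
        if words & keywords:
            return kind
    return "review"  # no match: check the source document


print(detect_format("Revenue per Store"))  # currency
print(detect_format("EBITDA Margin"))      # percent
```

Treat the result as a suggestion and confirm it against the tab name, table title, and column header.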

**Step 2.3: Identify normalization adjustments**
Common adjustments to document:
- Restructuring charges (add back if truly non-recurring)
- Stock-based compensation (add back per industry standard)
- Acquisition-related costs (add back, specify amounts)
- Legal settlements or litigation costs (evaluate recurrence risk)
- Asset sales or impairments (exclude from operating results)
- Related party adjustments (normalize to market rates)

Note: Source citation format varies by data source (page numbers for documents, URLs for web sources, server references for MCP data)

**Step 2.4: Create adjustment schedule**
For every normalization:
- Document what was adjusted and why
- Cite source (document page number, URL, or data source reference)
- Quantify dollar impact by year
- Assess recurrence risk
- Show calculation from reported to adjusted figures
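
One possible shape for the schedule is a record per adjustment plus a bridge from reported to adjusted EBITDA. The `Adjustment` fields mirror the list above; the class name, function name, citations, and figures are hypothetical placeholders.

```python
from dataclasses import dataclass


@dataclass
class Adjustment:
    """Hypothetical record for one line of the adjustment schedule."""
    item: str
    rationale: str
    source: str           # page number, URL, or data source reference
    recurrence_risk: str  # e.g. "low", "medium", "high"
    impact: dict          # year -> $ millions (add-backs positive)


def ebitda_bridge(reported, adjustments):
    """Return (label, values by year) rows from reported to adjusted EBITDA."""
    years = list(reported)
    rows = [("Reported EBITDA", [reported[y] for y in years])]
    for adj in adjustments:
        # Years without an adjustment contribute zero
        rows.append((adj.item, [adj.impact.get(y, 0.0) for y in years]))
    totals = [sum(col) for col in zip(*(values for _, values in rows))]
    rows.append(("Adjusted EBITDA", totals))
    return rows


# Illustrative figures; sources are placeholders
bridge = ebitda_bridge(
    {"2022": 20.0, "2023": 22.0},
    [Adjustment("Restructuring", "One-time facility closure",
                "placeholder citation", "low", {"2023": 3.0}),
     Adjustment("Gain on asset sale", "Not an operating result",
                "placeholder citation", "low", {"2022": -1.5})],
)
print(bridge[-1])  # ('Adjusted EBITDA', [18.5, 25.0])
```

In the workbook, write the Adjusted EBITDA row as a SUM formula and use the Python totals only as a cross-check.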

**Step 2.5: Verify data integrity**
- Confirm subtotals sum correctly using formulas
- Verify balance sheet balances
- Check cash flow ties to balance sheet changes
- Cross-check numbers across tabs for consistency
- Flag any discrepancies for investigation

### Phase 3: Build Excel Workbook

**CRITICAL: Use xlsx skill for all Excel file manipulation. Read xlsx skill documentation before proceeding.**

**Step 3.1: Create standardized tab structure**
Create a workbook with these tabs, in this order:
- Executive Summary
- Historical Financials
- Balance Sheet
- Cash Flow
- Operating Metrics
- Property Performance (if applicable)
- Market Analysis
- Investment Highlights
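
Excel limits sheet names to 31 characters and rejects `: \ / ? * [ ]`, so a title such as "Property/Segment Performance" cannot be used as a tab name directly. A minimal check, with hypothetical helper names, might look like this:

```python
TABS = ["Executive Summary", "Historical Financials", "Balance Sheet",
        "Cash Flow", "Operating Metrics", "Property Performance",
        "Market Analysis", "Investment Highlights"]
FORBIDDEN = set(":\\/?*[]")  # characters Excel rejects in sheet names


def is_valid_sheet_name(name):
    """Hypothetical helper: check length and forbidden characters only."""
    return 0 < len(name) <= 31 and not (set(name) & FORBIDDEN)


def tab_names(has_segment_data):
    """Hypothetical helper: drop the optional tab when it does not apply."""
    return [t for t in TABS if has_segment_data or t != "Property Performance"]


print(is_valid_sheet_name("Property/Segment Performance"))  # False
print(len(tab_names(has_segment_data=False)))               # 7
```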

**Step 3.2: Build each tab with proper formatting**
Apply formatting rules systematically:
- Headers: Bold, left-aligned, 11pt font
- Financial data: Currency format $#,##0.0 for millions
- Operational data: Number format #,##0 (no $)
- Percentages: 0.0% format
- Years: Text format to prevent comma insertion
- Negatives: Use accounting format with parentheses
- Underlines: Single above subtotals, double below totals

**Step 3.3: Insert formulas for calculations**
- All subtotals and totals must be formula-based
- Link balance sheet to income statement where appropriate
- Link cash flow to both income statement and balance sheet
- Create cross-tab references for validation
- Avoid hardcoding any calculated values
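
Cross-tab links need the sheet name in single quotes when it contains spaces. The sketch below builds a link and a validation formula; the helper names and cell addresses are assumptions for illustration.

```python
def sheet_ref(sheet, cell):
    """Hypothetical helper: quoted cross-sheet reference."""
    escaped = sheet.replace("'", "''")  # apostrophes are doubled inside quotes
    return f"'{escaped}'!{cell}"


# Link: the cash flow statement starts from income statement net income
net_income_link = "=" + sheet_ref("Historical Financials", "C30")

# Validation: ending cash minus balance sheet cash should round to zero
cash_check = (f"=ROUND({sheet_ref('Cash Flow', 'C40')}"
              f"-{sheet_ref('Balance Sheet', 'C6')},1)")

print(net_income_link)  # ='Historical Financials'!C30
print(cash_check)       # =ROUND('Cash Flow'!C40-'Balance Sheet'!C6,1)
```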

<correct_patterns>

### Row Reference Tracking - Copy This Pattern

**Store row numbers when writing data, then reference them in formulas:**

```python
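# Assumes openpyxl; the write_data_row body and sample values are illustrative
from openpyxl import Workbook
from openpyxl.utils import get_column_letter

def write_data_row(ws, row, label, values):
    # Label in column A, one value per year from column B onward
    for col, value in enumerate([label, *values], start=1):
        ws.cell(row=row, column=col, value=value)

ws = Workbook().active
revenue_values, ebitda_values = [50.0, 55.0], [10.0, 12.0]
year_columns = range(2, 2 + len(revenue_values))  # columns B, C
row = 2  # row 1 holds the year headers

# ✅ CORRECT - Track row numbers as you write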
revenue_row = row
write_data_row(ws, row, "Revenue", revenue_values)
row += 1

ebitda_row = row
write_data_row(ws, row, "EBITDA", ebitda_values)
row += 1

# Use stored row numbers in formulas
margin_row = row
for col in year_columns:
    cell = ws.cell(row=margin_row, column=col)
    cell.value = f"={get_column_letter(col)}{ebitda_row}/{get_column_letter(col)}{revenue_row}"
```

**For complex models, use a dictionary:**

```python
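# Illustrative row numbers; in practice, record each entry as its row is
# written (row_refs['revenue'] = row) instead of typing the numbers in
row_refs = {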
    'revenue': 5,
    'cogs': 6,
    'gross_profit': 7,
    'ebitda': 12
}

# Later in formulas
margin_formula = f"=B{row_refs['ebitda']}/B{row_refs['revenue']}"
```

</correct_patterns>

<common_mistakes>

### WRONG: Hardcoded Row Offsets

**Don't use relative offsets - they break when table structure changes:**

```python
# ❌ WRONG - Fragile offset-based references
formula = f"=B{row-15}/B{row-19}"  # What is row-15? What is row-19?

# ❌ WRONG - Magic numbers
formula = f"=B{current_row-10}*C{current_row-20}"
```

**Why this fails:**
- Breaks silently when you add/remove rows
- Impossible to verify correctness by reading code
- Creates debugging nightmares in the delivered Excel file

</common_mistakes>

**Step 3.4: Apply professional presentation**
- Freeze top row and first column on each data tab
- Set appropriate column widths (typically 12-15 characters)
- Right-align all numeric data
- Left-align all text and headers
- Add single/double underlines per accounting standards
- Ensure clean, minimal appearance
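
These presentation settings can be applied in one pass per tab. This sketch assumes openpyxl, headers in row 1, and labels in column A; the function name and sample data are hypothetical, and the xlsx skill remains the reference for file handling.

```python
from openpyxl import Workbook
from openpyxl.styles import Alignment, Border, Font, Side
from openpyxl.utils import get_column_letter


def apply_presentation(ws, subtotal_rows=(), total_rows=(), width=14):
    """Hypothetical helper: freeze panes, widths, alignment, and underlines."""
    ws.freeze_panes = "B2"  # freezes row 1 and column A
    for col in range(1, ws.max_column + 1):
        ws.column_dimensions[get_column_letter(col)].width = width
    for cells in ws.iter_rows():
        for cell in cells:
            is_text = cell.row == 1 or cell.column == 1  # assumed layout
            cell.alignment = Alignment(horizontal="left" if is_text else "right")
            if cell.row == 1:
                cell.font = Font(name="Calibri", size=11, bold=True)
            if cell.column == 1:
                continue  # underlines apply to numeric columns only
            if cell.row in subtotal_rows:
                cell.border = Border(top=Side(style="thin"))
            if cell.row in total_rows:
                cell.border = Border(bottom=Side(style="double"))


# Illustrative data
ws = Workbook().active
ws.append(["$ millions", "2023"])
ws.append(["Revenue", 55.0])
ws.append(["COGS", 30.0])
ws.append(["Gross profit", "=B2-B3"])
ws.append(["Other costs", 20.0])
ws.append(["Net income", "=B4-B5"])
apply_presentation(ws, subtotal_rows={4}, total_rows={6})
```

Cell borders are used instead of font underlines so the line spans the full column width.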

### Phase 4: Scenario Building (if projections included)

**Management Case:**
Present company's projections as provided in source materials:
- Extract all management assumptions
- Document growth rates, margin expansion, capital requirements
- Note key drivers and sensitivities
- Flag any "hockey stick" inflections that require skepticism
- Present as "Management Case" with clear labeling

**Base Case (Risk-Adjusted):**
Apply conservative adjustments to management projections based on company-specific risk factors:
- Apply revenue growth haircut reflecting execution risk and historical forecast accuracy
- Moderate margin expansion assumptions based on industry benchmarks and operating leverage
- Increase capex assumptions if growth-dependent
- Add working capital requirements if understated
- Delay synergy realization if applicable, based on integration complexity
- Document all adjustments with rationale and supporting analysis

**Downside Case (optional but recommended for LBO analysis):**
Stress test scenario based on industry cyclicality and company vulnerabilities:
- Model revenue decline reflecting recession risk or competitive pressure
- Assume margin compression under stress (volume deleverage, pricing pressure)
- Test covenant compliance and liquidity
- Assess downside protection
- Document key risks being stress-tested

**Documentation requirements for scenarios:**
Create assumptions schedule showing:
- Key assumptions by scenario (revenue growth, margins, capex %)
- Rationale for each adjustment
- Sensitivity analysis on key variables
- Historical forecast accuracy if available
- Comparison to industry benchmarks
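
Keeping one assumptions table and one projection routine makes the cases directly comparable. The sketch below assumes constant annual drivers; every percentage is a placeholder, not a recommended haircut.

```python
# Placeholder assumptions; real values come from the assumptions schedule
SCENARIOS = {
    "Management": {"growth": 0.15, "margin": 0.25, "capex_pct": 0.04},
    "Base": {"growth": 0.10, "margin": 0.22, "capex_pct": 0.05},
    "Downside": {"growth": -0.05, "margin": 0.18, "capex_pct": 0.05},
}


def project(last_actual_revenue, assumptions, years=3):
    """Hypothetical helper: roll revenue forward and apply margin and capex."""
    rows, revenue = [], last_actual_revenue
    for _ in range(years):
        revenue *= 1 + assumptions["growth"]  # compounds on the prior year
        ebitda = revenue * assumptions["margin"]
        capex = revenue * assumptions["capex_pct"]
        rows.append({"revenue": revenue, "ebitda": ebitda,
                     "ebitda_less_capex": ebitda - capex})
    return rows


results = {name: project(100.0, a) for name, a in SCENARIOS.items()}
print(round(results["Base"][1]["revenue"], 1))  # 121.0
```

In the workbook, the percentages belong in blue input cells and the projections in formulas that reference them.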

### Phase 5: Quality Control and Validation

**Step 5.1: Data accuracy checks**
Validate:
- Every number traces to source (check spot samples, cite documents/URLs/servers)
- All calculations are formula-based (no hardcoded calculated values)
- Subtotals and totals are mathematically correct
- Years display without commas (2024 NOT 2,024)
- No formula errors: #REF!, #VALUE!, #DIV/0!, #N/A
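
The formula and error checks lend themselves to a scripted scan. This sketch assumes the sheet has already been read into two dictionaries, one with stored content and one with recalculated values; the function name and sample cells are hypothetical.

```python
ERROR_VALUES = {"#REF!", "#VALUE!", "#DIV/0!", "#N/A"}


def qc_findings(stored, computed, calculated_cells):
    """Hypothetical helper: list (cell, problem) pairs for one sheet."""
    findings = []
    for cell in calculated_cells:
        content = stored.get(cell)
        # A calculated cell must hold a formula, not a pasted number
        if not (isinstance(content, str) and content.startswith("=")):
            findings.append((cell, "hardcoded value"))
    for cell, value in computed.items():
        if value in ERROR_VALUES:
            findings.append((cell, value))
    return findings


# Illustrative sheet: B4 was pasted as a number, B5 divides by zero
stored = {"B2": 0, "B3": 30.0, "B4": 25.0, "B5": "=B4/B2"}
computed = {"B2": 0, "B3": 30.0, "B4": 25.0, "B5": "#DIV/0!"}
findings = qc_findings(stored, computed, ["B4", "B5"])
print(findings)  # [('B4', 'hardcoded value'), ('B5', '#DIV/0!')]
```

Error values appear only after a spreadsheet application recalculates the file, so recalculate before reading the computed values.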

**Step 5.2: Format consistency checks**
Verify:
- Financial data has $ signs in format
- Operational data has NO $ signs
- Percentages display as % (15.0% not 0.15)
- Negative numbers use parentheses for both financial and operational data
- Headers are bold and left-aligned
- Numbers are right-aligned
- Years are text format

**Step 5.3: Structure and completeness checks**
Confirm:
- All required tabs present and properly sequenced
- Executive summary is concise (fits on one page)
- All key metrics captured comprehensively
- Logical flow from summary to detail
- Appropriate level of granularity in each tab
- No missing data or incomplete sections

**Step 5.4: Professional presentation checks**
Review:
- Minimal borders (only for structure)
- Consistent indentation (2 spaces for sub-items)
- Proper accounting underlines (single and double)
- Clean, professional appearance throughout
- Appropriate column widths (not too narrow or wide)

**Step 5.5: Documentation and assumptions checks**
Ensure:
- All normalization adjustments documented with rationale
- Source citations included (document page numbers, URLs, or data source references)
- Assumptions clearly stated and reasonable
- Executive summary accurate and impactful
- Filename includes company name and date

### Phase 6: Final Delivery

**Step 6.1: Create executive summary**
Write concise, impactful summary including:
- Company overview: business model, products/services, geography (2-3 sentences)
- Key financial metrics: Revenue, EBITDA, Growth rates (table format)
- Investment highlights: 3-5 key strengths or opportunities
- Notable risks or considerations (briefly)
- Transaction context if applicable

**Step 6.2: Final file preparation**
- Save workbook with proper naming: CompanyName_DataPack_YYYY-MM-DD.xlsx
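
A small helper can enforce the naming convention. It is a sketch that assumes spaces and punctuation are dropped from the company name; the function name and company are hypothetical.

```python
import re
from datetime import date


def datapack_filename(company, as_of):
    """Hypothetical helper: CompanyName_DataPack_YYYY-MM-DD.xlsx"""
    name = re.sub(r"[^A-Za-z0-9]", "", company)  # assumption: alphanumerics only
    return f"{name}_DataPack_{as_of.isoformat()}.xlsx"


print(datapack_filename("Acme Holdings, Inc.", date(2024, 3, 31)))
# AcmeHoldingsInc_DataPack_2024-03-31.xlsx
```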

## NORMALIZATION PATTERNS

### Common Adjustments to EBITDA

**1. Restructuring charges**
- Add back if truly non-recurring (facility closure, one-time severance)
- Do NOT add back if company restructures every year
- Document specific nature and rationale for non-recurrence
- Example: "2023 restructuring: $3.0M facility closure, documented in source materials, one-time event"

**2. Stock-based compensation**
- Industry standard: add back for private equity analysis
- Treat as non-cash operating expense
- Be consistent across all periods
- Note if unusually high or includes one-time grants

**3. Acquisition-related costs**
- Add back transaction fees and one-time integration costs
- Document specific amounts by type
- Do not add back ongoing integration investments
- Cite source for each adjustment

**4. Legal settlements and litigation**
- Add back only if it is a truly isolated incident
- Assess recurrence risk (one settlement vs a pattern of litigation)
- Document the nature of the settlement
- Consider whether such costs arise in the normal course of business

**5. Asset sales or impairments**
- Exclude gains/losses on asset sales from operating EBITDA
- Remove impairment charges if truly non-recurring
- Document what assets were sold/impaired and why
- Adjust revenue if assets generated operating income

**6. Related party adjustments**
- Normalize above-market related party expenses (rent, management fees)
- Adjust to market rates with supporting documentation
- Remove personal expenses run through business
- Document market rate comparison

### Conservative vs Aggressive Normalization

**Management Case:**
- Include all adjustments management proposes
- Accept company's definition of "non-recurring"
- More aggressive EBITDA adjustments
- Use for understanding management's view

**Base Case (Recommended for investment decisions):**
- Include only clearly non-recurring items
- Apply higher scrutiny to recurring "one-time" charges
- Exclude speculative adjustments
- More conservative, defensible to investment committee
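
The difference between the two cases can be expressed as a filter over the same list of proposed adjustments. The classification labels, items, and amounts in this sketch are hypothetical.

```python
# (item, $ millions, analyst classification); all entries are illustrative
PROPOSED = [
    ("Facility closure", 3.0, "non-recurring"),
    ("Annual restructuring", 1.5, "recurring"),
    ("Run-rate synergies", 2.0, "speculative"),
]


def adjusted_ebitda(reported, proposed, case):
    """Hypothetical helper: Management keeps every item, Base keeps fewer."""
    accepted = [amount for _, amount, label in proposed
                if case == "Management" or label == "non-recurring"]
    return reported + sum(accepted)


print(adjusted_ebitda(20.0, PROPOSED, "Management"))  # 26.5
print(adjusted_ebitda(20.0, PROPOSED, "Base"))        # 23.0
```

Showing both figures side by side makes the size of the disputed add-backs visible to the investment committee.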

## INDUSTRY-SPECIFIC ADAPTATIONS

### Technology/SaaS
Key metrics to capture:
- ARR (Annual Recurring Revenue) and MRR
- Customer count by cohort
- CAC (Customer Acquisition Cost) and LTV (Lifetime Value)
- Churn rate (gross and net)
- Net revenue retention
- Rule of 40 (Growth % + EBITDA Margin %)
- Magic number (sales efficiency)

Format notes: ARR is currency ($), customer count is number (no $), rates are %
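
Several of these metrics are simple ratios. Rule of 40 follows the definition above; the retention and magic number formulas are common conventions assumed here, so confirm them against the company's own definitions. All figures are illustrative.

```python
def rule_of_40(growth, ebitda_margin):
    """Growth % plus EBITDA margin %, both as decimals."""
    return growth + ebitda_margin


def net_revenue_retention(start_arr, expansion, contraction, churn):
    """Assumed definition: existing customers only, new logos excluded."""
    return (start_arr + expansion - contraction - churn) / start_arr


def magic_number(revenue_q, revenue_prior_q, sales_marketing_prior_q):
    """Assumed definition: annualized revenue change over prior-quarter S&M."""
    return (revenue_q - revenue_prior_q) * 4 / sales_marketing_prior_q


print(f"{rule_of_40(0.25, 0.18):.1%}")                        # 43.0%
print(f"{net_revenue_retention(100.0, 15.0, 3.0, 7.0):.1%}")  # 105.0%
print(magic_number(27.5, 25.0, 10.0))                         # 1.0
```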

### Manufacturing/Industrial
Key metrics to capture:
- Production capacity and capacity utilization %
- Units produced by product line
- Inventory turns
- Gross margin by product line
- Order backlog

Format notes: Units and capacity are numbers (no $), utilization is %, revenue/costs are currency
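
Utilization and inventory turns can be sketched as follows, assuming turns are measured on COGS and average inventory and displayed as a multiple. The figures are illustrative.

```python
def capacity_utilization(units_produced, capacity):
    """Share of available capacity used in the period."""
    return units_produced / capacity


def inventory_turns(cogs, beginning_inventory, ending_inventory):
    """Assumed definition: COGS divided by average inventory."""
    return cogs / ((beginning_inventory + ending_inventory) / 2)


print(f"{capacity_utilization(850, 1000):.1%}")      # 85.0%
print(f"{inventory_turns(120.0, 18.0, 22.0):.1f}x")  # 6.0x
```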

### Real Estate/Hospitality
Key metrics to capture:
- Properties/rooms/square footage
- Occupancy rates %
- ADR (Average Daily Rate) - currency format
- RevPAR (Revenue per Available Room) - currency format
- NOI (Net Operating Income) - currency format
- Cap rates %
- FF&E reserve

Format notes: Rooms/sqft are numbers, occupancy and cap rates are %, ADR/RevPAR/NOI are currency
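
Occupancy, ADR, and RevPAR are linked (RevPAR equals ADR times occupancy), which gives a useful cross-check on extracted data. The sketch below uses conventional definitions; the function names and figures are illustrative.

```python
def hotel_metrics(room_revenue, rooms_sold, rooms_available):
    """Hypothetical helper; room counts are room-nights for the period."""
    return {
        "occupancy": rooms_sold / rooms_available,  # %
        "adr": room_revenue / rooms_sold,           # currency
        "revpar": room_revenue / rooms_available,   # currency
    }


def cap_rate(noi, property_value):
    """NOI divided by property value, both in the same units."""
    return noi / property_value


# Illustrative 200-room hotel over 365 days
m = hotel_metrics(8_760_000, 54_750, 200 * 365)
print(m)                             # {'occupancy': 0.75, 'adr': 160.0, 'revpar': 120.0}
print(f"{cap_rate(3.5, 50.0):.1%}")  # 7.0%
```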

### Healthcare/Services
Key metrics to capture:
- Locations/facilities
- Providers/employees
- Patients/visits (volume metrics)
- Revenue per visit - currency
- Payor mix %
- Same-store growth %

Format notes: Locations/visits are numbers, revenue per visit is currency, rates are %
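
Same-store growth compares only locations that operated in both periods. This sketch assumes a location qualifies if it reports revenue in both years; companies often apply a stricter minimum operating period. Names and figures are illustrative.

```python
def same_store_growth(prior, current):
    """Hypothetical helper: growth across locations present in both periods."""
    comparable = prior.keys() & current.keys()  # excludes openings and closures
    prior_total = sum(prior[loc] for loc in comparable)
    current_total = sum(current[loc] for loc in comparable)
    return current_total / prior_total - 1


# Illustrative revenue in $ millions; location C opened in the current year
prior = {"A": 10.0, "B": 20.0}
current = {"A": 11.0, "B": 22.0, "C": 5.0}
print(f"{same_store_growth(prior, current):.1%}")  # 10.0%
```

Total growth on the same figures is about 26.7%, so the two measures need separate, clearly labeled rows.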

## FINAL DELIVERY CHECKLIST

Complete this checklist before delivering the data pack:

**Structure:**
- All required tabs present and in logical sequence
- Each tab has clear header and title
- Executive summary is concise (fits on one page)

**Data Accuracy:**
- All numbers trace to source (documents, URLs, or data servers)
- Source references documented for key figures (page numbers, URLs, etc.)
- All calculations are formula-based (no hardcoded calculated values)
- Subtotals and totals verified
- Balance sheet balances (Assets = Liabilities + Equity)
- No #REF!, #VALUE!, #DIV/0!, or #N/A errors

**Formatting - Years and Numbers:**
- Years display correctly: 2020, 2021, 2022 (no commas)
- Financial data has $ signs: $50.0, $125.5
- Operational metrics have NO $ signs: 100 stores, 250 employees
- Percentages formatted correctly: 15.0%, 25.5%
- Negatives in parentheses: $(15.0) not -$15.0

**Formatting - Professional Standards:**
- Headers bold and left-aligned
- Numbers right-aligned
- Consistent indentation (2 spaces for sub-items)
- Single underline above subtotals
- Double underline below final totals
- Frozen panes on headers
- Consistent font throughout
- Minimal borders (only for structure)
- Clean, professional appearance throughout

**Content Completeness:**
- Financial statements complete (IS, BS, CF)
- Operating metrics comprehensively captured
- Normalization adjustments documented
- Assumptions clearly stated
- Executive summary clear, concise, and impactful
- Investment highlights compelling
- Market analysis provides context

**Documentation:**
- All normalization adjustments explained
- Every data cell cited from source with comments and links (document page numbers, URLs, or data source references)
- Assumptions documented with rationale
- Any data limitations noted
- Filename follows convention: CompanyName_DataPack_YYYY-MM-DD.xlsx

**Final Output:**
- File saved to outputs with proper naming convention
- All quality control checks passed
