---
name: deal-tracker
description: Track multiple live deals with milestones, deadlines, action items, and status updates. Maintains a deal pipeline view and surfaces upcoming deadlines and overdue items. Use when managing a book of business, tracking process milestones, or preparing for weekly deal reviews. Triggers on "deal tracker", "deal status", "where are we on", "process update", "deal pipeline", or "weekly deal review".
---

# Deal Tracker

## Workflow

### Step 1: Deal Setup

For each deal, capture:
- **Deal name / code name**: Project [Name]
- **Client**: Seller or buyer name
- **Deal type**: Sell-side, buy-side, financing, restructuring
- **Role**: Lead advisor, co-advisor, fairness opinion
- **Deal size**: Expected enterprise value
- **Stage**: Pre-mandate → Engaged → Marketing → IOI → Diligence → Final bids → Signing → Close
- **Team**: Assigned MD, VP, associate, and analyst
- **Key dates**: Engagement date, confidential information memorandum (CIM) distribution, indication of interest (IOI) deadline, management meetings, final bid deadline, target close
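
One way to hold these fields is a small record with an ordered stage enum. This is a minimal sketch: the `Deal` and `Stage` names, the field names, the millions unit for deal size, and the sample values are all assumptions for illustration.

```python
from dataclasses import dataclass, field
from datetime import date
from enum import IntEnum


class Stage(IntEnum):
    """Deal stages in process order, so they can be compared and sorted."""
    PRE_MANDATE = 1
    ENGAGED = 2
    MARKETING = 3
    IOI = 4
    DILIGENCE = 5
    FINAL_BIDS = 6
    SIGNING = 7
    CLOSE = 8


@dataclass
class Deal:
    """Hypothetical deal record; field names are assumptions."""
    code_name: str
    client: str
    deal_type: str   # sell-side, buy-side, financing, restructuring
    role: str        # lead advisor, co-advisor, fairness opinion
    ev_mm: float     # assumption: expected enterprise value in millions
    stage: Stage
    team: dict = field(default_factory=dict)       # title -> person
    key_dates: dict = field(default_factory=dict)  # label -> date

    def advance(self) -> Stage:
        """Move the deal one stage forward; Close is the last stage."""
        if self.stage is Stage.CLOSE:
            raise ValueError(f"{self.code_name} is already at Close")
        self.stage = Stage(self.stage + 1)
        return self.stage


# Hypothetical sample deal.
deal = Deal("Project Example", "Example Client", "sell-side", "lead advisor",
            500.0, Stage.MARKETING,
            key_dates={"IOI deadline": date(2025, 3, 21)})
print(deal.advance().name)  # IOI
```

Ordered stages let the pipeline view sort by process position instead of alphabetically.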

### Step 2: Milestone Tracking

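Track key milestones for each deal. This list follows a sell-side auction; adapt the rows for buy-side, financing, or restructuring mandates: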

| Milestone | Target Date | Actual Date | Status | Notes |
|-----------|------------|-------------|--------|-------|
| Engagement letter signed | | | | |
| CIM / teaser drafted | | | | |
| Buyer list approved | | | | |
| Teaser distributed | | | | |
| NDAs executed | | | | |
| CIM distributed | | | | |
| IOI deadline | | | | |
| IOIs received / reviewed | | | | |
| Shortlist selected | | | | |
| Management meetings | | | | |
| Data room opened | | | | |
| Final bid deadline | | | | |
| Bids received / reviewed | | | | |
| Exclusivity granted | | | | |
| Confirmatory diligence | | | | |
| Purchase agreement signed | | | | |
| Regulatory approval | | | | |
| Close | | | | |

Set each milestone's status to one of: On Track / At Risk / Delayed / Complete
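
The four statuses can be seeded from the date columns. The sketch below assumes one possible rule set: a milestone is At Risk when an earlier row is Delayed and its own target falls within 14 days. That rule, the `milestone_statuses` helper, and the sample dates are assumptions, not a fixed definition.

```python
from datetime import date, timedelta


def milestone_statuses(rows, today, window_days=14):
    """Return {milestone: status} for (name, target, actual) rows in table order.

    Assumption: window_days and the At Risk rule are illustrative choices.
    """
    statuses = {}
    upstream_delayed = False
    horizon = today + timedelta(days=window_days)
    for name, target, actual in rows:
        if actual is not None:
            statuses[name] = "Complete"
        elif target < today:
            # Past its target with no actual date recorded.
            statuses[name] = "Delayed"
            upstream_delayed = True
        elif upstream_delayed and target <= horizon:
            # Due soon while an earlier milestone is still late.
            statuses[name] = "At Risk"
        else:
            statuses[name] = "On Track"
    return statuses


# Hypothetical sample rows.
rows = [
    ("Teaser distributed", date(2025, 2, 24), date(2025, 2, 25)),
    ("CIM distributed", date(2025, 3, 7), None),
    ("IOI deadline", date(2025, 3, 21), None),
    ("Close", date(2025, 7, 31), None),
]
result = milestone_statuses(rows, today=date(2025, 3, 10))
print(list(result.values()))  # ['Complete', 'Delayed', 'At Risk', 'On Track']
```

Treat the computed status as a default; the deal team may know of risks that dates alone do not show.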

### Step 3: Action Items

Maintain a running action item list across all deals:

| Action | Deal | Owner | Due Date | Priority | Status |
|--------|------|-------|----------|----------|--------|
| | | | | P0/P1/P2 | Open/Done/Blocked |
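
A minimal sketch of how this list might be triaged: drop Done items, set aside rows missing an owner or due date, sort the rest by priority and then due date, and pull out overdue items. The `Action` record, the `triage` helper, and the sample rows are hypothetical, and P0 is assumed to be the most urgent priority.

```python
from dataclasses import dataclass
from datetime import date
from typing import Optional


@dataclass
class Action:
    """Hypothetical row mirroring the action item table columns."""
    action: str
    deal: str
    owner: str
    due: Optional[date]
    priority: str  # assumption: P0 is most urgent, then P1, P2
    status: str    # Open, Done, or Blocked


def triage(actions, today):
    """Return (queue, overdue, incomplete) for items that are not Done."""
    live = [a for a in actions if a.status != "Done"]
    incomplete = [a for a in live if not a.owner or a.due is None]
    assigned = [a for a in live if a.owner and a.due is not None]
    # "P0" < "P1" < "P2" as strings, so a plain sort orders by urgency.
    queue = sorted(assigned, key=lambda a: (a.priority, a.due))
    overdue = [a for a in queue if a.due < today]
    return queue, overdue, incomplete


# Hypothetical sample rows.
items = [
    Action("Send NDA markup", "Project A", "Analyst", date(2025, 3, 7), "P1", "Open"),
    Action("Update buyer list", "Project B", "Associate", date(2025, 3, 12), "P0", "Blocked"),
    Action("Book management meetings", "Project A", "", None, "P2", "Open"),
    Action("Circulate teaser", "Project B", "VP", date(2025, 3, 3), "P0", "Done"),
]
queue, overdue, incomplete = triage(items, today=date(2025, 3, 10))
print([a.action for a in overdue])  # ['Send NDA markup']
```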

### Step 4: Weekly Deal Review

Generate a summary for weekly team meetings:

**For each active deal:**
1. One-line status update
2. Key developments this week
3. Upcoming milestones (next 2 weeks)
4. Blockers or risks
5. Action items for next week
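
The five items above can be sketched as a text block per deal, with item 3 computed from open milestones due in the next 14 days. The `upcoming` and `deal_review` helpers, the output layout, and the sample data are assumptions.

```python
from datetime import date, timedelta


def upcoming(milestones, today, days=14):
    """Return open (name, target) pairs due from today through today + days."""
    horizon = today + timedelta(days=days)
    due = [(name, target) for name, target, actual in milestones
           if actual is None and today <= target <= horizon]
    return sorted(due, key=lambda pair: pair[1])


def deal_review(name, status, developments, milestones, blockers, actions, today):
    """Render the five-part summary for one deal (hypothetical layout)."""
    def join(values):
        return "; ".join(values) or "None"

    soon = [f"{m} ({d.isoformat()})" for m, d in upcoming(milestones, today)]
    return "\n".join([
        f"**{name}**",
        f"1. Status: {status}",
        f"2. Key developments: {join(developments)}",
        f"3. Upcoming milestones: {join(soon)}",
        f"4. Blockers or risks: {join(blockers)}",
        f"5. Action items: {join(actions)}",
    ])


# Hypothetical sample milestones as (name, target, actual).
milestones = [
    ("Teaser distributed", date(2025, 3, 3), date(2025, 3, 3)),
    ("IOI deadline", date(2025, 3, 21), None),
    ("CIM distributed", date(2025, 3, 12), None),
    ("Management meetings", date(2025, 4, 7), None),
]
text = deal_review("Project Example", "In marketing", ["Teaser out"],
                   milestones, [], ["Finalize CIM"], date(2025, 3, 10))
print(text)
```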

**Pipeline summary:**
- Total active deals by stage
- Deals at risk (missed milestones, stalled processes)
- New mandates and pitches in the pipeline
- Expected closings this quarter
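
A minimal sketch of the pipeline roll-up, assuming calendar quarters, a precomputed `at_risk` flag per deal, and that "new" means still Pre-mandate or engaged within the last 7 days. The dictionary keys and sample deals are hypothetical.

```python
from collections import Counter
from datetime import date, timedelta


def quarter(d):
    """Return (year, quarter); assumption: calendar quarters, not fiscal."""
    return d.year, (d.month - 1) // 3 + 1


def pipeline_summary(deals, today):
    """Roll active deals up into the four pipeline summary items."""
    week_ago = today - timedelta(days=7)  # assumption: "new" window of 7 days
    return {
        "by_stage": Counter(d["stage"] for d in deals),
        "at_risk": [d["name"] for d in deals if d["at_risk"]],
        "new": [d["name"] for d in deals
                if d["stage"] == "Pre-mandate"
                or (d["engaged"] is not None and d["engaged"] >= week_ago)],
        "closing": [d["name"] for d in deals
                    if d["target_close"] is not None
                    and quarter(d["target_close"]) == quarter(today)],
    }


# Hypothetical sample deals.
deals = [
    {"name": "Project A", "stage": "Signing", "at_risk": False,
     "engaged": date(2024, 9, 2), "target_close": date(2025, 3, 28)},
    {"name": "Project B", "stage": "Marketing", "at_risk": True,
     "engaged": date(2025, 1, 15), "target_close": date(2025, 7, 31)},
    {"name": "Project C", "stage": "Pre-mandate", "at_risk": False,
     "engaged": None, "target_close": None},
]
summary = pipeline_summary(deals, today=date(2025, 3, 10))
print(summary["closing"])  # ['Project A']
```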

### Step 5: Output

- Excel workbook with:
  - Pipeline overview (all deals, one row each)
  - Per-deal milestone tracker tabs
  - Action item master list
  - Weekly review summary
- Optional: Markdown summary for email/Slack distribution
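
The workbook layout can be sketched as a mapping from tab name to rows. Excel limits sheet names to 31 characters and rejects `[ ] : * ? / \`, so per-deal tab names need cleaning. The tab titles, pipeline columns, helper names, and the choice of `openpyxl` as the writer are assumptions.

```python
import re

INVALID = re.compile(r"[\[\]:*?/\\]")  # characters Excel rejects in sheet names
MILESTONE_HEADER = ["Milestone", "Target Date", "Actual Date", "Status", "Notes"]
ACTION_HEADER = ["Action", "Deal", "Owner", "Due Date", "Priority", "Status"]


def tab_name(name, taken):
    """Return a cleaned, unique (case-insensitive) name of at most 31 chars."""
    base = INVALID.sub("-", name)[:31]
    candidate, n = base, 2
    while candidate.lower() in taken:
        suffix = f" ({n})"
        candidate = base[:31 - len(suffix)] + suffix
        n += 1
    taken.add(candidate.lower())
    return candidate


def build_layout(deals, actions, review_lines):
    """Map each tab title to its rows; titles and columns are hypothetical."""
    taken = {"pipeline", "action items", "weekly review"}
    layout = {"Pipeline": [["Deal", "Stage", "Size"]]
              + [[d["name"], d["stage"], d["size"]] for d in deals]}
    for d in deals:
        layout[tab_name(d["name"], taken)] = [MILESTONE_HEADER] + d["milestones"]
    layout["Action Items"] = [ACTION_HEADER] + actions
    layout["Weekly Review"] = [[line] for line in review_lines]
    return layout


def save(layout, path):
    """Write the layout to .xlsx; assumption: openpyxl is installed."""
    from openpyxl import Workbook
    wb = Workbook()
    wb.remove(wb.active)  # drop the default empty sheet
    for title, rows in layout.items():
        ws = wb.create_sheet(title=title)
        for row in rows:
            ws.append(row)
    wb.save(path)


# Hypothetical sample deal whose name contains a rejected character.
layout = build_layout(
    [{"name": "Project A/B", "stage": "IOI", "size": 500, "milestones": []}],
    actions=[], review_lines=["Project A/B: IOIs under review"])
print(list(layout))  # ['Pipeline', 'Project A-B', 'Action Items', 'Weekly Review']
```

Keeping the layout separate from the writer lets the same rows feed the optional Markdown summary.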

## Important Notes

- Update the tracker at least weekly; a stale tracker is worse than none because people act on outdated status
- Flag deals whose milestones are slipping; early warning prevents surprises
- Give every action item a named owner and a due date; items without them don't get done
- Show deal stage, size, and likelihood of close in the pipeline view to support revenue forecasting
- Keep notes on buyer/investor feedback; recurring patterns inform strategy adjustments
- Archive closed and dead deals separately to keep the active view clean
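
The forecasting, staleness, and archiving notes above can be sketched together. This assumes a simple probability-weighted estimate (deal size × fee rate × likelihood) with a flat success-fee rate per deal; the fee rates, field names, and sample values are hypothetical, and real fee structures (retainers, tiers, minimums) would need their own handling.

```python
from datetime import date


def active(deals):
    """Exclude archived (closed or dead) deals from the active view."""
    return [d for d in deals if d["state"] == "active"]


def weighted_fees(deals):
    """Sum size * fee_rate * likelihood; assumption: flat success fee."""
    return sum(d["size"] * d["fee_rate"] * d["likelihood"] for d in active(deals))


def stale(deals, today, max_age_days=7):
    """List active deals last updated more than max_age_days ago."""
    return [d["name"] for d in active(deals)
            if (today - d["updated"]).days > max_age_days]


# Hypothetical sample deals; size is assumed to be in millions.
deals = [
    {"name": "Project A", "state": "active", "size": 500, "fee_rate": 0.010,
     "likelihood": 0.5, "updated": date(2025, 3, 7)},
    {"name": "Project B", "state": "active", "size": 200, "fee_rate": 0.015,
     "likelihood": 0.2, "updated": date(2025, 2, 20)},
    {"name": "Project C", "state": "dead", "size": 900, "fee_rate": 0.010,
     "likelihood": 0.0, "updated": date(2025, 1, 6)},
]
print(f"{weighted_fees(deals):.1f}")       # 3.1
print(stale(deals, date(2025, 3, 10)))     # ['Project B']
```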
