---
name: merger-model
description: Build accretion/dilution analysis for M&A transactions. Models pro forma EPS impact, synergy sensitivities, and purchase price allocation. Use when evaluating a potential acquisition, preparing merger consequences analysis for a pitch, or advising on deal terms. Triggers on "merger model", "accretion dilution", "M&A model", "pro forma EPS", "merger consequences", or "deal impact analysis".
---

# Merger Model

## Workflow

### Step 1: Gather Inputs

**Acquirer:**
- Company name, current share price, shares outstanding
- LTM and NTM EPS (GAAP and adjusted)
- P/E multiple
- Pre-tax cost of debt, pre-tax yield on cash, marginal tax rate
- Cash on balance sheet, existing debt

**Target:**
- Company name, current share price, shares outstanding (if public)
- LTM and NTM EPS or net income
- Enterprise value or equity value, plus net debt and EBITDA (both needed in Step 2)

**Deal Terms:**
- Offer price per share (or premium to current share price)
- Consideration mix: % cash vs. % stock
- New debt raised to fund cash portion
- Expected synergies (revenue and cost) and phase-in timeline
- Transaction fees and financing costs
- Expected close date

### Step 2: Purchase Price Analysis

| Item | Value |
|------|-------|
| Offer price per share | |
| Premium to current share price | |
| Equity value | |
| Plus: net debt assumed | |
| Enterprise value | |
| EV / EBITDA implied | |
| P/E implied | |
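
The table rows follow from six inputs. A minimal sketch, assuming a fixed diluted share count (no treasury-stock-method recalculation at the offer price); the function name, parameters, and figures are hypothetical, with amounts in millions except per-share values:

```python
def purchase_price(offer, current, shares, net_debt, ebitda, net_income):
    """Hypothetical helper: fill in the Step 2 table."""
    equity_value = offer * shares  # assumes a fixed diluted share count
    enterprise_value = equity_value + net_debt
    return {
        "premium": offer / current - 1,
        "equity_value": equity_value,
        "enterprise_value": enterprise_value,
        "ev_ebitda": enterprise_value / ebitda,
        "pe": equity_value / net_income,  # equivalent to offer price / target EPS
    }


# Hypothetical inputs, for illustration only
deal = purchase_price(offer=50.0, current=40.0, shares=20.0,
                      net_debt=200.0, ebitda=120.0, net_income=50.0)
print(f"{deal['premium']:.0%} premium, {deal['ev_ebitda']:.1f}x EBITDA, {deal['pe']:.1f}x P/E")
# prints "25% premium, 10.0x EBITDA, 20.0x P/E"
```

If the target has options outstanding, a higher offer puts more of them in the money, so the share count should be recomputed at the offer price.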

### Step 3: Sources & Uses

| Sources | $ | Uses | $ |
|---------|---|------|---|
| New debt | | Equity purchase price | |
| Cash on hand | | Refinance target debt | |
| New equity issued | | Transaction fees | |
| | | Financing fees | |
| **Total** | | **Total** | |
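
Total sources must equal total uses, so one line has to act as the plug. A minimal sketch, assuming cash on hand is the plug and new equity equals the stock share of the purchase price; the function name, parameters, and figures (in millions) are hypothetical:

```python
def sources_and_uses(equity_price, stock_pct, refi_debt, deal_fees,
                     financing_fees, new_debt, cash_available):
    """Hypothetical helper: balance the Step 3 table with cash as the plug."""
    uses = {
        "Equity purchase price": equity_price,
        "Refinance target debt": refi_debt,
        "Transaction fees": deal_fees,
        "Financing fees": financing_fees,
    }
    new_equity = equity_price * stock_pct
    # Assumption: cash covers whatever debt and stock do not
    cash_needed = sum(uses.values()) - new_debt - new_equity
    if not 0 <= cash_needed <= cash_available:
        raise ValueError(f"Cash plug of {cash_needed:.1f} is not fundable")
    sources = {
        "New debt": new_debt,
        "Cash on hand": cash_needed,
        "New equity issued": new_equity,
    }
    return sources, uses


# Hypothetical inputs, for illustration only
sources, uses = sources_and_uses(equity_price=1000.0, stock_pct=0.5,
                                 refi_debt=200.0, deal_fees=20.0,
                                 financing_fees=10.0, new_debt=500.0,
                                 cash_available=300.0)
print(sources["Cash on hand"], sum(sources.values()), sum(uses.values()))
# prints "230.0 1230.0 1230.0"
```

The range check catches both a plug larger than the acquirer's cash balance and a negative plug, which signals the deal is over-funded.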

### Step 4: Pro Forma EPS (Accretion / Dilution)

Calculate for each of Years 1-3:

| | Standalone | Pro Forma | Accretion/(Dilution) |
|---|-----------|-----------|---------------------|
| Acquirer net income | | | |
| Plus: target net income | | | |
| Plus: synergies (after tax) | | | |
| Less: foregone interest on cash (after tax) | | | |
| Less: new debt interest (after tax) | | | |
| Less: intangible amortization (after tax) | | | |
| Pro forma net income | | | |
| Pro forma shares | | | |
| **Pro forma EPS** | | | |
| **Accretion / (Dilution) %** | | | |
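
The bridge above can be sketched as follows, assuming new shares are issued at the acquirer's current price, every adjustment is taxed at one marginal rate, and only the rows in the table are modeled (no interest saved on refinanced target debt, no fee amortization). The function name, parameters, phase-in schedule, and figures (in millions except per-share values) are hypothetical:

```python
def pro_forma_eps(acq_ni, tgt_ni, synergies, acq_shares, acq_price,
                  stock_issued, cash_used, cash_yield, new_debt, debt_rate,
                  amortization, tax_rate):
    """Hypothetical helper: return (pro forma EPS, accretion as a fraction)."""
    # Net the pre-tax adjustments, then tax-effect them once
    pre_tax = (synergies - cash_used * cash_yield
               - new_debt * debt_rate - amortization)
    pf_ni = acq_ni + tgt_ni + pre_tax * (1 - tax_rate)
    pf_shares = acq_shares + stock_issued / acq_price
    pf_eps = pf_ni / pf_shares
    standalone_eps = acq_ni / acq_shares
    return pf_eps, pf_eps / standalone_eps - 1


# Hypothetical inputs, for illustration only
terms = dict(acq_shares=100.0, acq_price=60.0, stock_issued=500.0,
             cash_used=230.0, cash_yield=0.03, new_debt=500.0,
             debt_rate=0.06, amortization=20.0, tax_rate=0.25)
run_rate_synergies = 50.0
years = [  # (acquirer NI, target NI, synergy phase-in)
    (400.0, 50.0, 0.50),
    (420.0, 55.0, 0.75),
    (440.0, 60.0, 1.00),
]

results = [pro_forma_eps(a, t, run_rate_synergies * p, **terms)
           for a, t, p in years]
for year, (eps, accretion) in enumerate(results, start=1):
    print(f"Year {year}: EPS {eps:.2f}, accretion {accretion:+.1%}")
```

Setting `amortization` to zero removes deal-related amortization and approximates the adjusted (cash) EPS view.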

### Step 5: Sensitivity Analysis

**Accretion/Dilution vs. Synergies and Offer Premium:**

| Offer premium | $0M synergies | $25M synergies | $50M synergies | $75M synergies | $100M synergies |
|---|---------|----------|----------|----------|-----------|
| 15% premium | | | | | |
| 20% premium | | | | | |
| 25% premium | | | | | |
| 30% premium | | | | | |
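
Each cell reruns the EPS bridge with a different premium and synergy figure. A minimal sketch, assuming synergies are pre-tax, the mix is 50/50, the cash half is fully debt-funded, and cash used and amortization stay fixed as the premium moves; all names and constants (in millions except per-share values) are hypothetical:

```python
# Hypothetical deal constants, for illustration only
ACQ_NI, ACQ_SHARES, ACQ_PRICE = 400.0, 100.0, 60.0
TGT_NI, TGT_SHARES, TGT_PRICE = 50.0, 20.0, 40.0
STOCK_PCT, DEBT_RATE, TAX_RATE = 0.5, 0.06, 0.25
FOREGONE_INTEREST, AMORTIZATION = 6.9, 20.0  # assumed fixed across the grid


def accretion(premium, synergies):
    """Hypothetical helper: Year 1 accretion for one grid cell."""
    equity_price = TGT_PRICE * (1 + premium) * TGT_SHARES
    new_shares = equity_price * STOCK_PCT / ACQ_PRICE
    interest = equity_price * (1 - STOCK_PCT) * DEBT_RATE  # cash part is debt-funded
    pre_tax = synergies - FOREGONE_INTEREST - interest - AMORTIZATION
    pf_eps = (ACQ_NI + TGT_NI + pre_tax * (1 - TAX_RATE)) / (ACQ_SHARES + new_shares)
    return pf_eps / (ACQ_NI / ACQ_SHARES) - 1


premiums = [0.15, 0.20, 0.25, 0.30]
synergy_cases = [0, 25, 50, 75, 100]
grid = {p: [accretion(p, s) for s in synergy_cases] for p in premiums}
for p, row in grid.items():
    print(f"{p:.0%} premium:", "  ".join(f"{x:+.1%}" for x in row))
```

As a sanity check, accretion should rise from left to right and fall from top to bottom.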

**Accretion/Dilution vs. Cash/Stock Mix:**

| Year | 100% cash | 75% cash / 25% stock | 50% cash / 50% stock | 25% cash / 75% stock | 100% stock |
|---|-----------|-------|-------|-------|------------|
| Year 1 | | | | | |
| Year 2 | | | | | |
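
The mix trades interest expense against new shares. A minimal sketch, assuming the cash portion is fully debt-funded at a rate that does not change with leverage; all names and constants (in millions except per-share values) are hypothetical:

```python
# Hypothetical deal constants, for illustration only
EQUITY_PRICE, ACQ_SHARES, ACQ_PRICE = 1000.0, 100.0, 60.0
DEBT_RATE, TAX_RATE = 0.06, 0.25  # debt rate assumed constant across mixes
FOREGONE_INTEREST, AMORTIZATION = 6.9, 20.0
YEARS = {  # year: (acquirer NI, target NI, phased pre-tax synergies)
    1: (400.0, 50.0, 25.0),
    2: (420.0, 55.0, 37.5),
}


def accretion_by_mix(cash_pct, acq_ni, tgt_ni, synergies):
    """Hypothetical helper: accretion for one cash/stock mix."""
    interest = EQUITY_PRICE * cash_pct * DEBT_RATE
    new_shares = EQUITY_PRICE * (1 - cash_pct) / ACQ_PRICE
    pre_tax = synergies - FOREGONE_INTEREST - interest - AMORTIZATION
    pf_eps = (acq_ni + tgt_ni + pre_tax * (1 - TAX_RATE)) / (ACQ_SHARES + new_shares)
    return pf_eps / (acq_ni / ACQ_SHARES) - 1


cash_mixes = [1.0, 0.75, 0.5, 0.25, 0.0]
table = {y: [accretion_by_mix(c, *inputs) for c in cash_mixes]
         for y, inputs in YEARS.items()}
for year, row in table.items():
    print(f"Year {year}:", "  ".join(f"{x:+.1%}" for x in row))
```

With these inputs the after-tax cost of debt (4.5%) is below the acquirer's Year 1 earnings yield (4.00 / 60, about 6.7%), so accretion falls as the stock share rises.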

### Step 6: Breakeven Synergies

Calculate the minimum pre-tax synergies needed for the deal to be EPS-neutral in Year 1, i.e. for pro forma EPS to equal the acquirer's standalone EPS.
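
Because EPS is linear in synergies, the breakeven can be solved directly rather than by goal seek: find the net income shortfall, then gross it up for tax. A minimal sketch, assuming synergies are taxed at the marginal rate; the function name, parameters, 50% phase-in, and figures (in millions except per-share values) are hypothetical:

```python
def breakeven_synergies(standalone_eps, pf_shares, pf_ni_ex_synergies, tax_rate):
    """Hypothetical helper: pre-tax synergies that make the deal EPS-neutral."""
    required_ni = standalone_eps * pf_shares
    shortfall = required_ni - pf_ni_ex_synergies
    # A negative shortfall means the deal is accretive with no synergies
    return max(0.0, shortfall / (1 - tax_rate))


# Hypothetical inputs, for illustration only
pf_shares = 100.0 + 500.0 / 60.0  # existing shares plus shares issued
pf_ni_ex_synergies = 407.325      # combined NI after financing and amortization
year1 = breakeven_synergies(4.00, pf_shares, pf_ni_ex_synergies, 0.25)
run_rate = year1 / 0.50           # assumes 50% of run-rate is realized in Year 1
print(f"Year 1: {year1:.1f}, run-rate: {run_rate:.1f}")
# prints "Year 1: 34.7, run-rate: 69.4"
```

Reporting both figures avoids comparing a Year 1 breakeven against a run-rate synergy target.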

### Step 7: Output

- Excel workbook with:
  - Assumptions tab
  - Sources & uses
  - Pro forma income statement
  - Accretion/dilution summary
  - Sensitivity tables
  - Breakeven analysis
- One-page merger consequences summary for pitch book

## Important Notes

- Always show both GAAP and adjusted (cash) EPS where relevant
- Stock deals: use the acquirer's current price for the exchange ratio (offer price / acquirer price) and show the dilution from new shares
- Include purchase price allocation: it sets goodwill and the intangible amortization that reduces GAAP EPS
- Synergy phase-in is critical: Year 1 often captures only 25-50% of run-rate synergies
- Don't forget foregone interest income on cash used and new interest expense on debt raised
- Tax rate on synergies and interest adjustments should match the acquirer's marginal rate
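
The purchase price allocation note feeds the amortization row in Step 4. A minimal sketch, assuming a share acquisition with no tax basis step-up (so the write-up creates a deferred tax liability), identifiable intangibles as the only fair-value adjustment, and straight-line amortization; the function name, parameters, and figures (in millions) are hypothetical:

```python
def allocate_purchase_price(equity_price, book_equity, existing_goodwill,
                            intangibles_writeup, useful_life, tax_rate):
    """Hypothetical helper: return (goodwill, deferred tax liability, annual amortization)."""
    # Assumption: no tax basis step-up, so the write-up creates a DTL
    dtl = intangibles_writeup * tax_rate
    # The target's existing goodwill is eliminated before new goodwill is measured
    net_identifiable = book_equity - existing_goodwill + intangibles_writeup - dtl
    goodwill = equity_price - net_identifiable
    amortization = intangibles_writeup / useful_life  # straight-line, pre-tax
    return goodwill, dtl, amortization


# Hypothetical inputs, for illustration only
goodwill, dtl, amortization = allocate_purchase_price(
    equity_price=1000.0, book_equity=400.0, existing_goodwill=50.0,
    intangibles_writeup=200.0, useful_life=10, tax_rate=0.25)
print(goodwill, dtl, amortization)
# prints "500.0 50.0 20.0"
```

Public companies reporting under US GAAP test goodwill for impairment rather than amortizing it, so allocating more of the price to finite-lived intangibles lowers GAAP EPS.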
