---
name: process-letter
description: Draft process letters and bid instructions for sell-side M&A processes. Covers initial indication of interest (IOI) instructions, final bid procedures, and management meeting logistics. Triggers on "process letter", "bid instructions", "IOI letter", "bid procedures", "final round letter", or "management meeting invite".
---

# Process Letter

## Workflow

### Step 1: Determine Letter Type

- **Initial process letter**: Sent with the teaser or confidential information memorandum (CIM) to outline the process and IOI requirements
- **IOI instructions**: Specific requirements for first-round indications of interest
- **Second round / final bid letter**: Instructions for submitting binding offers after diligence
- **Management meeting invitation**: Logistics for management presentations, in person or by video
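
A minimal sketch of routing a request to a letter type, using the trigger phrases from this skill's description. The names `LetterType`, `TRIGGERS`, and `candidate_types` are hypothetical, and the phrase-to-type mapping is an assumption: "bid instructions" and "bid procedures" are treated as ambiguous because either round could be meant.

```python
from enum import Enum


class LetterType(Enum):
    """The four letter types listed in Step 1 (hypothetical enum)."""
    INITIAL = "initial process letter"
    IOI = "IOI instructions"
    FINAL_BID = "second round / final bid letter"
    MGMT_MEETING = "management meeting invitation"


# Assumed mapping. Specific phrases come first so the generic
# "process letter" only matches when nothing narrower does.
TRIGGERS = {
    "management meeting invite": [LetterType.MGMT_MEETING],
    "final round letter": [LetterType.FINAL_BID],
    "ioi letter": [LetterType.IOI],
    "bid instructions": [LetterType.IOI, LetterType.FINAL_BID],
    "bid procedures": [LetterType.IOI, LetterType.FINAL_BID],
    "process letter": [LetterType.INITIAL],
}


def candidate_types(request: str) -> list:
    """Return the letter types for the first matching phrase, or [] if none match."""
    text = request.lower()
    for phrase, types in TRIGGERS.items():
        if phrase in text:
            return list(types)
    return []
```

If the result is empty or holds more than one type, ask which round the process is in before drafting.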

### Step 2: Initial Process Letter / IOI Instructions

**Header:**
- Date, deal code name
- "Confidential" marking
- Addressee: the prospective buyer

**Sections:**

1. **Introduction**: Brief overview of the opportunity and the seller's objectives
2. **Process Overview**: Timeline, key dates, expected number of rounds
3. **IOI Requirements**: What to include in the initial indication:
   - Proposed valuation range (enterprise value)
   - Form of consideration (cash, stock, earnout, rollover)
   - Financing sources and certainty
   - Key due diligence requirements
   - Indicative timeline to close
   - Any conditions or contingencies
   - Brief description of the buyer and strategic rationale
4. **Submission Details**: Where to send the IOI, the deadline (date and time), and the required format
5. **Confidentiality Reminder**: Reference to the NDA and the terms of data room access
6. **Contact Information**: Banker contacts for questions
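
The seven IOI requirements double as a checklist for reviewing responses. One rough sketch, assuming each IOI has been transcribed into a record: the `IOI` class, its field names, and `review_ioi` are hypothetical, and the valuation range is assumed to be a (low, high) pair in a single currency unit.

```python
from dataclasses import dataclass, fields
from typing import Optional, Tuple


@dataclass
class IOI:
    """Hypothetical record with one field per IOI requirement; None means not addressed."""
    ev_range: Optional[Tuple[float, float]] = None  # assumed (low, high) enterprise value
    consideration: Optional[str] = None             # cash, stock, earnout, rollover
    financing: Optional[str] = None                 # sources and certainty
    diligence: Optional[str] = None                 # key due diligence requirements
    timeline: Optional[str] = None                  # indicative timeline to close
    conditions: Optional[str] = None                # use "none" if the buyer states none
    buyer_rationale: Optional[str] = None           # buyer description and rationale


def review_ioi(ioi: IOI) -> list:
    """List unaddressed requirements and flag an inverted valuation range."""
    issues = [f"missing: {f.name}" for f in fields(ioi) if getattr(ioi, f.name) is None]
    if ioi.ev_range is not None and ioi.ev_range[0] > ioi.ev_range[1]:
        issues.append("ev_range: low exceeds high")
    return issues


# Illustrative values only.
draft = IOI(ev_range=(400, 450), consideration="cash", financing="cash on hand",
            diligence="financial, legal", conditions="none",
            buyer_rationale="strategic acquirer")
print(review_ioi(draft))  # ['missing: timeline']
```

Separating an explicit "none" from a blank field keeps a buyer's silence on conditions from being read as an unconditional bid.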

### Step 3: Final Bid / Second Round Letter

Additional requirements beyond the IOI:

1. **Markup of purchase agreement**: Provide the draft stock or asset purchase agreement (SPA/APA) and request a markup
2. **Detailed financing commitments**: Require committed financing letters
3. **Remaining diligence items**: Specify what confirmatory diligence is expected
4. **Exclusivity terms**: Duration and conditions of any exclusivity period
5. **Regulatory analysis**: Antitrust filing requirements and timeline
6. **Key personnel terms**: Employment agreements, compensation, rollover equity
7. **Binding vs. non-binding**: Clarify what is binding at this stage
8. **Evaluation criteria**: How bids will be evaluated (price, certainty, speed, fit)
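
One way the four evaluation criteria could be compared internally is a simple weighted score. This is a sketch, not a prescribed method: the weights, the 0-10 rating scale, the bidder names, and the functions `score` and `rank_bids` are all hypothetical.

```python
# Hypothetical weights in percent; they must sum to 100.
WEIGHTS = {"price": 50, "certainty": 25, "speed": 15, "fit": 10}
assert sum(WEIGHTS.values()) == 100


def score(ratings: dict) -> float:
    """Weighted average of assumed 0-10 ratings across the criteria."""
    return sum(WEIGHTS[c] * ratings[c] for c in WEIGHTS) / 100


def rank_bids(bids: dict) -> list:
    """Return (bidder, score) pairs, highest score first."""
    scored = [(name, score(ratings)) for name, ratings in bids.items()]
    return sorted(scored, key=lambda pair: pair[1], reverse=True)


# Illustrative ratings only.
bids = {
    "Bidder A": {"price": 9, "certainty": 5, "speed": 6, "fit": 7},
    "Bidder B": {"price": 8, "certainty": 9, "speed": 8, "fit": 6},
}
print(rank_bids(bids))  # [('Bidder B', 8.05), ('Bidder A', 7.35)]
```

Under these assumed weights, the bid with the lower price rating ranks first because of its stronger certainty and speed.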

### Step 4: Management Meeting Invitation

1. **Logistics**: Date, time, location (or video link), duration
2. **Attendees**: Who from the company will present and who from the buyer should attend
3. **Agenda**: Typical management presentation agenda (overview, financials, operations, growth, Q&A)
4. **Ground rules**: No recording, confidentiality, Q&A format
5. **Materials**: What will be distributed (presentation deck, data room access)
6. **Follow-up**: Process for submitting additional questions after the meeting
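
To keep the stated duration consistent with the agenda, both can be derived from one list of time slots. A minimal sketch, assuming back-to-back sessions with no breaks; the start time, session lengths, and `build_agenda` helper are hypothetical.

```python
from datetime import datetime, timedelta

# Topics come from the agenda above; the minutes are hypothetical.
SESSIONS = [("Overview", 30), ("Financials", 45), ("Operations", 45),
            ("Growth", 30), ("Q&A", 30)]


def build_agenda(start: datetime, sessions: list) -> tuple:
    """Return formatted agenda lines and the total meeting duration."""
    lines, current = [], start
    for topic, minutes in sessions:
        end = current + timedelta(minutes=minutes)
        lines.append(f"{current:%H:%M}-{end:%H:%M} {topic}")
        current = end  # the next session starts when this one ends
    return lines, current - start


agenda, duration = build_agenda(datetime(2025, 3, 3, 9, 0), SESSIONS)
print("\n".join(agenda))
print(duration)  # 3:00:00
```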

### Step 5: Output

- Word document (.docx) with professional letter formatting
- Firm letterhead placeholder
- Tracked-changes version for client review
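
A .docx file is a ZIP package of XML parts, and tracked changes are stored as `w:ins` and `w:del` elements. The sketch below writes a bare, unstyled package with a letterhead placeholder and one tracked edit using only the standard library; `build_docx`, the segment format, the author name, and the sample text are hypothetical, and a real letter would also need styles.

```python
import io
import itertools
import zipfile
from xml.sax.saxutils import escape, quoteattr

BASE = "http://schemas.openxmlformats.org"
W_NS = f"{BASE}/wordprocessingml/2006/main"
CONTENT_TYPES = (
    f'<Types xmlns="{BASE}/package/2006/content-types">'
    '<Default Extension="rels" '
    'ContentType="application/vnd.openxmlformats-package.relationships+xml"/>'
    '<Default Extension="xml" ContentType="application/xml"/>'
    '<Override PartName="/word/document.xml" ContentType="application/'
    'vnd.openxmlformats-officedocument.wordprocessingml.document.main+xml"/>'
    '</Types>'
)
RELS = (
    f'<Relationships xmlns="{BASE}/package/2006/relationships">'
    f'<Relationship Id="rId1" Type="{BASE}/officeDocument/2006/relationships/'
    'officeDocument" Target="word/document.xml"/></Relationships>'
)


def run(text: str, tag: str = "w:t") -> str:
    """Wrap escaped text in a run, preserving leading and trailing spaces."""
    return f'<w:r><{tag} xml:space="preserve">{escape(text)}</{tag}></w:r>'


def build_docx(paragraphs: list, author: str) -> bytes:
    """Each paragraph is a hypothetical list of ("keep" | "ins" | "del", text) segments."""
    ids = itertools.count(1)  # each tracked change gets its own id
    body = []
    for segments in paragraphs:
        parts = []
        for kind, text in segments:
            if kind == "keep":
                parts.append(run(text))
            elif kind in ("ins", "del"):
                # Deleted text uses w:delText instead of w:t.
                tag = "w:t" if kind == "ins" else "w:delText"
                attrs = f'w:id="{next(ids)}" w:author={quoteattr(author)}'
                parts.append(f"<w:{kind} {attrs}>{run(text, tag)}</w:{kind}>")
            else:
                raise ValueError(f"unknown segment kind: {kind}")
        body.append("<w:p>" + "".join(parts) + "</w:p>")
    document = (f'<w:document xmlns:w="{W_NS}"><w:body>'
                + "".join(body) + "</w:body></w:document>")
    buffer = io.BytesIO()
    with zipfile.ZipFile(buffer, "w", zipfile.ZIP_DEFLATED) as package:
        package.writestr("[Content_Types].xml", CONTENT_TYPES)
        package.writestr("_rels/.rels", RELS)
        package.writestr("word/document.xml", document)
    return buffer.getvalue()


# Illustrative text only.
data = build_docx([
    [("keep", "[Firm letterhead]")],
    [("keep", "Confidential")],
    [("keep", "IOIs are due in "), ("del", "two"), ("ins", "three"), ("keep", " weeks.")],
], author="Deal team")
```

Writing `data` to a file with a `.docx` extension should show "two" struck out and "three" inserted, ready for the client to accept or reject.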

## Important Notes

- Process letters set the tone for the entire deal, so be clear, professional, and organized
- Deadlines should be firm but reasonable: typically 2-3 weeks for IOIs and 3-4 weeks for final bids
- Always include the evaluation criteria; buyers want to know how they'll be judged
- Coordinate with legal on any representations or commitments in the letter
- The client should review and approve the letter before it is sent; they may want to adjust tone or terms
- Keep a log of who received each letter and when; this becomes the process tracker
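
The deadline guidance and the distribution log can be sketched together. The week ranges come from the notes above; counting from the send date, the CSV columns, the recipient name, and the helpers `deadline_window` and `tracker_csv` are assumptions for illustration.

```python
import csv
import io
from datetime import date, timedelta

# Typical ranges from the notes, in weeks.
WINDOW_WEEKS = {"ioi": (2, 3), "final": (3, 4)}


def deadline_window(letter: str, sent: date) -> tuple:
    """Earliest and latest typical deadline, assumed to count from the send date."""
    low, high = WINDOW_WEEKS[letter]
    return sent + timedelta(weeks=low), sent + timedelta(weeks=high)


def tracker_csv(entries: list) -> str:
    """Render (recipient, letter, sent, deadline) rows, flagging atypical deadlines."""
    out = io.StringIO()
    writer = csv.writer(out, lineterminator="\n")
    writer.writerow(["recipient", "letter", "sent", "deadline", "in_window"])  # hypothetical columns
    for recipient, letter, sent, deadline in entries:
        earliest, latest = deadline_window(letter, sent)
        writer.writerow([recipient, letter, sent, deadline, earliest <= deadline <= latest])
    return out.getvalue()


# Illustrative entry only.
log = [("Buyer A", "ioi", date(2025, 3, 3), date(2025, 3, 21))]
print(tracker_csv(log), end="")
```

The window ignores holidays and time of day, so confirm the exact date and time before the letter goes out.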
