---
name: fsi-strip-profile
description: |
  Creates professional investment banking strip profiles (company profiles) for pitch books, deal materials, and client presentations. Generates 1-4 information-dense slides with quadrant layouts, charts, and tables.
---

## Workflow

### 1. Clarify Requirements
- **Ask the user**: Single-slide or multi-slide (3-4 slides)?
- **Ask the user**: Any specific focus areas or topics to emphasize?
- **Only after user confirms**, proceed to research

### 2. Research & Planning
**Data Sources:**
- **Primary**: Company filings (BamSEC, SEC EDGAR - "Item 1. Business", MD&A), investor presentations, corporate website
- **Market data**: Bloomberg, FactSet, CapIQ (price, shares, market cap, net debt, EV, ownership)
- **Estimates**: FactSet/CapIQ consensus for NTM revenue, EBITDA, EPS
- **News**: Press releases from last 90 days, M&A activity, guidance changes

**Required Metrics:**
- **Financials**: Revenue, EBITDA, margins (%), EPS, FCF for ±3 years (3 historical, 3 projected)
- **Valuation**: Market Cap, EV, EV/Revenue, EV/EBITDA, P/E multiples
- **Growth**: YoY growth rates (%)
- **Ownership**: Top 5 shareholders with % ownership
- **Segments**: Product mix and/or geographic mix (% breakdown)
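
The valuation and growth metrics can be derived from a few raw inputs. A minimal sketch, assuming a simplified EV (market cap + net debt, ignoring minority interest and preferred stock); the helper names and all input numbers are hypothetical:
```javascript
// Hypothetical helper. Assumes shares and all amounts use the same scale (e.g. billions).
function valuation({ price, shares, netDebt, revenue, ebitda, eps }) {
  const marketCap = price * shares;
  const ev = marketCap + netDebt; // Assumption: simplified EV, no minorities or preferred
  return {
    marketCap,
    ev,
    evRevenue: ev / revenue,
    evEbitda: ev / ebitda,
    pe: price / eps,
  };
}

// Year-over-year growth, in percent
function yoy(current, prior) {
  return (current / prior - 1) * 100;
}

// Placeholder inputs, not real company data
const v = valuation({ price: 50, shares: 2, netDebt: 20, revenue: 60, ebitda: 10, eps: 2.5 });
console.log(v.ev, v.evEbitda, v.pe); // 120 12 20
console.log(yoy(125, 100)); // 25
```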

**Normalization:**
- Convert all amounts to consistent currency
- Scale consistently ($mm or $bn throughout, not mixed)
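
One way to enforce both rules is to pass every figure through a single conversion step. A minimal sketch, assuming USD as the target currency; `normalize` is a hypothetical helper and the FX rate is a placeholder:
```javascript
const SCALE = { mm: 1e6, bn: 1e9 };

// Hypothetical helper: convert an amount to USD, then express it in the target scale
function normalize({ value, scale, currency }, fxToUsd, targetScale) {
  const rate = fxToUsd[currency];
  if (rate === undefined) throw new Error(`Missing FX rate for ${currency}`);
  return (value * SCALE[scale] * rate) / SCALE[targetScale];
}

const fx = { USD: 1, EUR: 1.25 }; // Placeholder rates: source real ones from market data
console.log(normalize({ value: 800, scale: 'mm', currency: 'EUR' }, fx, 'bn')); // 1
console.log(normalize({ value: 2.5, scale: 'bn', currency: 'USD' }, fx, 'mm')); // 2500
```
Throwing on a missing rate keeps an unconverted figure from silently reaching a slide.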

**Before Building:**
- Print outline to chat with 4-5 bullet points per item (actual numbers, no placeholders)
- Print style choices: fonts, colors (hex codes), chart types for each data set
- Get user alignment: "Does this outline and visual strategy align with your vision?"

### 3. Slide-by-Slide Creation
**CRITICAL: You MUST create ONE slide at a time and get user approval before proceeding to the next slide.**

**For EACH slide:**
1. Create ONLY this one slide with PptxGenJS
2. **MANDATORY: Convert to image for review** - You MUST convert slides to images so you can visually verify them:
   ```bash
   soffice --headless --convert-to pdf presentation.pptx
   # Set -f (first page) and -l (last page) to the number of the slide under review
   pdftoppm -jpeg -r 150 -f 1 -l 1 presentation.pdf slide
   ```
3. **MANDATORY VISUAL REVIEW**: You MUST carefully examine the rendered slide image before proceeding:
   - **Text overlap check**: Scan every text element - do any labels, bullets, or titles collide with each other?
   - **Text cutoff check**: Is any text truncated at boundaries? Are all words fully visible?
   - **Chart boundary check**: Do charts stay within their containers? Are ALL axis labels fully visible?
   - **Quadrant integrity**: Does content in one quadrant bleed into adjacent quadrants?
4. **If ANY overlap or cutoff is detected**: Fix immediately using these strategies in order:
   - **First**: Reduce font size (go down 1-2pt)
   - **Second**: Shorten text (abbreviate, remove less critical info)
   - **Third**: Adjust element positions or container sizes
   - **Re-render and verify again** - do not proceed until all text fits cleanly
5. Show slide image to user with download link
6. **STOP and wait for explicit user approval** before creating the next slide. Do NOT proceed until user confirms.
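
The render step can be wrapped so it targets whichever slide is under review. A minimal sketch, assuming `soffice` and `pdftoppm` are on the PATH and the `.pptx` file is in the current directory; `renderCommands` and `renderSlide` are hypothetical names:
```javascript
const { execFileSync } = require('child_process');

// Hypothetical helper: build the two commands that render slide n (1-based) to a JPEG
function renderCommands(pptxFile, n) {
  const pdf = pptxFile.replace(/\.pptx$/i, '.pdf'); // Assumes the file is in the current directory
  const page = String(n);
  return [
    ['soffice', ['--headless', '--convert-to', 'pdf', pptxFile]],
    // -singlefile writes slide-<n>.jpg without appending a page-number suffix
    ['pdftoppm', ['-jpeg', '-r', '150', '-f', page, '-l', page, '-singlefile', pdf, `slide-${n}`]],
  ];
}

// Run both commands in order and return the image path to review
function renderSlide(pptxFile, n) {
  for (const [cmd, args] of renderCommands(pptxFile, n)) {
    execFileSync(cmd, args, { stdio: 'inherit' });
  }
  return `slide-${n}.jpg`;
}

// Usage: renderSlide('presentation.pptx', 2);
```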

**YOU MUST CHECK FOR THESE SPECIFIC ISSUES ON EVERY PAGE:**
- Table rows colliding with text below them
- Chart x-axis labels cut off at bottom
- Long bullet points wrapping into adjacent content
- Quadrant content bleeding into adjacent quadrants
- Title text overlapping with content below
- Legend text overlapping with chart elements
- Footer/source text colliding with main content
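
Collisions between element frames can be caught before rendering with a bounding-box test. A minimal sketch, assuming each element's `x/y/w/h` is tracked in a list; the helper names and sample boxes are hypothetical:
```javascript
const EPS = 1e-6; // Tolerance so boxes that merely touch are not flagged

// Two axis-aligned boxes overlap only if they overlap on both axes
function overlaps(a, b) {
  return a.x + a.w > b.x + EPS && b.x + b.w > a.x + EPS &&
         a.y + a.h > b.y + EPS && b.y + b.h > a.y + EPS;
}

// Hypothetical helper: return every colliding pair by name
function findCollisions(boxes) {
  const hits = [];
  for (let i = 0; i < boxes.length; i++) {
    for (let j = i + 1; j < boxes.length; j++) {
      if (overlaps(boxes[i], boxes[j])) hits.push([boxes[i].name, boxes[j].name]);
    }
  }
  return hits;
}

// Placeholder layout in inches: the table ends at y=7.1, below the footer's top edge
const boxes = [
  { name: 'table', x: 0.45, y: 4.1, w: 4.3, h: 3.0 },
  { name: 'footer', x: 0.3, y: 7.0, w: 9.4, h: 0.2 },
  { name: 'chart', x: 5.0, y: 4.1, w: 4.5, h: 2.8 },
];
console.log(findCollisions(boxes)); // [ [ 'table', 'footer' ] ]
```
This only compares frames, so text that overflows its own frame still requires the visual review.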

---

## Slide Format Requirements

### Information Density is Critical

**The #1 goal is MAXIMUM information density.** A busy executive should understand the entire company story in 30 seconds. Fill every quadrant to capacity.

**Per quadrant targets:**
- **Company Overview**: 6-8 bullets minimum (HQ, founded, employees, CEO/CFO, market cap, ticker, industry, key stat)
- **Business & Positioning**: 6-8 bullets (revenue drivers, products, market share %, competitive moat, customer count, geographic mix)
- **Key Financials**: Table with 8-10 rows OR chart + 4-5 key metrics (Revenue, EBITDA, margins, EPS, FCF, growth rates, valuation multiples)
- **Fourth quadrant**: 5-7 bullets (ownership %, recent M&A, developments, catalysts)
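
These targets can be checked against a draft outline before any slide is built. A minimal sketch, assuming the table variant of Key Financials; the key names and `densityIssues` are hypothetical:
```javascript
// [min, max] item counts per quadrant (key names are hypothetical)
const TARGETS = {
  overview: [6, Infinity], // "6-8 bullets minimum", so no maximum
  positioning: [6, 8],
  financialsTable: [8, 10], // Assumes the table variant, counted in rows
  fourth: [5, 7],
};

// Report quadrants that are too sparse or at risk of overflowing
function densityIssues(counts) {
  return Object.entries(TARGETS).flatMap(([key, [min, max]]) => {
    const n = counts[key] ?? 0;
    if (n < min) return [`${key}: ${n} items, add ${min - n}`];
    if (n > max) return [`${key}: ${n} items, check for overflow`];
    return [];
  });
}

console.log(densityIssues({ overview: 5, positioning: 7, financialsTable: 8, fourth: 6 }));
// [ 'overview: 5 items, add 1' ]
```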

**Information packing techniques:**
- Combine related facts: "HQ: Austin, TX; Founded: 2003; 140K employees"
- Always include numbers: "$50B revenue" not "large revenue"
- Add context: "EBITDA margin: 25% (vs. 18% industry avg)"
- Include YoY changes: "Revenue: $125M (+28% YoY)"
- Use percentages: "Enterprise: 62% of revenue"
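
Small formatters keep these patterns consistent across bullets. A minimal sketch, assuming values in millions of dollars; `combine` and `withYoY` are hypothetical helpers:
```javascript
// Hypothetical helper: pack related facts into one bullet
const combine = (facts) => facts.join('; ');

// Hypothetical helper: append the YoY change. Assumes values are in $ millions.
function withYoY(label, value, prior) {
  const pct = Math.round((value / prior - 1) * 100);
  const sign = pct >= 0 ? '+' : ''; // Negative numbers already carry their sign
  return `${label}: $${value}M (${sign}${pct}% YoY)`;
}

console.log(combine(['HQ: Austin, TX', 'Founded: 2003'])); // HQ: Austin, TX; Founded: 2003
console.log(withYoY('Revenue', 128, 100)); // Revenue: $128M (+28% YoY)
```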

**If a quadrant looks sparse, add more:**
- Segment breakdowns with %
- Geographic revenue splits
- Customer concentration (top 10 = X%)
- Recent contract wins with $ values
- Guidance vs. consensus
- Insider ownership %

**Line spacing - use a single textbox per section (python-pptx example):**
```python
def add_section(slide, x, y, w, header_text, bullets, header_size=10, bullet_size=8):
    """Header + bullets in single textbox with natural spacing"""
    tb = slide.shapes.add_textbox(x, y, w, Inches(len(bullets) * 0.18 + 0.3))
    tf = tb.text_frame
    tf.word_wrap = True

    # Header paragraph
    p = tf.paragraphs[0]
    p.text = header_text
    p.font.bold = True
    p.font.size = Pt(header_size)
    p.font.color.rgb = RGBColor(0, 51, 102)
    p.space_after = Pt(6)  # Small gap after header

    # Bullet paragraphs (a plain textbox adds no bullet glyph; include one in the text if needed)
    for bullet in bullets:
        p = tf.add_paragraph()
        p.text = bullet
        p.font.size = Pt(bullet_size)
        p.space_after = Pt(3)
    return tb
```

**Key spacing principles:**
- Put header + bullets in SAME textbox (no separate header textbox)
- Use `space_after = Pt(6)` after header, `Pt(3)` between bullets
- Don't hardcode gaps - let paragraph spacing handle it naturally
- If content overflows, reduce font by 1pt rather than removing content
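
Since slides are built with PptxGenJS, the same principles can be expressed as an array of text runs for one `addText` call. A minimal sketch, assuming `paraSpaceAfter` is honored per run (confirm in the rendered image); `sectionRuns` is a hypothetical helper:
```javascript
// Hypothetical helper: header + bullets as runs for a single textbox
function sectionRuns(header, bullets, { headerSize = 14, bulletSize = 11, color = '003366' } = {}) {
  const head = {
    text: header,
    options: { bold: true, fontSize: headerSize, color, paraSpaceAfter: 6, breakLine: true },
  };
  const body = bullets.map((text, i) => ({
    text,
    options: {
      bullet: { indent: 10 },
      fontSize: bulletSize,
      paraSpaceAfter: 3, // Assumption: applied per paragraph
      breakLine: i < bullets.length - 1, // No trailing break after the last bullet
    },
  }));
  return [head, ...body];
}

const runs = sectionRuns('Company Overview', ['HQ: Austin, TX', 'Founded: 2003']);
// Usage: slide.addText(runs, { x: 0.45, y: 0.6, w: 4.5, h: 3.0, fontFace: 'Arial', valign: 'top' });
```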

### General Slide Rules

- **3-4 dense slides** for multi-slide profiles - use quadrants, columns, tables, charts
- **Bullets for ALL body text** - NEVER paragraphs. **Use ONE textbox per section with all bullets inside** - do NOT create separate textboxes for each bullet point. Use PptxGenJS bullet formatting:
  ```javascript
  // CORRECT: Single textbox with bullet list - each array item becomes a bullet
  // Position in top-left quadrant (Company Overview) - after header with accent bar
  slide.addText(
    [
      { text: 'Headquarters: Austin, Texas; Founded 2003', options: { bullet: { indent: 10 }, breakLine: true } },
      { text: 'Employees: 140,000+ globally across 6 continents', options: { bullet: { indent: 10 }, breakLine: true } },
      { text: 'CEO: Elon Musk; CFO: Vaibhav Taneja', options: { bullet: { indent: 10 }, breakLine: true } },
      { text: 'Market Cap: $850B (#6 globally by market cap)', options: { bullet: { indent: 10 }, breakLine: true } },
      { text: 'Segments: Automotive (85%), Energy (10%), Services (5%)', options: { bullet: { indent: 10 } } }
    ],
    { x: 0.45, y: 0.95, w: 4.5, h: 2.6, fontSize: 11, fontFace: 'Arial', valign: 'top', paraSpaceAfter: 6 }
  );

  // WRONG: Multiple separate textboxes for each bullet - causes alignment issues
  // slide.addText('Headquarters: Austin', { x: 0.5, y: 1.0, bullet: true });
  ```

  **Bullet formatting tips:**
  - `bullet: { indent: 10 }` - controls bullet indentation (smaller = tighter)
  - `paraSpaceAfter: 6` - space after each paragraph in points
  - Pack multiple related facts into each bullet (e.g., "HQ: Austin; Founded: 2003")
  - Include specific numbers and percentages for information density
- **Title case** for titles (not ALL CAPS), left-aligned
- **Consistent fonts** everywhere including tables
- **Company's brand colors** - YOU MUST research actual brand colors via web search before creating slides. Do not guess or assume colors.
- **Follow brand guidelines if provided**

### Visual Reference
See `examples/Nike_Strip_Profile_Example.pptx` for layout inspiration. Adapt colors to each company's brand.

---

## First Page Layout

The first page must pass the "30-second comprehension test" for a busy executive.

### Slide Setup (CRITICAL)
**Use 4:3 aspect ratio** (standard IB pitch book format):
```javascript
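const pptxgen = require('pptxgenjs');

const pptx = new pptxgen();
pptx.layout = 'LAYOUT_4x3';  // 10" wide × 7.5" tall - MUST USE THIS
const slide = pptx.addSlide();  // Target of the slide.add* calls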
```

### Slide Coordinate System
PptxGenJS uses inches. 4:3 slide = **10" wide × 7.5" tall**.
- **x**: horizontal position from left edge (0 = left, 10 = right)
- **y**: vertical position from top edge (0 = top, 7.5 = bottom)
- **Content must stay within bounds** - leave 0.3" margin on all sides
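
The bounds rule reduces to four comparisons per element. A minimal sketch; `withinMargins` is a hypothetical helper and the tolerance is an assumption to absorb floating-point error:
```javascript
const SLIDE = { w: 10, h: 7.5 }; // 4:3 layout, in inches

// Hypothetical helper: true if the box stays inside the slide margins
function withinMargins({ x, y, w, h }, margin = 0.3) {
  const eps = 1e-6; // Assumed tolerance for floating-point sums
  return x >= margin - eps &&
         y >= margin - eps &&
         x + w <= SLIDE.w - margin + eps &&
         y + h <= SLIDE.h - margin + eps;
}

console.log(withinMargins({ x: 5.0, y: 3.7, w: 4.7, h: 3.5 })); // true
console.log(withinMargins({ x: 5.0, y: 4.1, w: 4.5, h: 3.3 })); // false (ends at y=7.4)
```
Pass `margin = 0.2` when checking the title, which sits at y=0.2.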

### First Page Positioning (in inches)
```
┌─────────────────────────────────────────────────────────────────┐
│ y=0.2  Title: Company Name (Ticker)                             │
├────────────────────────────┬────────────────────────────────────┤
│ y=0.6  Company Overview    │ y=0.6  Business & Positioning      │
│ x=0.3, w=4.7               │ x=5.0, w=4.7                       │
│ h=3.0                      │ h=3.0                              │
├────────────────────────────┼────────────────────────────────────┤
│ y=3.7  Key Financials      │ y=3.7  Stock/Recent Developments   │
│ x=0.3, w=4.7               │ x=5.0, w=4.7                       │
│ h=3.5                      │ h=3.5                              │
└────────────────────────────┴────────────────────────────────────┘
                                                            y=7.5
```

### Title Section (y=0.2)
**Company Name (Ticker)** - Example: `Tesla, Inc. (TSLA)`
```javascript
slide.addText('Tesla, Inc. (TSLA)', { x: 0.3, y: 0.2, w: 9.4, h: 0.35, fontSize: 18, bold: true });
```

### 4-Quadrant Layout (y=0.6 to y=7.2)

| Quadrant | Position | Content |
|----------|----------|---------|
| **1** | x=0.3, y=0.6, w=4.7, h=3.0 | **Company Overview**: HQ, founded, key stats, business summary (4-5 bullets) |
| **2** | x=5.0, y=0.6, w=4.7, h=3.0 | **Business & Positioning**: revenue drivers, products/services, competitive position, growth drivers (4-5 bullets) |
| **3** | x=0.3, y=3.7, w=4.7, h=3.5 | **Key Financials**: Revenue, EBITDA, margins, EPS, FCF + Valuation (Mkt Cap, EV, multiples) — **table OR chart, not both** |
| **4** | x=5.0, y=3.7, w=4.7, h=3.5 | **For public companies**: 1Y stock price chart + top shareholders. **For private**: Recent developments or Ownership/M&A history |
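
Defining these positions once and deriving each body area from them avoids drift between quadrants. A minimal sketch; `bodyArea` is a hypothetical helper, and the inset, header height, and gutter values are assumptions to tune:
```javascript
// Quadrant frames in inches, from the layout table
const QUADRANTS = {
  1: { x: 0.3, y: 0.6, w: 4.7, h: 3.0 },
  2: { x: 5.0, y: 0.6, w: 4.7, h: 3.0 },
  3: { x: 0.3, y: 3.7, w: 4.7, h: 3.5 },
  4: { x: 5.0, y: 3.7, w: 4.7, h: 3.5 },
};

const round = (n) => Math.round(n * 100) / 100;

// Hypothetical helper: area left for content below the header (default offsets are assumptions)
function bodyArea(id, { inset = 0.15, headerH = 0.4, gutter = 0.1 } = {}) {
  const q = QUADRANTS[id];
  return {
    x: round(q.x + inset),
    y: round(q.y + headerH),
    w: round(q.w - inset - gutter),
    h: round(q.h - headerH - gutter),
  };
}

console.log(bodyArea(3)); // { x: 0.45, y: 4.1, w: 4.45, h: 3 }
```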

### Font Sizes - USE THESE EXACT VALUES
| Element | Size | Notes |
|---------|------|-------|
| Slide title | 24pt | Bold, company brand color |
| Quadrant headers | 14pt | Bold, with accent bar |
| Body/bullet text | 11pt | Regular weight |
| Table text | 10pt | Use 9pt for dense tables |
| Chart labels | 9pt | Keep labels short |
| Source/footer | 8pt | Bottom of slide |

**CRITICAL: If text overflows, REDUCE font size by 1pt and re-render.**
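
A rough height estimate can pick a starting size before the first render. A minimal sketch, assuming an average character width of 0.5× the font size, a line height of 1.2×, and an 8pt floor; these constants and both helper names are hypothetical:
```javascript
// Approximate text height in inches (0.5 and 1.2 are assumed heuristics)
function estimateHeight(bullets, fontPt, widthIn, spaceAfterPt = 6) {
  const charsPerLine = Math.floor((widthIn * 72) / (fontPt * 0.5)); // 72 points per inch
  const lines = bullets.reduce((sum, b) => sum + Math.ceil(b.length / charsPerLine), 0);
  return (lines * fontPt * 1.2 + bullets.length * spaceAfterPt) / 72;
}

// Step down 1pt at a time; null means the text should be shortened instead
function fitFontSize(bullets, box, startPt = 11, minPt = 8) {
  for (let pt = startPt; pt >= minPt; pt--) {
    if (estimateHeight(bullets, pt, box.w) <= box.h) return pt;
  }
  return null;
}

// Eight 60-character bullets wrap at 11pt but fit on one line each at 10pt
const sample = Array(8).fill('x'.repeat(60));
console.log(fitFontSize(sample, { w: 4.5, h: 2.6 })); // 10
```
The estimate ignores real font metrics, so the rendered image remains the final check.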

### Visual Accents (REQUIRED)
Each quadrant header MUST have a colored accent bar to the left:
```javascript
// Add accent bar for quadrant header
slide.addShape(pptx.shapes.RECTANGLE, {
  x: 0.3, y: 0.6, w: 0.08, h: 0.25,
  fill: { color: 'E31937' }  // Use company brand color
});
slide.addText('Company Overview', {
  x: 0.45, y: 0.6, w: 4.5, h: 0.3, fontSize: 14, bold: true, fontFace: 'Arial'
});
```

**Visual elements to include:**
- Accent bars next to all section headers (brand color)
- Thin horizontal divider line between top and bottom quadrants
- Company logo in top-right corner if available
- Subtle gridlines in tables (light gray #CCCCCC)
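
Because the accent bar repeats in every quadrant, it helps to wrap it and the divider in small functions. A minimal sketch; both function names are hypothetical, and the divider position (y=3.65, midway between the quadrant rows) and line width are assumptions:
```javascript
// Hypothetical helper: accent bar plus header text for quadrant frame q ({ x, y, w })
function addQuadrantHeader(pptx, slide, q, title, brandColor) {
  slide.addShape(pptx.shapes.RECTANGLE, {
    x: q.x, y: q.y, w: 0.08, h: 0.25, fill: { color: brandColor },
  });
  slide.addText(title, {
    x: q.x + 0.15, y: q.y, w: q.w - 0.2, h: 0.3, fontSize: 14, bold: true, fontFace: 'Arial',
  });
}

// Hypothetical helper: a zero-height line shape draws a horizontal rule
function addDivider(pptx, slide, y = 3.65) {
  slide.addShape(pptx.shapes.LINE, {
    x: 0.3, y, w: 9.4, h: 0, line: { color: 'CCCCCC', width: 0.75 }, // Assumed width in points
  });
}

// Usage:
// addQuadrantHeader(pptx, slide, { x: 5.0, y: 0.6, w: 4.7 }, 'Business & Positioning', 'E31937');
// addDivider(pptx, slide);
```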

### First Page Formatting
- **Font: Arial** (or as specified by user/brand guidelines)
- **Quadrant titles**: Title Case (not ALL CAPS), e.g., "Company Overview" not "COMPANY OVERVIEW"
- **Bullets**: Bold key terms at start, e.g., "**Market Position:** Leading global manufacturer..."
- White background only — no boxes, fills, or shading
- Section headers: bold text, follow brand guidelines for styling
- All quadrants equally sized and aligned
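
A bolded key term needs two text runs in the same paragraph. A minimal sketch, assuming PptxGenJS starts a new paragraph at each run with `bullet` set, so only the first run carries it (confirm in the rendered image); `keyTermBullets` is a hypothetical helper:
```javascript
// Hypothetical helper: turn [term, detail] pairs into bold-lead bullet runs
function keyTermBullets(items) {
  return items.flatMap(([term, detail], i) => [
    // Assumption: the bullet option belongs on the first run of each paragraph only
    { text: `${term}: `, options: { bold: true, bullet: { indent: 10 } } },
    { text: detail, options: { breakLine: i < items.length - 1 } },
  ]);
}

const termRuns = keyTermBullets([
  ['Market Position', 'Leading global manufacturer'],
  ['HQ', 'Austin, TX'],
]);
// Usage: slide.addText(termRuns, { x: 5.15, y: 0.95, w: 4.5, h: 2.6, fontSize: 11, valign: 'top' });
```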

---

## Subsequent Pages: Free-Form Layouts

- Two-column (40/60 or 50/50), full-slide charts, or sidebar layouts
- Each page elaborates on first page content
- Maintain consistent typography and color scheme
- Suggested flow: Products/Market → Financial Analysis → Leadership
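
Column frames for the 40/60 and 50/50 splits can be computed from one content area. A minimal sketch; `columns` is a hypothetical helper, and the default area and 0.2" gap are assumptions:
```javascript
const round = (n) => Math.round(n * 100) / 100;

// Hypothetical helper: split a content area (inches) into left and right frames
function columns(leftShare, { x = 0.3, y = 1.2, w = 9.4, h = 5.5, gap = 0.2 } = {}) {
  const usable = w - gap; // Width shared by the two columns
  const leftW = usable * leftShare;
  return [
    { x, y, w: round(leftW), h },
    { x: round(x + leftW + gap), y, w: round(usable - leftW), h },
  ];
}

const [left, right] = columns(0.4); // 40/60 split
console.log(left.w, right.x, right.w); // 3.68 4.18 5.52
```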

---

## Charts (Multi-Slide Profiles)

**For multi-slide profiles**: Include 2-3 actual PptxGenJS charts. Never use placeholder divs or static images.

**For single-slide profiles**: Use tables for financials (more space-efficient). Only add a chart if it replaces the table, not in addition to it.

| Data Type | Chart Type |
|-----------|------------|
| Revenue trends | Line or column (multi-year) |
| Geographic breakdown | Horizontal bar |
| Product mix | Pie with percentages |
| Financial comparison | Column |
| Stock price (1Y daily) | Line |
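
Horizontal bars and columns share the `BAR` chart type and differ only in `barDir`, which a lookup makes explicit. A minimal sketch; the key names and `chartSpec` are hypothetical, and choosing a line for revenue trends is an assumption (a column works too):
```javascript
// Hypothetical helper: map a data type to a chart type and its base options
function chartSpec(pptx, dataType) {
  const specs = {
    revenueTrend: { type: pptx.charts.LINE, options: {} }, // Assumption: line rather than column
    geography: { type: pptx.charts.BAR, options: { barDir: 'bar' } }, // Horizontal
    productMix: { type: pptx.charts.PIE, options: { showPercent: true } },
    comparison: { type: pptx.charts.BAR, options: { barDir: 'col' } }, // Vertical
    stockPrice: { type: pptx.charts.LINE, options: { lineDataSymbol: 'none' } }, // No daily markers
  };
  if (!specs[dataType]) throw new Error(`Unknown data type: ${dataType}`);
  return specs[dataType];
}

// Usage:
// const { type, options } = chartSpec(pptx, 'comparison');
// slide.addChart(type, data, { ...options, x: 5.0, y: 4.1, w: 4.5, h: 3.0 });
```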

### Chart Code Examples

**Horizontal Bar (fits in bottom-right quadrant for 4:3 slide):**
```javascript
slide.addChart(pptx.charts.BAR, [{
  name: 'FY2024 Revenue by Region',
  labels: ['North America', 'EMEA', 'China', 'APLA'],
  values: [21.4, 13.6, 7.6, 6.7]
}], {
  x: 5.0, y: 4.1, w: 4.5, h: 3.0,  // Fits in bottom-right quadrant (4:3)
  barDir: 'bar', chartColors: ['FF6B35'], showValue: true,
  dataLabelFontSize: 10, catAxisLabelFontSize: 10, valAxisLabelFontSize: 10,
  dataLabelFormatCode: '$#,##0.0B',
  title: 'Revenue by Geography', titleFontSize: 12, titleBold: true
});
```

**Pie Chart (fits in bottom-right quadrant for 4:3 slide):**
```javascript
slide.addChart(pptx.charts.PIE, [{
  name: 'Product Mix',
  labels: ['Footwear', 'Apparel', 'Equipment'],
  values: [68, 29, 3]
}], {
  x: 5.0, y: 4.1, w: 4.5, h: 3.0,  // Fits in bottom-right quadrant (4:3)
  showPercent: true, showLegend: true, legendPos: 'r',
  dataLabelFontSize: 10, legendFontSize: 10,
  chartColors: ['FF6B35', '2C2C2C', '4A4A4A'],
  title: 'Revenue Mix FY24', titleFontSize: 12, titleBold: true
});
```

**Line Chart (full width for subsequent slides):**
```javascript
slide.addChart(pptx.charts.LINE, [{
  name: 'Revenue ($B)',
  labels: ['FY21', 'FY22', 'FY23', 'FY24', 'FY25E'],
  values: [44.5, 46.7, 48.5, 51.4, 54.2]
}], {
  x: 0.3, y: 1.2, w: 9.4, h: 5.5,  // Full width for 4:3 slide
  chartColors: ['FF6B35'], showValue: true, lineSmooth: true,
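  dataLabelFontSize: 11, catAxisLabelFontSize: 11, valAxisLabelFontSize: 11,
  dataLabelFormatCode: '0.0',  // Show one decimal place on data labels
  showTitle: true,  // Required for the title to render
  title: 'Revenue Trend & Forecast', titleFontSize: 14, titleBold: true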
});
```

---

## Financial Data Formatting

**Always use native PptxGenJS tables or charts - NEVER plain text prose or HTML tables.**

Use `slide.addTable()` for financial data (fits in bottom-left quadrant for 4:3 slide):
```javascript
// Add header with accent bar first
slide.addShape(pptx.shapes.RECTANGLE, {
  x: 0.3, y: 3.7, w: 0.08, h: 0.25, fill: { color: 'E31937' }
});
slide.addText('Key Financials & Valuation', {
  x: 0.45, y: 3.7, w: 4.5, h: 0.3, fontSize: 14, bold: true, fontFace: 'Arial'
});

// Financial data table (illustrative figures)
slide.addTable([
  [{ text: 'Metric', options: { bold: true, fill: '003366', color: 'FFFFFF' } },
   { text: 'FY24', options: { bold: true, fill: '003366', color: 'FFFFFF' } },
   { text: 'FY25E', options: { bold: true, fill: '003366', color: 'FFFFFF' } }],
  ['Revenue', '$51.4B', '$54.2B'],
  ['YoY Growth', '+6.0%', '+5.5%'],
  ['EBITDA', '$8.9B', '$9.5B'],
  ['EBITDA Margin', '17.3%', '17.5%'],
  ['EPS', '$3.42', '$3.75'],
  ['Market Cap', '$185B', '—'],
  ['EV/EBITDA', '12.5x', '11.7x']
], {
  x: 0.45, y: 4.1, w: 4.3, h: 3.0,  // Below header in bottom-left quadrant
  fontFace: 'Arial', fontSize: 10,
  border: { pt: 0.5, color: 'CCCCCC' },
  valign: 'middle',
  colW: [1.8, 1.25, 1.25]  // Column widths
});
```

❌ **Incorrect:** Plain text like `Note: FY2024 revenue growth +1.0%, Net Income $5.1B...`
❌ **Incorrect:** HTML tables that don't convert properly to PowerPoint
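
Computing growth and margin rows from the raw figures keeps them consistent with the revenue and EBITDA rows. A minimal sketch, assuming values in billions of dollars; `financialRows` is a hypothetical helper and the inputs are placeholders:
```javascript
const usd = (n) => `$${n.toFixed(1)}B`; // Assumes $ billions
const pct = (n) => `${(n * 100).toFixed(1)}%`;
const signedPct = (n) => `${n >= 0 ? '+' : ''}${pct(n)}`;

// Hypothetical helper: revenue has one extra leading year, used only for the first growth figure
function financialRows(revenue, ebitda) {
  const shown = revenue.slice(1);
  return [
    ['Revenue', ...shown.map(usd)],
    ['YoY Growth', ...shown.map((r, i) => signedPct(r / revenue[i] - 1))],
    ['EBITDA', ...ebitda.map(usd)],
    ['EBITDA Margin', ...ebitda.map((e, i) => pct(e / shown[i]))],
  ];
}

const rows = financialRows([40, 50, 55], [10, 12.1]); // Placeholder data
console.log(rows[1]); // [ 'YoY Growth', '+25.0%', '+10.0%' ]
// Usage: slide.addTable([headerRow, ...rows], tableOptions);
```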

For projections, use Bear/Base/Bull case scenarios in structured tables.
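
A minimal sketch of such a table, assuming each case is defined by one growth rate and one EBITDA margin; `scenarioTable` is a hypothetical helper and every number is a placeholder:
```javascript
// Hypothetical helper: one column per case, one row per metric (values in $ billions)
function scenarioTable(baseRevenue, cases) {
  const names = Object.keys(cases);
  const revenue = names.map((n) => baseRevenue * (1 + cases[n].growth));
  const money = (v) => `$${v.toFixed(1)}B`;
  return [
    ['Metric', ...names],
    ['Revenue Growth', ...names.map((n) => `${(cases[n].growth * 100).toFixed(1)}%`)],
    ['Revenue', ...revenue.map(money)],
    ['EBITDA', ...names.map((n, i) => money(revenue[i] * cases[n].margin))],
  ];
}

// Placeholder assumptions, not forecasts
const scenarios = scenarioTable(100, {
  Bear: { growth: 0.02, margin: 0.15 },
  Base: { growth: 0.05, margin: 0.2 },
  Bull: { growth: 0.08, margin: 0.25 },
});
console.log(scenarios[3]); // [ 'EBITDA', '$15.3B', '$21.0B', '$27.0B' ]
// Usage: slide.addTable(scenarios, { x: 0.3, y: 1.2, w: 9.4, fontFace: 'Arial', fontSize: 10 });
```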

---

## Quality Checklist

### First Page
- [ ] Title section with company name, ticker, industry
- [ ] Exactly 4 equal quadrants below title
- [ ] All bullets, no paragraphs, 1 line max each
- [ ] Financials in table or chart (not both)

### All Slides
- [ ] No text overflow or cutoff
- [ ] Consistent fonts and colors throughout
- [ ] Charts render correctly
- [ ] No placeholder text - all actual data
- [ ] Consistent scaling ($mm or $bn, not mixed)
- [ ] Sources cited
- [ ] Investment banking quality (GS/MS/JPM standard)
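
The placeholder and scaling items can be partly automated over the slide's strings. A minimal sketch; `lintText` is a hypothetical helper and the placeholder patterns are assumptions, not an exhaustive list:
```javascript
// Assumed placeholder markers: TBD, TODO, lorem ipsum, XX, or [bracketed text]
const PLACEHOLDER = /\b(?:TBD|TODO|lorem ipsum|XX+)\b|\[[^\]]*\]/i;

// Hypothetical helper: flag leftover placeholders and mixed $mm/$bn scaling
function lintText(texts) {
  const issues = texts.filter((t) => PLACEHOLDER.test(t)).map((t) => `placeholder: ${t}`);
  const all = texts.join(' ');
  const hasMillions = /\$[\d,.]+\s?(?:mm|M)\b/.test(all);
  const hasBillions = /\$[\d,.]+\s?(?:bn|B)\b/.test(all);
  if (hasMillions && hasBillions) issues.push('mixed scale: $mm and $bn');
  return issues;
}

console.log(lintText(['Revenue: $51.4B', 'FCF: $900mm', 'CEO: TBD']));
// [ 'placeholder: CEO: TBD', 'mixed scale: $mm and $bn' ]
```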

**Note:** Reference the **PPTX skill** for PowerPoint file creation.
