---
name: teaser
description: Draft anonymous one-page company teasers for sell-side M&A processes. Creates a compelling summary without revealing the company's identity, designed to gauge buyer interest before NDA execution. Triggers on "teaser", "blind teaser", "anonymous profile", "one-pager for process", or "draft teaser for sell-side".
---

# Teaser

## Workflow

### Step 1: Gather Inputs

- Company description (what they do, how they make money)
- Sector / industry
- Key financial metrics: revenue, EBITDA, growth rate, margins
- Geographic footprint
- Key selling points (3-5 highlights)
- What to anonymize vs. disclose
- Target buyer audience (strategic, financial, or both)
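
One way to confirm nothing is missing before drafting is to hold these inputs in a single record and list the gaps. This is a minimal sketch: the class, field, and function names are hypothetical, and treating any empty field as "missing" is an assumption.

```python
from dataclasses import dataclass, field, fields
from enum import Enum
from typing import Optional


class BuyerAudience(Enum):
    STRATEGIC = "strategic"
    FINANCIAL = "financial"
    BOTH = "both"


@dataclass
class TeaserInputs:
    """Hypothetical container with one field per Step 1 input."""
    description: str = ""
    sector: str = ""
    financials: dict = field(default_factory=dict)
    geography: str = ""
    selling_points: list = field(default_factory=list)
    anonymize: list = field(default_factory=list)  # terms to keep out of the teaser
    audience: Optional[BuyerAudience] = None


# Hypothetical keys for the metrics named in Step 1.
REQUIRED_METRICS = ("revenue", "ebitda", "growth_rate", "margins")


def missing_inputs(inputs: TeaserInputs) -> list:
    """Return the names of empty fields and absent financial metrics."""
    # Assumption: an empty string, empty collection, or None means "not provided".
    gaps = [f.name for f in fields(inputs) if not getattr(inputs, f.name)]
    gaps += [f"financials.{m}" for m in REQUIRED_METRICS if m not in inputs.financials]
    return gaps


# Placeholder values for illustration only.
draft = TeaserInputs(
    description="Provides outsourced maintenance under multi-year contracts",
    sector="Industrial services",
    financials={"revenue": 121.0, "ebitda": 24.2},
)
print(missing_inputs(draft))
```

The returned list doubles as the follow-up request to send to the client or deal team.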

### Step 2: Teaser Structure

One page, professionally formatted:

**Header**
- Deal code name (e.g., "Project [Name]")
- Sector descriptor (e.g., "Leading Specialty Industrial Services Platform")
- "Confidential — For Discussion Purposes Only"

**Company Description** (2-3 sentences)
- What the company does, without naming it
- Market position (e.g., "a leading provider of...", "a top-3 player in...")
- Geography (region-level, not city-specific)

**Investment Highlights** (4-6 bullet points)
- Market leadership / positioning
- Revenue quality (recurring %, retention, diversification)
- Growth profile and trajectory
- Margin profile and expansion opportunity
- Management team strength
- Strategic value / synergy potential

**Financial Summary** (table or key metrics)

| Metric | Value |
|--------|-------|
| Revenue | $XXM |
| Revenue Growth | XX% CAGR |
| EBITDA | $XXM |
| EBITDA Margin | XX% |
| Employees | XXX |
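
Two of these rows are derived rather than reported: CAGR compounds over the number of periods between the first and last year (one fewer than the number of data points), and EBITDA margin is EBITDA divided by revenue. A minimal sketch, assuming annual revenue in $M ordered oldest to newest; the function names and figures are hypothetical.

```python
def cagr(annual_revenue: list) -> float:
    """Compound annual growth rate: (end / start) ** (1 / periods) - 1."""
    periods = len(annual_revenue) - 1  # three data points span two periods
    if periods < 1 or annual_revenue[0] <= 0 or annual_revenue[-1] <= 0:
        raise ValueError("need at least two years with positive start and end revenue")
    return (annual_revenue[-1] / annual_revenue[0]) ** (1 / periods) - 1


def financial_summary(annual_revenue: list, ebitda: float) -> dict:
    """Format the dollar and percentage rows of the summary table."""
    # Assumption: EBITDA is for the same period as the latest revenue figure.
    latest = annual_revenue[-1]
    return {
        "Revenue": f"${latest:.0f}M",
        "Revenue Growth": f"{cagr(annual_revenue):.0%} CAGR",
        "EBITDA": f"${ebitda:.0f}M",
        "EBITDA Margin": f"{ebitda / latest:.0%}",
    }


# Hypothetical figures in $M, not real company data.
summary = financial_summary([100.0, 110.0, 121.0], ebitda=24.2)
print(summary["Revenue Growth"])  # 10% CAGR
print(summary["EBITDA Margin"])   # 20%
```

Computing the margin before rounding keeps it consistent with the underlying financials rather than with the rounded display values.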

**Transaction Overview** (2-3 sentences)
- What's being offered (100% sale, majority stake, growth equity)
- Indicative timeline
- Contact information for expressions of interest
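
The length limits in this step can be checked mechanically before formatting. A rough sketch with hypothetical names, assuming a sentence ends at `.`, `!`, or `?` followed by whitespace or the end of the text.

```python
import re

# (minimum, maximum) counts taken from the section guidance in Step 2.
LIMITS = {"description": (2, 3), "highlights": (4, 6), "transaction": (2, 3)}


def count_sentences(text: str) -> int:
    # Assumption: terminal punctuation before whitespace or end of text ends a
    # sentence. "$1.5M" is not split, but "U.S. " would be overcounted.
    return len(re.findall(r"[.!?](?=\s|$)", text.strip()))


def check_structure(description: str, highlights: list, transaction: str) -> list:
    """Return one message per section that falls outside its limits."""
    counts = {
        "description": count_sentences(description),
        "highlights": len(highlights),
        "transaction": count_sentences(transaction),
    }
    return [
        f"{name}: {counts[name]} (expected {low}-{high})"
        for name, (low, high) in LIMITS.items()
        if not low <= counts[name] <= high
    ]


# Placeholder draft text.
issues = check_structure(
    description="A leading provider of specialty services. Operates across the Midwest.",
    highlights=["Market leadership", "Recurring revenue", "Strong growth"],
    transaction="100% sale.",
)
print(issues)  # ['highlights: 3 (expected 4-6)', 'transaction: 1 (expected 2-3)']
```

Passing these counts does not guarantee the teaser fits on one page; confirm that in the formatted document.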

### Step 3: Anonymization Check

Ensure the teaser doesn't inadvertently identify the company:
- No company name, brand names, or product names
- No specific city (use region: "Southeast US", "Midwest")
- No named customers or partners
- No employee count if it is distinctive enough to identify the company
- Revenue ranges instead of exact figures if the sector is small enough that an exact figure points to one company
- No logos, screenshots, or identifiable imagery
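
The text-based checks above can be partly automated by scanning the draft against a blocklist and converting exact revenue to a band. A minimal sketch, assuming the deal team supplies the blocklist; the function names, the $25M band width, and the sample terms are hypothetical.

```python
import re


def find_leaks(text: str, blocked_terms: list) -> list:
    """Return each blocked term that appears in the text as a whole word or phrase."""
    # The lookarounds prevent matches inside longer words; matching ignores case.
    return [
        term
        for term in blocked_terms
        if re.search(rf"(?<!\w){re.escape(term)}(?!\w)", text, re.IGNORECASE)
    ]


def to_range(value_m: float, step: int = 25) -> str:
    """Replace an exact $M figure with the fixed-width band that contains it."""
    # Assumption: a $25M band is wide enough; widen it for very small sectors.
    low = int(value_m // step) * step
    return f"${low}M-${low + step}M"


# Hypothetical company, city, and product names.
blocklist = ["Acme", "Atlanta", "WidgetPro"]
draft = "Acme is a leading provider based in Atlanta."
print(find_leaks(draft, blocklist))  # ['Acme', 'Atlanta']
print(to_range(87.4))                # $75M-$100M
```

A clean scan only rules out listed terms. Imagery and distinctive combinations of facts still need a human read.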

### Step 4: Output

- Word document (.docx) — one page, clean formatting
- PDF version for distribution
- Optional PowerPoint version (single slide)
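
A .docx file is a ZIP package of XML parts, so a bare draft can be assembled with the standard library alone. This is a minimal sketch with hypothetical names, assuming bold headings and plain paragraphs are enough for a first pass; a firm template or a document library would be the usual choice for tables and final styling.

```python
import io
import zipfile
from xml.sax.saxutils import escape

XML_DECL = '<?xml version="1.0" encoding="UTF-8" standalone="yes"?>'
CONTENT_TYPES = (
    XML_DECL
    + '<Types xmlns="http://schemas.openxmlformats.org/package/2006/content-types">'
    '<Default Extension="rels" '
    'ContentType="application/vnd.openxmlformats-package.relationships+xml"/>'
    '<Default Extension="xml" ContentType="application/xml"/>'
    '<Override PartName="/word/document.xml" ContentType="application/'
    'vnd.openxmlformats-officedocument.wordprocessingml.document.main+xml"/>'
    "</Types>"
)
RELS = (
    XML_DECL
    + '<Relationships xmlns="http://schemas.openxmlformats.org/package/2006/relationships">'
    '<Relationship Id="rId1" Type="http://schemas.openxmlformats.org/'
    'officeDocument/2006/relationships/officeDocument" Target="word/document.xml"/>'
    "</Relationships>"
)
W_NS = "http://schemas.openxmlformats.org/wordprocessingml/2006/main"


def paragraph(text: str, bold: bool = False) -> str:
    """Return one paragraph; escape() protects characters such as the & in M&A."""
    props = "<w:rPr><w:b/></w:rPr>" if bold else ""
    return f'<w:p><w:r>{props}<w:t xml:space="preserve">{escape(text)}</w:t></w:r></w:p>'


def build_docx(sections: dict) -> bytes:
    """Build a .docx from a mapping of heading -> list of lines."""
    # Assumption: headings are bold paragraphs, with no styles or tables.
    body = "".join(
        paragraph(heading, bold=True) + "".join(paragraph(line) for line in lines)
        for heading, lines in sections.items()
    )
    document = f'{XML_DECL}<w:document xmlns:w="{W_NS}"><w:body>{body}</w:body></w:document>'
    buffer = io.BytesIO()
    with zipfile.ZipFile(buffer, "w", zipfile.ZIP_DEFLATED) as package:
        package.writestr("[Content_Types].xml", CONTENT_TYPES)
        package.writestr("_rels/.rels", RELS)
        package.writestr("word/document.xml", document)
    return buffer.getvalue()


# Placeholder content.
data = build_docx({"Project [Name]": ["Sell-side M&A process"]})
```

Write `data` to a file such as `teaser.docx`. If LibreOffice is installed (an assumption), `soffice --headless --convert-to pdf teaser.docx` produces the PDF. The sketch does not enforce the one-page limit, so check the rendered output.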

## Important Notes

- The teaser's job is to generate interest, not close a deal — keep it tight and compelling
- Less is more — a good teaser makes buyers want to sign the NDA to learn more
- Use aspirational but accurate language — "leading", "differentiated", "high-growth" are fine if true
- Include enough financial detail to qualify serious buyers but not so much that tire-kickers waste your time
- Always have the client and legal review before distribution
- Track who receives the teaser — it becomes the outreach log for the process
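
Recipient tracking can start as a simple table with one row per buyer. A minimal sketch, assuming a CSV export is acceptable; the column names, status value, function names, and sample entry are all hypothetical.

```python
import csv
import io
from datetime import date

# Hypothetical columns; adapt them to the deal team's tracker.
FIELDS = ["buyer", "buyer_type", "contact", "date_sent", "status"]


def log_recipient(log: list, buyer: str, buyer_type: str, contact: str, sent_on: date) -> None:
    """Append one recipient, rejecting a buyer that is already in the log."""
    # Assumption: one row per buyer, compared without regard to case.
    if any(row["buyer"].casefold() == buyer.casefold() for row in log):
        raise ValueError(f"{buyer} has already received the teaser")
    log.append({
        "buyer": buyer,
        "buyer_type": buyer_type,
        "contact": contact,
        "date_sent": sent_on.isoformat(),
        "status": "teaser sent",
    })


def to_csv(log: list) -> str:
    """Serialize the log as CSV text with a header row."""
    buffer = io.StringIO()
    writer = csv.DictWriter(buffer, fieldnames=FIELDS, lineterminator="\n")
    writer.writeheader()
    writer.writerows(log)
    return buffer.getvalue()


# Placeholder entry.
outreach = []
log_recipient(outreach, "Buyer A", "strategic", "Contact 1", date(2025, 1, 15))
print(to_csv(outreach))
```

Rejecting duplicates helps prevent two team members from approaching the same buyer, and the `status` column can be updated as buyers move to NDA execution.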
