---
description: Scan the portfolio for the highest-leverage AI opportunities
argument-hint: "[path to quarterly materials folder, or company names]"
---

Load the `ai-readiness` skill and scan the portfolio companies for AI leverage. Produce a go / no-go gate for each company, quick wins ranked by EBITDA impact across the portfolio, and replays that apply to multiple companies at once.
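
A minimal sketch of how the gate, the ranking, and the replays could fit together: every company's opportunities go into one ranked list with the gate shown beside each, and a replay is the same play appearing at two or more companies. `QuickWin`, its fields, `scan_portfolio`, and the sample data are all hypothetical; defer to the skill for the actual criteria.

```python
from collections import defaultdict
from dataclasses import dataclass


@dataclass(frozen=True)
class QuickWin:
    # Hypothetical record; these fields are assumptions, not the skill's schema.
    company: str
    play: str
    ebitda_impact: float


def scan_portfolio(gate, wins):
    """Hypothetical helper: return (ranked quick wins with gate, replays)."""
    # Rank across the whole portfolio, largest EBITDA impact first,
    # and show each company's gate beside its entry.
    ranked = [
        (w, "Go" if gate[w.company] else "Wait")
        for w in sorted(wins, key=lambda w: w.ebitda_impact, reverse=True)
    ]

    # A replay is one play that appears at two or more companies.
    companies_by_play = defaultdict(set)
    for w in wins:
        companies_by_play[w.play].add(w.company)
    replays = {
        play: sorted(companies)
        for play, companies in companies_by_play.items()
        if len(companies) > 1
    }
    return ranked, replays


# Placeholder inputs for illustration only.
gate = {"A": True, "B": True, "C": False}
wins = [
    QuickWin("A", "play-1", 1.0),
    QuickWin("B", "play-1", 3.0),
    QuickWin("B", "play-2", 2.0),
    QuickWin("C", "play-2", 9.0),
]
ranked, replays = scan_portfolio(gate, wins)
```

Because the gate is shown beside each entry in this sketch, company C's larger opportunity tops the ranking marked Wait, and `play-2` appears as a replay alongside `play-1`. The skill also ranks by speed to value and probability, which this sketch leaves out.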

If a folder or company list is provided, use it. Otherwise, ask which companies to include and request their latest quarterly materials.
