---
description: Generate a due diligence checklist
argument-hint: "[company name]"
---

Load the `dd-checklist` skill and generate a comprehensive, sector-tailored due diligence checklist with status tracking.

If a company name is provided as an argument, use it as the target company. Otherwise, ask the user for the target company and deal details.
