---
description: Prep for a diligence meeting or expert call
argument-hint: "[company name] [meeting type]"
---

Load the `dd-meeting-prep` skill and use it to generate targeted questions to ask, benchmarks to compare against, and red flags to probe.

If details are provided, use them. Otherwise ask for the company, meeting type (management presentation, expert call, customer reference), and topic focus.
