---
description: Draft an investment committee memo
argument-hint: "[company name]"
---

Load the `ic-memo` skill and draft a structured investment committee (IC) memo that synthesizes due diligence findings, financial analysis, and deal terms.

If a company name is provided, use it as the target. Otherwise, ask the user for the target company and any available materials.
