---
description: Review portfolio company performance
argument-hint: "[company name or path to financial package]"
---

Load the `portfolio-monitoring` skill and analyze a portfolio company's performance against plan, covering KPIs, variances, and red flags.
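
A minimal sketch of one way to compare a single KPI against plan and flag an adverse variance. The function name, its parameters, the 10% threshold, and the sample figures are hypothetical, not taken from the skill; defer to the skill's own definitions where they differ.

```python
# Hypothetical helper: the name, parameters, and 10% default threshold are assumptions.
def variance_vs_plan(actual, plan, higher_is_better=True, threshold=0.10):
    """Return (absolute variance, variance as a fraction of plan, red flag)."""
    if plan == 0:
        raise ValueError("relative variance is undefined when plan is zero")
    delta = actual - plan
    # abs() keeps the sign of the ratio equal to the sign of delta when plan is negative.
    pct = delta / abs(plan)
    # A shortfall is adverse for revenue-like KPIs; an overrun is adverse for cost-like KPIs.
    adverse = -pct if higher_is_better else pct
    return delta, pct, adverse > threshold


# Illustrative figures only, not real company data.
revenue = variance_vs_plan(85, 100)                       # 15% under plan: flagged
opex = variance_vs_plan(95, 100, higher_is_better=False)  # 5% under plan: favorable, not flagged
```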

If the user provides a company name or a path to a financial package, use it. Otherwise, ask the user for the portfolio company and its financial data.
