---
description: Build IRR/MOIC sensitivity tables
argument-hint: "[company or deal parameters]"
---

Load the `returns-analysis` skill and model private equity (PE) returns, showing how IRR and MOIC change across entry multiple, leverage, exit multiple, and growth scenarios.
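
A minimal sketch of how such a sensitivity table could be built, assuming a single equity investment at entry and a single exit payout (no interim dividends, fees, or taxes), so that IRR reduces to `MOIC ** (1 / years) - 1`. The names `Deal`, `returns`, and `sensitivity`, the `years` and `paydown` parameters, and all sample numbers are hypothetical and are not taken from the `returns-analysis` skill.

```python
from dataclasses import dataclass, replace


@dataclass(frozen=True)
class Deal:
    """Hypothetical deal inputs; field names are illustrative."""
    entry_ebitda: float
    entry_multiple: float  # EV / EBITDA at entry
    leverage: float        # debt / EBITDA at entry
    exit_multiple: float   # EV / EBITDA at exit
    growth: float          # annual EBITDA growth rate
    years: int             # holding period (assumption)
    paydown: float         # share of entry debt repaid by exit (assumption)


def returns(deal: Deal) -> tuple[float, float]:
    """Return (MOIC, IRR), assuming one outflow at entry and one inflow at exit."""
    debt = deal.entry_ebitda * deal.leverage
    equity = deal.entry_ebitda * deal.entry_multiple - debt
    if equity <= 0:
        raise ValueError("leverage must be below the entry multiple")
    exit_ebitda = deal.entry_ebitda * (1 + deal.growth) ** deal.years
    exit_debt = debt * (1 - deal.paydown)
    # Floor at zero: equity holders cannot lose more than they invested.
    exit_equity = max(exit_ebitda * deal.exit_multiple - exit_debt, 0.0)
    moic = exit_equity / equity
    # Closed-form IRR holds only because there are no interim cash flows.
    return moic, moic ** (1 / deal.years) - 1


def sensitivity(base: Deal, row_field: str, rows, col_field: str, cols):
    """Map each (row, col) pair to (MOIC, IRR), holding other inputs at base."""
    return {
        (r, c): returns(replace(base, **{row_field: r, col_field: c}))
        for r in rows
        for c in cols
    }


if __name__ == "__main__":
    # Hypothetical sample inputs.
    base = Deal(100.0, 10.0, 5.0, 10.0, 0.08, 5, 0.4)
    table = sensitivity(base, "entry_multiple", [9.0, 10.0, 11.0],
                        "exit_multiple", [9.0, 10.0, 11.0])
    for (entry, exit_), (moic, irr) in table.items():
        print(f"entry {entry:.1f}x, exit {exit_:.1f}x: {moic:.2f}x MOIC, {irr:.1%} IRR")
```

Passing `"leverage"` or `"growth"` as the row or column field produces the other tables. A deal with interim cash flows would need a numerical IRR solver instead of the closed form.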

If deal parameters are provided, use them. Otherwise, ask the user for entry EBITDA, valuation, and financing assumptions.
