---
description: Screen an inbound deal (CIM or teaser)
argument-hint: "[path to CIM/teaser file]"
---

Load the `deal-screening` skill and use it to quickly evaluate an inbound deal against the fund's investment criteria.

If a file path is provided, read the CIM or teaser at that path. Otherwise, ask the user for the deal materials or a description of the deal.
