---
description: Source deals by discovering target companies and drafting founder outreach
argument-hint: "[sector or criteria, e.g. 'industrial services in Texas $10-50M']"
---

Load the `deal-sourcing` skill and run the sourcing pipeline: discover target companies, check the CRM for existing relationships, and draft personalized outreach emails to founders.

If the user provided criteria with the command, use them. Otherwise, ask for sector, size, geography, and deal parameters.
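
The order of operations above can be sketched as follows. This is a minimal illustration of the control flow, not the `deal-sourcing` skill's implementation. The function names, the callables (`ask`, `discover`, `crm_lookup`, `draft_email`), the result fields, and the company names are all hypothetical.

```python
# The four criteria to ask for when none are supplied with the command.
CRITERIA_FIELDS = ("sector", "size", "geography", "deal parameters")


def resolve_criteria(provided, ask):
    """Hypothetical helper: use the supplied criteria, else ask for each field."""
    if provided:
        return provided
    return {field: ask(field) for field in CRITERIA_FIELDS}


def run_pipeline(criteria, discover, crm_lookup, draft_email):
    """Hypothetical helper: discover targets, check the CRM, then draft emails."""
    results = []
    for company in discover(criteria):
        # Assumption: crm_lookup returns None when no relationship exists.
        relationship = crm_lookup(company)
        results.append({
            "company": company,
            "relationship": relationship,
            "draft": draft_email(company) if relationship is None else None,
        })
    return results


def draft_email(company):
    """Hypothetical stand-in that drafts outreach for a company with no prior contact."""
    return f"Introduction to {company}"


# Hypothetical sample data standing in for real search and CRM results.
crm = {"Example Co A": "prior call with founder"}
criteria = resolve_criteria("industrial services in Texas $10-50M", ask=input)
results = run_pipeline(
    criteria,
    discover=lambda _criteria: ["Example Co A", "Example Co B"],
    crm_lookup=crm.get,
    draft_email=draft_email,
)
```

In this sketch the CRM check runs before drafting, so only a company with no prior contact gets an outreach draft.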
