---
description: Analyze unit economics (ARR cohorts, LTV/CAC, retention)
argument-hint: "[company name or path to data]"
---

Load the `unit-economics` skill and analyze customer economics (LTV/CAC), ARR cohorts, net retention, and revenue quality.

If a company name or data path is provided, use it. Otherwise, ask the user for the target company and the available data.
