---
description: Build a post-acquisition value creation plan
argument-hint: "[company name]"
---

Load the `value-creation-plan` skill and use it to structure a value creation roadmap that includes an EBITDA bridge, a 100-day plan, and a KPI dashboard.

If a company name is provided as an argument, use it as the target company. Otherwise, ask the user for the target company's details.
