---
name: ai-readiness
description: Scan the portfolio for the highest-leverage AI opportunities and rank where to deploy operating-partner time. Ingests quarterly updates and financials across multiple portfolio companies, identifies quick wins at each, and stacks them into a single ranked action list. Use during quarterly portfolio reviews, annual planning, or when deciding which companies get AI investment first. Triggers on "AI readiness", "AI opportunity scan", "where should we deploy AI", "AI across the portfolio", "AI quick wins", or "which portcos are ready for AI".
---

# Portfolio AI Readiness

## Workflow

### Step 1: Connect to Portfolio Data

First, ask the user where the portfolio materials live. Don't assume; offer these options:

- **MCP servers**: a data room, SharePoint, Google Drive, or a portfolio-ops database, if one is connected
- **Local files**: a folder path on disk holding quarterly decks, financials, and board packs
- **File uploads**: PDF, PowerPoint, or Excel files dragged directly into the conversation

Once connected, pull quarterly updates, board decks, and financials for the whole portfolio (or the subset the user wants scanned). For each company, extract: sector, revenue, headcount by function, any tech stack the materials mention, and any AI/automation initiatives already in flight.

If the user provides a single company, still run the scan but skip the cross-portfolio ranking.

Ask up front if not obvious from materials:
- Hold period remaining per company (AI payback matters less 12 months from exit)
- Whether any portco has already deployed something that worked
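
A minimal sketch of the Step 1 record and the up-front questions, to keep extraction consistent across companies. `CompanyProfile`, its field names, `upfront_questions`, and the sample companies are hypothetical, not part of any data-room or MCP API.

```python
from dataclasses import dataclass, field
from typing import Optional


@dataclass
class CompanyProfile:
    """Hypothetical record holding the fields Step 1 extracts."""
    name: str
    sector: str
    revenue_usd: float
    headcount_by_function: dict[str, int] = field(default_factory=dict)
    tech_stack: list[str] = field(default_factory=list)
    ai_in_flight: list[str] = field(default_factory=list)
    hold_months_left: Optional[int] = None  # None means the materials don't say


def upfront_questions(portfolio: list[CompanyProfile], wins_known: bool) -> list[str]:
    """Hypothetical helper: list only the questions the materials left open."""
    questions = [
        f"How many months of hold remain for {c.name}?"
        for c in portfolio
        if c.hold_months_left is None
    ]
    if not wins_known:
        questions.append("Has any portco already deployed something that worked?")
    return questions


# Illustrative companies, not real data.
portfolio = [
    CompanyProfile("PortCo A", "healthcare services", 40e6, hold_months_left=36),
    CompanyProfile("PortCo B", "logistics", 85e6),
]
print(upfront_questions(portfolio, wins_known=True))
# ['How many months of hold remain for PortCo B?']
```

Storing an unknown hold period as `None` rather than a guessed number keeps the gap visible until the user fills it.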

### Step 2: Per-Company Scan

For each company, answer three gate questions. All three yes → **Go**. Any no → **Wait** with a note on what unblocks it.

1. **Is the data there?** Can they produce a clean input for the use case — customer list, invoice feed, contract repository — without a 6-month data project first?
2. **Is there an owner?** Someone on the management team who will drive this, not a sponsor who will "support" it.
3. **Can we pilot in 30 days?** One team, one workflow, off-the-shelf tooling. If the answer starts with "first we'd need to...", it's not a quick win.
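
The three gates can be sketched as an all-or-nothing check that also records what is blocking a Wait. The `gate` function, its parameters, and the blocker wording are assumptions made for illustration.

```python
from typing import Optional


def gate(data_ready: bool, owner: Optional[str], pilot_in_30_days: bool) -> tuple[str, list[str]]:
    """Hypothetical helper: return ("Go", []) only when all three gates pass."""
    blockers = []
    if not data_ready:
        blockers.append("needs a clean data input")
    if not owner:  # a missing or empty name counts as no owner
        blockers.append("needs a named management owner")
    if not pilot_in_30_days:
        blockers.append("needs a 30-day pilot scope")
    return ("Wait" if blockers else "Go"), blockers


print(gate(data_ready=True, owner=None, pilot_in_30_days=True))
# ('Wait', ['needs a named management owner'])
```

Taking the owner as a name rather than a yes/no flag forces the scan to identify an actual person.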

Then identify the top 2-3 leverage points. Look for these patterns in the cost structure and operations:

**Back Office (usually fastest to pilot)**
- Invoice processing, AP/AR matching, expense categorization
- Contract abstraction: vendor agreements, leases, customer MSAs
- Month-end close: reconciliations, flux commentary, lender reporting first drafts

**Revenue / Front Office**
- RFP and proposal first drafts (a big lever when revenue is project-based)
- Sales call summaries and CRM hygiene
- Customer support ticket triage and first-response drafting
- Quoting for configured or complex products

**Operations (sector-dependent)**
- SOP and quality documentation generation
- Scheduling and dispatch (field services, logistics)
- Code generation and review (software portcos)

For each leverage point, capture in one line: what it replaces, FTE-hours/week saved (assume 30-50% of the hours currently spent on the task, not 100%), and whether it can be bought off the shelf or needs a light build.
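
A minimal sketch of that one-line capture, applying the 30-50% range to the weekly hours a task takes today. `leverage_line`, its parameters, and the 120-hour figure are hypothetical.

```python
SAVINGS_LOW, SAVINGS_HIGH = 0.30, 0.50  # the 30-50% range from this step


def leverage_line(replaces: str, weekly_hours: float, off_the_shelf: bool) -> str:
    """Hypothetical helper: summarize one leverage point on a single line."""
    low = weekly_hours * SAVINGS_LOW
    high = weekly_hours * SAVINGS_HIGH
    approach = "buy off the shelf" if off_the_shelf else "light build"
    return f"{replaces}: {low:.0f}-{high:.0f} FTE-hours/week saved, {approach}"


# Illustrative input: a team spending 120 hours/week keying invoices.
print(leverage_line("Manual invoice keying", 120, off_the_shelf=True))
# Manual invoice keying: 36-60 FTE-hours/week saved, buy off the shelf
```

Hours saved only reach EBITDA when a cost actually drops, such as an avoided hire, less overtime, or a smaller outsourcing bill.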

### Step 3: Rank Across the Portfolio

Stack every leverage point from every company into one list. Rank by:

1. **Dollar impact** — annualized EBITDA contribution (cost out + revenue lift, net of tool cost)
2. **Speed to value** — months to first measurable result
3. **Probability** — discount for data quality, change management risk, management team capability
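
One way to write criteria 1 and 3 as arithmetic: `C` is annual cost out, `R` is annual revenue lift, `T` is annual tool cost, and `p` is a judgment-based probability of success. The symbols and the figures (in thousands of dollars) are illustrative.

$$
\begin{aligned}
I &= C + R - T = 300 + 500 - 60 = 740 \\
I_{\text{adj}} &= p \, I = 0.7 \times 740 = 518
\end{aligned}
$$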

Tiebreaker: favor opportunities at companies with <18 months of hold period remaining, since those need to move now or not at all.
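
A minimal sketch of the ranking, assuming probability is applied as a discount on dollars, speed sorts second, and hold period breaks ties. The $50k band, the `Opportunity` fields, and the sample rows are hypothetical; the band exists because rough estimates rarely tie exactly.

```python
from dataclasses import dataclass

BAND_USD = 50_000       # assumption: estimates in the same band count as tied
SHORT_HOLD_MONTHS = 18  # tiebreaker threshold from this step


@dataclass
class Opportunity:
    """Hypothetical record for one leverage point."""
    company: str
    name: str
    ebitda_usd: float
    probability: float
    months_to_value: int
    hold_months_left: int


def rank_key(o: Opportunity) -> tuple[int, int, bool]:
    band = int(o.ebitda_usd * o.probability // BAND_USD)
    short_hold = o.hold_months_left < SHORT_HOLD_MONTHS
    # Ascending sort: bigger band first, then faster, then short-hold companies.
    return (-band, o.months_to_value, not short_hold)


# Illustrative rows, not real data.
stack = [
    Opportunity("PortCo A", "AP automation", 400_000, 0.8, 3, 36),
    Opportunity("PortCo B", "Contract abstraction", 450_000, 0.7, 3, 12),
    Opportunity("PortCo C", "Support chatbot", 900_000, 0.2, 9, 30),
]
ranked = sorted(stack, key=rank_key)
print([o.company for o in ranked])  # ['PortCo B', 'PortCo A', 'PortCo C']
```

A and B land in the same band with the same speed, so B's 12-month hold decides the order. Two close estimates can still straddle a band edge, so check near-ties by hand.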

Output the stack:

| Rank | Company | Opportunity | Est. Annualized EBITDA ($) | Months to Value | Gate | First Step |
|---|---|---|---|---|---|---|
| 1 | | | | | Go | |
| 2 | | | | | Go | |
| 3 | | | | | Wait: [blocker] | |
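
Rows for this table can be generated so every company is formatted the same way. A small sketch, where `table_row`, its parameters, and the sample values are hypothetical:

```python
from typing import Optional


def table_row(rank: int, company: str, opportunity: str, ebitda_usd: float,
              months: int, blocker: Optional[str], first_step: str) -> str:
    """Hypothetical helper: render one markdown row in the table's column order."""
    gate = f"Wait: {blocker}" if blocker else "Go"
    cells = [str(rank), company, opportunity, f"{ebitda_usd:,.0f}",
             str(months), gate, first_step]
    # Escape pipes so free text cannot split a cell in two.
    return "| " + " | ".join(c.replace("|", "\\|") for c in cells) + " |"


# Illustrative row, not real data.
print(table_row(1, "PortCo A", "AP automation", 400_000, 3, None,
                "Export one month of invoices"))
# | 1 | PortCo A | AP automation | 400,000 | 3 | Go | Export one month of invoices |
```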

### Step 4: Find the Replays

The highest-leverage move in a portfolio is running one successful play at multiple companies. Scan for:

- **Same sector, same function**: two healthcare services portcos with manual prior authorization? One implementation, two deployments.
- **Same tool, different company**: if one portco already has a working invoice-processing setup, flag every other portco with >$Xm in AP volume as a fast follower.
- **Shared vendor leverage**: three portcos buying the same tool is grounds to negotiate a group price.

List each replay with its lead company (the one that proves it) and follower companies (the ones that copy it).
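
A minimal sketch of the first pattern (same sector, same function). It assumes the lead is the Go-gated company with the largest estimate, which is one reasonable rule rather than a requirement; `find_replays`, the dictionary keys, and the sample rows are hypothetical.

```python
from collections import defaultdict


def find_replays(points: list[dict]) -> list[dict]:
    """Hypothetical helper: group leverage points by (sector, function)."""
    groups = defaultdict(list)
    for p in points:
        groups[(p["sector"], p["function"])].append(p)

    replays = []
    for play, members in groups.items():
        companies = {m["company"] for m in members}
        ready = [m for m in members if m["gate"] == "Go"]
        if len(companies) < 2 or not ready:
            continue  # a replay needs two companies and one that can lead
        # Assumption: the largest Go-gated estimate leads.
        lead = max(ready, key=lambda m: m["ebitda_usd"])["company"]
        replays.append({"play": play, "lead": lead,
                        "followers": sorted(companies - {lead})})
    return replays


# Illustrative rows, not real data.
points = [
    {"company": "A", "sector": "healthcare", "function": "prior auth",
     "gate": "Go", "ebitda_usd": 250_000},
    {"company": "B", "sector": "healthcare", "function": "prior auth",
     "gate": "Wait", "ebitda_usd": 400_000},
    {"company": "C", "sector": "logistics", "function": "dispatch",
     "gate": "Go", "ebitda_usd": 300_000},
]
print(find_replays(points))
# [{'play': ('healthcare', 'prior auth'), 'lead': 'A', 'followers': ['B']}]
```

B has the bigger estimate but sits at Wait, so A leads. Grouping on tool or vendor instead is a starting point for the other two patterns.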

### Step 5: Output

One page for the operating partner, structured for a portfolio review:

1. **Top 5 across the portfolio**: the top five rows of the Step 3 table, each with a named owner and a 30-day first step
2. **Replays**: 2-3 playbooks that hit multiple companies at once
3. **Go / Wait by company**: one line each; for Waits, what unblocks them
4. **What we're NOT doing**: opportunities that looked good on paper but failed a gate, listed so the operating partner doesn't relitigate them every quarter
5. **Aggregate EBITDA contribution**: the total portfolio-wide AI opportunity, split into Year 1 quick wins and Years 2-3 scale-up

## Important Notes

- **Rank by dollars, not excitement.** A boring AP automation that saves $400k at a $40m revenue company beats a flashy customer-facing chatbot every time.
- **The binding constraint is almost always data, not models.** If a company can't produce a clean customer list, AI isn't the first project — a data cleanup is. Say so plainly.
- **Off-the-shelf first.** Custom builds are slow, expensive, and fragile for companies without engineering depth. Favor tools they can buy and deploy.
- **Ownership is the real gate.** A quick win with no internal owner dies in 90 days. If no one on the management team wants it, mark it Wait regardless of the dollar size.
- **Hold period drives urgency.** A company 3 years from exit can afford a foundational data project. A company 12 months out needs something that shows up in LTM EBITDA for the CIM; if nothing will, skip it.
- **Failed pilots are signal.** If management already tried something and it didn't stick, find out why before proposing the same thing again.
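
The hold-period note comes down to how many months of savings fall inside the trailing twelve before the CIM. A minimal sketch, assuming savings start at full run-rate once the project reaches value and the LTM window ends at the CIM date; `ltm_capture`, its parameters, and the month counts are hypothetical.

```python
def ltm_capture(annual_savings_usd: float, months_to_value: int, months_to_cim: int) -> float:
    """Hypothetical helper: savings that land inside the LTM window."""
    # Assumption: no ramp-up, so every live month earns 1/12 of annual savings.
    months_live = max(0, min(12, months_to_cim - months_to_value))
    return annual_savings_usd * months_live / 12


# The $400k AP example with illustrative timing.
print(ltm_capture(400_000, months_to_value=3, months_to_cim=9))   # 200000.0
print(ltm_capture(400_000, months_to_value=10, months_to_cim=9))  # 0.0
```

Under these assumptions, a project that reaches value after the CIM date adds nothing to reported LTM EBITDA, however large its run-rate.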
