---
name: dd-checklist
description: Generate and track comprehensive due diligence checklists tailored to the target company's sector, deal type, and complexity. Covers all major workstreams with request lists, status tracking, and red flag escalation. Use when kicking off diligence, organizing a data room review, or tracking outstanding items. Triggers on "dd checklist", "due diligence tracker", "diligence request list", "what do we still need", or "data room review".
---

# Due Diligence Checklist

## Workflow

### Step 1: Scope the Diligence

Ask the user for:
- **Target company**: Name, sector, business model
- **Deal type**: Platform acquisition, add-on, growth equity, recap, carve-out
- **Deal size / complexity**: Determines depth of diligence
- **Key concerns**: Any known issues to prioritize (customer concentration, regulatory, environmental, etc.)
- **Timeline**: Target dates for the letter of intent (LOI) and for close
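
One way to hold these answers and see what still needs asking is a small record. This is a minimal sketch: `DiligenceScope`, its field names, and `ExampleCo` are hypothetical, and it assumes either an LOI date or a close date is enough to count as a timeline.

```python
from dataclasses import dataclass, field
from datetime import date
from typing import List, Optional

# Deal types listed in the scoping questions.
DEAL_TYPES = {"platform acquisition", "add-on", "growth equity", "recap", "carve-out"}


@dataclass
class DiligenceScope:
    """Hypothetical container for the scoping answers."""
    company: str = ""
    sector: str = ""
    business_model: str = ""
    deal_type: str = ""
    complexity: str = ""
    key_concerns: List[str] = field(default_factory=list)
    loi_date: Optional[date] = None
    close_date: Optional[date] = None

    def missing_inputs(self) -> List[str]:
        """Return the inputs that still need to be asked for."""
        required = ("company", "sector", "business_model", "complexity")
        missing = [name for name in required if not getattr(self, name)]
        if self.deal_type.lower() not in DEAL_TYPES:
            missing.append("deal_type")
        # Assumption: either date is enough to count as a timeline.
        if self.loi_date is None and self.close_date is None:
            missing.append("timeline")
        return missing


# Hypothetical target with partial answers.
scope = DiligenceScope(company="ExampleCo", sector="Software/SaaS", deal_type="Add-on")
print(scope.missing_inputs())  # ['business_model', 'complexity', 'timeline']
```

Key concerns are left optional because the user may have no known issues at kickoff.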

### Step 2: Generate Workstream Checklists

Generate a checklist covering every major workstream, tailored to the target's sector, deal type, and complexity:

**Financial Due Diligence**
- Quality of earnings (QoE): revenue and EBITDA adjustments
- Working capital analysis: normalized vs. actual
- Debt and debt-like items
- Capital expenditure (maintenance vs. growth)
- Tax structure and exposure
- Audit history and accounting policies
- Pro forma adjustments (run-rate, synergies)
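
The QoE and working capital items come down to simple arithmetic, sketched here with placeholder figures. The function names are hypothetical, and treating a plain average of period-end balances as "normalized" working capital is an assumption; deal teams may normalize differently.

```python
def adjusted_ebitda(reported, adjustments):
    """Add signed adjustments (positive = add-back, negative = deduction)."""
    return reported + sum(adjustments.values())


def working_capital_gap(period_balances, actual):
    """Return (normalized, actual - normalized)."""
    # Assumption: normalized working capital is a simple average of the periods.
    normalized = sum(period_balances) / len(period_balances)
    return normalized, actual - normalized


# Placeholder figures for illustration only.
ebitda = adjusted_ebitda(10.0, {"one-time legal fees": 0.5, "non-recurring revenue": -1.5})
normalized, gap = working_capital_gap([4.0, 5.0, 6.0, 5.0], actual=4.5)
print(ebitda, normalized, gap)  # 9.0 5.0 -0.5
```

A negative gap means actual working capital sits below the normalized level.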

**Commercial Due Diligence**
- Market size and growth (TAM/SAM/SOM)
- Competitive positioning and market share
- Customer analysis: concentration, retention, NPS
- Pricing power and contract structure
- Sales pipeline and backlog
- Go-to-market effectiveness
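
For the customer analysis item, concentration and retention could be measured as in this sketch. It assumes concentration means top-N revenue share and retention means customer-count (logo) retention; the function names and figures are hypothetical.

```python
def top_n_share(revenue_by_customer, n):
    """Share of total revenue held by the n largest customers."""
    revenues = sorted(revenue_by_customer.values(), reverse=True)
    return sum(revenues[:n]) / sum(revenues)


def logo_retention(start_customers, end_customers):
    """Share of starting customers still present at period end."""
    # Assumption: retention is counted by customer, not by revenue.
    return len(start_customers & end_customers) / len(start_customers)


# Placeholder data for illustration only.
concentration = top_n_share({"A": 50, "B": 30, "C": 15, "D": 5}, n=2)
retention = logo_retention({"A", "B", "C", "D"}, {"A", "B", "C", "E"})
print(concentration, retention)  # 0.8 0.75
```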

**Legal Due Diligence**
- Corporate structure and org chart
- Material contracts (customer, supplier, partnership)
- Litigation history and pending claims
- IP portfolio and protection
- Regulatory compliance
- Employment agreements and non-competes

**Operational Due Diligence**
- Management team assessment
- Organizational structure and key person risk
- IT systems and infrastructure
- Supply chain and vendor dependencies
- Facilities and real estate
- Insurance coverage

**HR / People Due Diligence**
- Org chart and headcount trends
- Compensation benchmarking
- Benefits and pension obligations
- Key employee retention risk
- Culture assessment
- Union/labor agreements

**IT / Technology Due Diligence** (for tech-enabled businesses)
- Technology stack and architecture
- Technical debt assessment
- Cybersecurity posture
- Data privacy compliance (GDPR, CCPA, SOC2)
- Product roadmap and R&D spend
- Scalability assessment

**Environmental / ESG** (where applicable)
- Environmental liabilities
- Regulatory compliance history
- ESG risks and opportunities
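
The workstreams above split into five that always apply and two that are conditional. A minimal sketch of that selection, assuming two yes/no flags from scoping; the function names, the flags, and the abbreviated `CATALOG` are hypothetical.

```python
CORE = ["Financial", "Commercial", "Legal", "Operational", "HR / People"]

# Abbreviated, hypothetical catalog; a real one would hold every item listed above.
CATALOG = {
    "Financial": ["Quality of earnings (QoE)", "Debt and debt-like items"],
    "Legal": ["Material contracts"],
    "IT / Technology": ["Cybersecurity posture"],
    "Environmental / ESG": ["Environmental liabilities"],
}


def select_workstreams(tech_enabled, esg_applicable):
    """Return the core workstreams plus whichever conditional ones apply."""
    streams = list(CORE)
    if tech_enabled:
        streams.append("IT / Technology")
    if esg_applicable:
        streams.append("Environmental / ESG")
    return streams


def build_checklist(catalog, workstreams):
    """Create one row per item, each starting at Not Started."""
    return [
        {"item": item, "workstream": stream, "status": "Not Started"}
        for stream in workstreams
        for item in catalog.get(stream, [])
    ]


checklist = build_checklist(CATALOG, select_workstreams(tech_enabled=True, esg_applicable=False))
print(len(checklist))  # 4
```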

### Step 3: Status Tracking

For each item, track the following fields (P0 is the highest priority):

| Item | Workstream | Priority | Status | Owner | Notes |
|------|-----------|----------|--------|-------|-------|
| QoE report | Financial | P0 | Pending | | |
| Customer interviews | Commercial | P0 | In Progress | | 3 of 10 complete |

Status options: Not Started → Requested → Received → In Review → Complete → Red Flag

### Step 4: Red Flag Summary

Maintain a running list of red flags discovered during diligence. For each one, record:
- What was found
- Which workstream it belongs to
- Severity (deal-breaker / significant / manageable)
- Mitigant or path to resolution
- Impact on valuation or deal terms
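
These five fields could be kept as one record per flag and listed most severe first. A minimal sketch; `RedFlag`, `by_severity`, and the sample findings are hypothetical.

```python
from dataclasses import dataclass

# Lower rank sorts first.
SEVERITY_RANK = {"deal-breaker": 0, "significant": 1, "manageable": 2}


@dataclass
class RedFlag:
    """Hypothetical record mirroring the five fields above."""
    finding: str
    workstream: str
    severity: str
    mitigant: str = ""
    impact: str = ""


def by_severity(flags):
    """Sort most severe first; ties keep their discovery order (stable sort)."""
    return sorted(flags, key=lambda flag: SEVERITY_RANK[flag.severity])


# Placeholder findings for illustration only.
flags = [
    RedFlag("Expired non-competes", "Legal", "manageable"),
    RedFlag("Unrecorded environmental liability", "Environmental / ESG", "deal-breaker"),
    RedFlag("High customer concentration", "Commercial", "significant"),
]
ranked = by_severity(flags)
print([flag.severity for flag in ranked])  # ['deal-breaker', 'significant', 'manageable']
```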

### Step 5: Output

- Excel workbook with one tab per workstream (default)
- Summary dashboard: % complete by workstream, outstanding items, red flags
- Weekly status update for the deal team
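
The dashboard figures can be derived from the tracking rows. This sketch assumes only Complete items count toward % complete and that Red Flag items are reported separately from other outstanding items; `summarize` and the sample rows are hypothetical.

```python
def summarize(items):
    """Return % complete, outstanding items, and red flags per workstream."""
    grouped = {}
    for row in items:
        grouped.setdefault(row["workstream"], []).append(row)

    summary = {}
    for stream, rows in grouped.items():
        # Assumption: only Complete counts toward % complete.
        done = sum(1 for row in rows if row["status"] == "Complete")
        summary[stream] = {
            "pct_complete": round(100 * done / len(rows), 1),
            "outstanding": [
                row["item"] for row in rows
                if row["status"] not in ("Complete", "Red Flag")
            ],
            "red_flags": [row["item"] for row in rows if row["status"] == "Red Flag"],
        }
    return summary


# Placeholder rows for illustration only.
dashboard = summarize([
    {"item": "QoE report", "workstream": "Financial", "status": "Complete"},
    {"item": "Debt schedule", "workstream": "Financial", "status": "Requested"},
    {"item": "Customer interviews", "workstream": "Commercial", "status": "Red Flag"},
])
print(dashboard["Financial"]["pct_complete"])  # 50.0
```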

## Sector-Specific Additions

Automatically add the items relevant to the target's sector:
- **Software/SaaS**: ARR quality, cohort analysis, hosting costs, SOC 2
- **Healthcare**: Regulatory approvals, reimbursement risk, payor mix
- **Industrial**: Equipment condition, environmental remediation, safety record
- **Financial services**: Regulatory capital, compliance history, credit quality
- **Consumer**: Brand health, channel mix, seasonality, inventory management
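
A lookup table is one way to apply these additions without duplicating items already on the checklist. This sketch covers two sectors only and assumes a case-insensitive name match is enough to detect a duplicate; `with_sector_items` is a hypothetical helper.

```python
# Two of the sectors listed above; the rest would follow the same pattern.
SECTOR_ITEMS = {
    "Software/SaaS": ["ARR quality", "Cohort analysis", "Hosting costs", "SOC 2"],
    "Healthcare": ["Regulatory approvals", "Reimbursement risk", "Payor mix"],
}


def with_sector_items(base_items, sector):
    """Append sector items that are not already on the checklist."""
    # Assumption: a case-insensitive name match identifies a duplicate.
    seen = {item.lower() for item in base_items}
    extras = [item for item in SECTOR_ITEMS.get(sector, []) if item.lower() not in seen]
    return base_items + extras


items = with_sector_items(["Cybersecurity posture", "SOC 2"], "Software/SaaS")
print(len(items))  # 5
```

An unlisted sector returns the base checklist unchanged.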

## Important Notes

- Prioritize P0 items that gate the LOI or close
- Flag items where the seller is slow to respond; delays may signal an underlying issue
- Cross-reference data room contents against the checklist to identify gaps
- Treat the checklist as a living document and update it as diligence progresses
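
The gap check and the slow-response flag can be sketched together. This assumes each data room file has already been tagged with the checklist item it supports; the 10-day threshold, function names, file name, and dates are hypothetical.

```python
from datetime import date


def find_gaps(checklist_items, data_room_index):
    """Return checklist items with no supporting file in the data room."""
    # Assumption: data_room_index maps file name -> checklist item it supports.
    covered = set(data_room_index.values())
    return [item for item in checklist_items if item not in covered]


def slow_responses(open_requests, today, max_days=10):
    """Return open requests older than max_days (hypothetical threshold)."""
    return [
        item for item, requested_on in open_requests.items()
        if (today - requested_on).days > max_days
    ]


# Placeholder data for illustration only.
gaps = find_gaps(["QoE report", "Material contracts"], {"qoe_draft.pdf": "QoE report"})
late = slow_responses(
    {"Material contracts": date(2024, 3, 1), "Insurance coverage": date(2024, 3, 12)},
    today=date(2024, 3, 15),
)
print(gaps, late)  # ['Material contracts'] ['Material contracts']
```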
