---
name: dd-meeting-prep
description: Prepare for due diligence meetings — management presentations, expert network calls, customer references, and advisor sessions. Generates targeted question lists, benchmarks to reference, and red flags to probe. Use before any diligence meeting or call. Triggers on "prep for management meeting", "diligence call prep", "expert call questions", "customer reference questions", or "meeting prep for [company]".
---

# Diligence Meeting Prep

## Workflow

### Step 1: Meeting Context

Ask the user for:
- **Meeting type**: Management presentation, expert call, customer reference, advisor check-in, site visit
- **Attendees**: Who is attending from the target company or third party
- **Topic focus**: Full business overview or a specific workstream (financial, commercial, operational, tech)
- **What they already know**: Prior meetings, the confidential information memorandum (CIM), data room findings
- **Key concerns**: Specific issues to probe

### Step 2: Generate Question List

Organize questions by priority and topic. The structure depends on the meeting type:

#### Management Presentation
**Business Overview (warm-up)**
- Walk us through the founding story and key milestones
- How do you describe the business to someone unfamiliar with the space?
- What are you most proud of? What would you do differently?

**Revenue & Growth**
- Walk us through revenue by customer/segment/geography
- What's driving growth: price, volume, or new customers?
- What does the sales cycle look like? How has win rate trended?
- Where do you see the biggest growth opportunities in the next 3-5 years?
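
To test management's answer on growth drivers against the numbers, revenue can be split into price, volume, and customer effects before the meeting. This is a minimal sketch, assuming customer-level units and average prices are available for two periods. The function name, input layout, and figures are hypothetical.

```python
def revenue_bridge(prior, current):
    """Split the revenue change into price, volume, new, and lost effects.

    Assumed input layout: {customer: (units, average_price)} per period.
    """
    bridge = {"price": 0.0, "volume": 0.0, "new": 0.0, "lost": 0.0}
    for customer in prior.keys() | current.keys():
        if customer not in prior:
            # Billed only in the current period: new-customer revenue
            units, price = current[customer]
            bridge["new"] += units * price
        elif customer not in current:
            # Billed only in the prior period: lost-customer revenue
            units, price = prior[customer]
            bridge["lost"] -= units * price
        else:
            units0, price0 = prior[customer]
            units1, price1 = current[customer]
            # Volume is valued at the old price, price at the new volume
            bridge["volume"] += (units1 - units0) * price0
            bridge["price"] += (price1 - price0) * units1
    return bridge


# Hypothetical figures: revenue moves from 1,200 to 1,510
prior = {"A": (100, 10), "B": (10, 20)}
current = {"A": (110, 11), "C": (30, 10)}
print(revenue_bridge(prior, current))
# {'price': 110.0, 'volume': 100.0, 'new': 300.0, 'lost': -200.0}
```

The four effects sum to the total revenue change. Assigning the price-volume cross term to price is one convention among several, so confirm which one management uses.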

**Competitive Positioning**
- Who do you lose deals to and why?
- What's your moat? How defensible is it?
- How do customers evaluate you vs. alternatives?

**Operations & Team**
- Walk us through the org chart — who are the key people?
- What roles are you hiring for? What's been hardest to fill?
- What keeps you up at night operationally?

**Financial Deep-Dive**
- Walk us through the margin bridge: what's changed and why?
- Are there any one-time or non-recurring items we should understand?
- How do you think about maintenance vs. growth capex?
- How seasonal is working capital?
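
A rough margin bridge built beforehand shows which cost lines deserve follow-up. This sketch assumes a simple cost-line view, where each line's contribution is its change as a share of revenue. The function name, cost labels, and figures are hypothetical.

```python
def margin_bridge(rev0, costs0, rev1, costs1):
    """Return each cost line's contribution to the margin change, in bps.

    Assumed input layout: {cost_line: amount} per period.
    A positive value means the line helped margin.
    """
    bridge = {}
    for line in sorted(costs0.keys() | costs1.keys()):
        # A line missing from one period is treated as zero cost
        share0 = costs0.get(line, 0) / rev0
        share1 = costs1.get(line, 0) / rev1
        bridge[line] = round((share0 - share1) * 10_000)
    return bridge


# Hypothetical figures: margin is 15% in both periods
print(margin_bridge(
    100, {"cogs": 60, "opex": 25},
    120, {"cogs": 69, "opex": 30, "one_time": 3},
))
# {'cogs': 250, 'one_time': -250, 'opex': 0}
```

In this case a flat headline margin hides a gross margin gain offset by an item labeled one-time, which makes both lines worth a direct question.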

**Forward Look**
- Walk us through the budget/plan for next year
- Which assumptions are you most and least confident in?
- What would need to go right to significantly beat plan, or wrong to significantly miss it?

#### Expert Network Call
- How do you view [company]'s positioning in the market?
- What are the secular trends driving this space?
- Who are the strongest competitors and why?
- What risks should an investor be aware of?
- If you were buying this business, what would you diligence most carefully?

#### Customer Reference Call
- How did you find [company] and why did you choose them?
- What alternatives did you evaluate?
- What do they do well? Where could they improve?
- How likely are you to renew/expand? What would change that?
- If they raised prices 10-20%, how would you react?
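
One way to read the answers to the pricing question is to compare them with the break-even volume loss. This is a simplified revenue-only view, assuming a uniform price increase $p$ and a resulting fractional volume loss $c$ (both symbols are introduced here for illustration):

$$
(1 + p)(1 - c) = 1 \quad\Longrightarrow\quad c = \frac{p}{1 + p}
$$

Under these assumptions, a 10% increase holds revenue flat if volume falls by about 9.1% ($0.10 / 1.10$), and a 20% increase if it falls by about 16.7% ($0.20 / 1.20$).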

### Step 3: Benchmarks & Context

For each key topic, provide relevant benchmarks:
- Industry growth rates and margin profiles
- Comparable company metrics (if a comps analysis exists in the session)
- Data points from the CIM or data room that warrant follow-up
- Discrepancies between different data sources to clarify
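
Discrepancies between sources can be surfaced with a pairwise comparison of shared metrics. This is a minimal sketch, assuming the figures have already been put on the same period, currency, and definition. The function name, the 2% tolerance, and the figures are hypothetical.

```python
from itertools import combinations


def find_discrepancies(sources, tolerance=0.02):
    """List metrics that differ across sources by more than the tolerance.

    Assumed input layout: {source_name: {metric: value}}.
    The 2% default tolerance is an illustrative assumption.
    """
    flags = []
    for (name_a, a), (name_b, b) in combinations(sources.items(), 2):
        # Only metrics reported by both sources can be compared
        for metric in sorted(a.keys() & b.keys()):
            scale = max(abs(a[metric]), abs(b[metric]))
            # Relative gap against the larger value; skip if both are zero
            if scale and abs(a[metric] - b[metric]) / scale > tolerance:
                flags.append((metric, name_a, a[metric], name_b, b[metric]))
    return flags


# Hypothetical figures
sources = {
    "CIM": {"revenue": 50.0, "ebitda": 10.0},
    "data room": {"revenue": 49.8, "ebitda": 9.0},
}
print(find_discrepancies(sources))
# [('ebitda', 'CIM', 10.0, 'data room', 9.0)]
```

Each flagged tuple can become a neutral question asking the attendee to reconcile the two numbers.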

### Step 4: Red Flags to Probe

Based on what's known, flag specific areas to dig into:
- Inconsistencies in the CIM or financials
- Customer concentration or churn signals
- Management team gaps or recent departures
- Unusual accounting treatments
- Missing data room items
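
Some of these flags (concentration, churn, missing data room items) lend themselves to a quick mechanical screen. This sketch assumes revenue by customer for two periods and a request list. The function name, the 20% and 10% thresholds, and the sample data are hypothetical and would need tuning to the sector.

```python
def screen_red_flags(prior_rev, current_rev, requested, received,
                     top_limit=0.20, churn_limit=0.10):
    """Return red flags as short strings.

    Assumed inputs: {customer: revenue} per period, plus sets of item names.
    Both default thresholds are illustrative assumptions.
    """
    flags = []

    # Concentration: largest customer's share of current revenue
    top = max(current_rev, key=current_rev.get)
    share = current_rev[top] / sum(current_rev.values())
    if share > top_limit:
        flags.append(f"Concentration: {top} is {share:.0%} of revenue")

    # Churn: prior revenue from customers absent in the current period
    lost = sum(rev for name, rev in prior_rev.items() if name not in current_rev)
    churn = lost / sum(prior_rev.values())
    if churn > churn_limit:
        flags.append(f"Churn: lost customers were {churn:.0%} of prior revenue")

    # Data room gaps: requested but not yet received
    flags.extend(f"Missing: {item}" for item in sorted(requested - received))
    return flags


# Hypothetical data
for flag in screen_red_flags(
    {"A": 40, "B": 30, "C": 30},
    {"A": 45, "B": 35, "D": 20},
    {"AR aging", "customer contracts"},
    {"AR aging"},
):
    print(flag)
```

The churn check counts only fully lost customers, so it will not catch accounts that stayed but shrank. Management gaps and accounting treatments still need judgment.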

### Step 5: Output

Produce a one-page meeting prep doc containing:
1. **Meeting logistics**: Who, when, where, duration
2. **Objectives**: Top 3 things you need to learn from this meeting
3. **Question list**: Prioritized, grouped by topic (star the must-asks)
4. **Benchmarks**: Key numbers to reference
5. **Red flags**: Specific items to probe
6. **Follow-up items**: What to request after the meeting
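
The question list section can be assembled by ranking, capping, and grouping the candidates. This is a minimal sketch that applies the 20-question ceiling and standard closing question from the Important Notes. The `Question` class, its fields, the function name, and the `(*)` marker are hypothetical.

```python
from dataclasses import dataclass

CLOSER = "What haven't we asked about that we should?"


@dataclass
class Question:
    """Hypothetical record for one candidate question."""
    topic: str
    text: str
    priority: int  # assumed scale: 1 is the highest priority
    must_ask: bool = False


def question_section(questions, limit=20):
    """Render a capped, topic-grouped list with must-asks starred."""
    # Must-asks rank first, then priority; one slot is saved for the closer
    ranked = sorted(questions, key=lambda q: (not q.must_ask, q.priority))
    # Seed topics in input order so warm-up topics stay at the top
    by_topic = {q.topic: [] for q in questions}
    for q in ranked[:limit - 1]:
        by_topic[q.topic].append(q)

    lines = []
    for topic, items in by_topic.items():
        if not items:
            continue  # every question in this topic was cut by the cap
        lines.append(f"**{topic}**")
        for q in items:
            star = "(*) " if q.must_ask else ""
            lines.append(f"- {star}{q.text}")
        lines.append("")
    lines += ["**Closing**", f"- {CLOSER}"]
    return "\n".join(lines)


print(question_section([
    Question("Business Overview", "What are you most proud of?", 3),
    Question("Revenue & Growth", "How has win rate trended?", 2),
    Question("Revenue & Growth", "What's driving growth?", 1, must_ask=True),
]))
```

Ranking before capping means low-priority questions are dropped first, so must-asks survive as long as they fit within the limit.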

## Important Notes

- Lead with open-ended questions — let management talk, then follow up on specifics
- Don't lead the witness — ask neutral questions, not "isn't it true that..."
- Take notes on body language and confidence levels, not just answers
- Always end with: "What haven't we asked about that we should?"
- Cap the question list at 15-20: a 60-90 min session leaves only 3-6 minutes per question, so you won't get through more
