---
name: deal-screening
description: Quickly screen inbound deal flow (CIMs, teasers, and broker materials) against the fund's investment criteria. Extracts key deal metrics, applies a pass/fail framework, and outputs a one-page screening memo. Use when reviewing new deal flow, triaging inbound materials, or deciding whether to take a first call. Triggers on "screen this deal", "review this CIM", "should we look at this", "triage this teaser", or "deal screening".
---

# Deal Screening

## Workflow

### Step 1: Extract Deal Facts

From the provided CIM, teaser, or description, extract:

- **Company**: Name, location, sector/subsector
- **Description**: What the company does (1-2 sentences)
- **Financials**: Revenue, EBITDA, margins, growth rate
- **Deal type**: Platform, add-on, recap, minority, carve-out
- **Asking price / valuation**: Multiple and enterprise value (EV), if stated
- **Seller motivation**: Why the seller is selling now
- **Management**: Whether the team is rolling equity or exiting
- **Key customers**: Largest accounts and concentration risk
- **Key risks**: Obvious red flags
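
A minimal sketch of how the numeric facts might be recorded, assuming all amounts share one currency unit. The `DealFacts` class, its field names, and the sample figures are hypothetical placeholders. Unstated values stay `None`, so a derived ratio is left blank rather than guessed.

```python
from dataclasses import dataclass
from typing import Optional


@dataclass
class DealFacts:
    """Hypothetical record of extracted facts; field names are assumptions."""

    company: str
    deal_type: str  # platform, add-on, recap, minority, or carve-out
    # Assumed unit: $M. None means the materials did not state the figure.
    revenue: Optional[float] = None
    prior_revenue: Optional[float] = None
    ebitda: Optional[float] = None
    enterprise_value: Optional[float] = None

    @property
    def ebitda_margin(self) -> Optional[float]:
        """EBITDA / revenue, or None if an input is missing or revenue <= 0."""
        if self.ebitda is None or self.revenue is None or self.revenue <= 0:
            return None
        return self.ebitda / self.revenue

    @property
    def revenue_growth(self) -> Optional[float]:
        """Growth over the prior period, or None if it cannot be computed."""
        if self.revenue is None or self.prior_revenue is None or self.prior_revenue <= 0:
            return None
        return self.revenue / self.prior_revenue - 1

    @property
    def ev_to_ebitda(self) -> Optional[float]:
        """EV / EBITDA; None when EBITDA is missing, zero, or negative."""
        if self.enterprise_value is None or self.ebitda is None or self.ebitda <= 0:
            return None
        return self.enterprise_value / self.ebitda


# Placeholder figures for illustration only.
deal = DealFacts("ExampleCo", "platform", revenue=50.0, prior_revenue=40.0,
                 ebitda=10.0, enterprise_value=80.0)
print(deal.ebitda_margin, deal.revenue_growth, deal.ev_to_ebitda)  # 0.2 0.25 8.0
```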

### Step 2: Screen Against Criteria

Apply the fund's investment criteria (ask the user for them if they are not known):

| Criterion | Target | Actual | Pass/Fail |
|-----------|--------|--------|-----------|
| Revenue range | | | |
| EBITDA range | | | |
| EBITDA margin | | | |
| Growth profile | | | |
| Sector fit | | | |
| Geography | | | |
| Deal size / EV | | | |
| Valuation (x EBITDA) | | | |
| Customer concentration | | | |
| Management continuity | | | |
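
One way to fill the Pass/Fail column, as a sketch: treat numeric criteria as inclusive ranges and categorical ones (sector, geography) as sets of allowed values. The `screen` function, the extra `Unknown` result for missing data, and every threshold shown are assumptions for illustration, not the fund's real criteria.

```python
def screen(targets: dict, actuals: dict) -> dict:
    """Hypothetical helper: map each criterion to Pass, Fail, or Unknown.

    A target is either a set of allowed values or a (low, high) tuple in
    which None leaves that side unbounded.
    """
    results = {}
    for name, target in targets.items():
        value = actuals.get(name)
        if value is None:
            # Assumed convention: missing data is surfaced, never passed.
            results[name] = "Unknown"
        elif isinstance(target, set):
            results[name] = "Pass" if value in target else "Fail"
        else:
            low, high = target
            in_range = (low is None or value >= low) and (high is None or value <= high)
            results[name] = "Pass" if in_range else "Fail"
    return results


# Placeholder targets and actuals; substitute the fund's confirmed criteria.
targets = {
    "Revenue range": (25.0, 150.0),          # $M
    "EBITDA margin": (0.15, None),           # minimum only
    "Sector fit": {"Software", "Healthcare"},
    "Valuation (x EBITDA)": (None, 10.0),    # maximum only
    "Customer concentration": (None, 0.20),  # largest customer's share of revenue
}
actuals = {
    "Revenue range": 50.0,
    "EBITDA margin": 0.20,
    "Sector fit": "Software",
    "Valuation (x EBITDA)": 12.0,
}
results = screen(targets, actuals)
for name, outcome in results.items():
    print(f"{name}: {outcome}")
```

With these placeholders, valuation fails (12.0x against a 10.0x cap) and customer concentration comes back `Unknown`, which makes it a natural first-call question.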

### Step 3: Quick Assessment

Provide a 3-part assessment:

1. **Verdict**: Pass / Further Diligence / Hard Pass
2. **Bull case** (2-3 bullets): Why this could be a good deal
3. **Bear case** (2-3 bullets): Key risks and concerns
4. **Key questions**: What you'd need answered on a first call
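
The verdict is a judgment call, but a simple rule can supply a starting point. This sketch assumes "Pass" means the deal clears the screen, and that the fund names a few must-have criteria whose failure ends the review. The `suggest_verdict` function, the `Unknown` result for missing data, and the must-have set are all hypothetical.

```python
def suggest_verdict(results: dict, must_have: set) -> str:
    """Hypothetical rule; results maps criterion -> Pass, Fail, or Unknown."""
    # Assumption: failing any must-have criterion ends the review.
    if any(results.get(name) == "Fail" for name in must_have):
        return "Hard Pass"
    # Any other failure or data gap calls for a closer look.
    if any(outcome != "Pass" for outcome in results.values()):
        return "Further Diligence"
    # Assumption: "Pass" here means the deal clears the screen.
    return "Pass"


# Placeholder inputs for illustration only.
must_have = {"Sector fit", "Geography"}
results = {"Sector fit": "Pass", "Geography": "Pass", "Valuation (x EBITDA)": "Fail"}
verdict = suggest_verdict(results, must_have)
print(verdict)  # Further Diligence
```

Treat the suggestion as a default that the bull and bear cases can override.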

### Step 4: Output

Produce a one-page screening memo suitable for sharing with partners or for an investment committee (IC) quick screen.
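
A possible layout, assuming a markdown memo that leads with the verdict, then the criteria table from Step 2 and the assessment from Step 3. The `render_memo` function, the section order, and the sample content are illustrative assumptions.

```python
def render_memo(company: str, verdict: str, rows: list,
                bull: list, bear: list, questions: list) -> str:
    """Hypothetical renderer; each row is (criterion, target, actual, result)."""
    # Step 3 limits the bull and bear cases to 2-3 bullets each.
    for label, points in (("Bull case", bull), ("Bear case", bear)):
        if not 2 <= len(points) <= 3:
            raise ValueError(f"{label} needs 2-3 bullets, got {len(points)}")

    # Assumed layout: verdict first, so a reader sees it immediately.
    lines = [
        f"# Screening Memo: {company}",
        "",
        f"**Verdict**: {verdict}",
        "",
        "| Criterion | Target | Actual | Pass/Fail |",
        "|-----------|--------|--------|-----------|",
    ]
    lines += ["| " + " | ".join(row) + " |" for row in rows]
    for title, points in (("Bull case", bull), ("Bear case", bear),
                          ("Key questions", questions)):
        lines += ["", f"## {title}", ""]
        lines += [f"- {point}" for point in points]
    return "\n".join(lines)


# Placeholder content for illustration only.
memo = render_memo(
    "ExampleCo",
    "Further Diligence",
    [("Valuation (x EBITDA)", "<= 10.0x", "12.0x", "Fail")],
    bull=["Sector fit", "Margin above target"],
    bear=["Asking multiple above cap", "Customer concentration not disclosed"],
    questions=["What share of revenue comes from the largest customer?"],
)
print(memo)
```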

## Important Notes

- Speed matters: screening should take minutes, not hours
- Be direct about red flags; don't bury concerns
- If the financials seem inconsistent or incomplete, say so explicitly
- Ask for the fund's criteria upfront if this is the first screening
- Save screening criteria in memory for future deals once confirmed
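
For the note on inconsistent or incomplete financials, one quick check is to recompute the margin from stated revenue and EBITDA and compare it with the stated margin. A minimal sketch, where the `flag_financials` function, its dictionary keys, and the one-point tolerance are assumptions:

```python
def flag_financials(facts: dict, tolerance: float = 0.01) -> list:
    """Hypothetical check; returns one message per gap or inconsistency."""
    # Incomplete: assumed minimum set of figures needed to screen.
    flags = [f"Missing {key}" for key in ("revenue", "ebitda")
             if facts.get(key) is None]

    revenue, ebitda = facts.get("revenue"), facts.get("ebitda")
    if revenue is not None and ebitda is not None and revenue > 0:
        if ebitda > revenue:
            flags.append("EBITDA exceeds revenue")
        # Inconsistent: stated margin differs from the implied margin by more
        # than the assumed tolerance (one percentage point by default).
        implied = ebitda / revenue
        stated = facts.get("stated_margin")
        if stated is not None and abs(stated - implied) > tolerance:
            flags.append(f"Stated margin {stated:.1%} vs. implied {implied:.1%}")
    return flags


# Placeholder figures for illustration only.
flags = flag_financials({"revenue": 50.0, "ebitda": 10.0, "stated_margin": 0.25})
print(flags)  # ['Stated margin 25.0% vs. implied 20.0%']
```

A mismatch is not necessarily an error; it can come from adjusted versus reported EBITDA or from figures that cover different periods, so it belongs in the key questions.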
