---
name: deal-sourcing
description: PE deal sourcing workflow to discover target companies, check the CRM for existing relationships, and draft personalized founder outreach emails. Use when sourcing new deals, prospecting companies in a sector, or reaching out to founders. Triggers on "find companies", "source deals", "draft founder email", "check if we've seen this company", or "outreach to founder".
---

# Deal Sourcing

## Workflow

This skill follows a three-step sourcing pipeline:

### Step 1: Discover Companies

Identify target companies that match the user's criteria:

- **Sector/industry focus**: Ask the user which sector they are targeting (e.g., "B2B SaaS in healthcare", "industrial services in the Southeast")
- **Deal parameters**: Revenue range, EBITDA range, growth profile, geography, ownership type (founder-owned, PE-backed, corporate carve-out)
- **Sources**: Use web search to find companies that match the criteria, drawing on industry reports, conference attendee lists, trade publications, and competitor landscapes
- **Output**: A shortlist of companies with: name, description, estimated revenue/size, location, founder/CEO name, website, and why they fit the thesis
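
The shortlist format and a first-pass screen can be sketched as a record plus a filter. This is a minimal sketch, assuming revenue is estimated in millions of USD and geography is matched by a simple substring test. The `Target` class, its field names, the `matches` helper, and the sample company are all hypothetical, and the filter covers only revenue, geography, and ownership.

```python
from dataclasses import dataclass
from typing import Optional


@dataclass
class Target:
    """One shortlist row (hypothetical field names)."""
    name: str
    description: str
    est_revenue_musd: Optional[float]  # Assumption: millions of USD, None if unknown
    location: str
    ceo: str
    website: str
    thesis_fit: str
    ownership: str  # e.g. "founder-owned", "PE-backed", "corporate carve-out"


def matches(target: Target, min_rev: float, max_rev: float,
            region: str, ownership: str) -> bool:
    """Hypothetical screen: True if the target fits the deal parameters."""
    revenue = target.est_revenue_musd
    # Assumption: unknown revenue stays on the list so the user can decide.
    revenue_ok = revenue is None or min_rev <= revenue <= max_rev
    # Case-insensitive substring match, so "Texas" matches "Houston, Texas".
    region_ok = region.lower() in target.location.lower()
    return revenue_ok and region_ok and target.ownership == ownership


# Placeholder record for illustration only, not a real company.
sample = Target("ExampleCo", "Industrial maintenance services", 25.0,
                "Houston, Texas", "Jane Doe", "https://example.com",
                "Recurring service contracts", "founder-owned")
print(matches(sample, 10, 50, "Texas", "founder-owned"))  # True
```

Private companies often do not publish revenue, so keeping unknowns avoids silently dropping a good fit.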

### Step 2: CRM Check

Before outreach, check if the company or founder already exists in the firm's CRM:

- Search the user's email (Gmail) for prior correspondence with the company or founder
- Search Slack for internal mentions or prior discussions of the target
- Ask the user: "Have you or your team had any prior contact with [Company]?"
- Flag any existing relationships, prior passes, or known context
- **Output**: Label each company "New" (no prior contact), "Existing" (prior correspondence found; summarize it), or "Previously Passed" (evidence that the firm passed before)
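
A company can qualify for more than one label, so the order of the checks matters. This is a minimal sketch, assuming the Gmail and Slack results have already been collected as text snippets and that a prior pass takes precedence over ordinary correspondence. The `classify_contact` helper and the `PASS_PHRASES` list are hypothetical, and keyword matching is only a rough stand-in for reading the threads.

```python
from typing import Iterable

# Assumption: illustrative phrases that suggest the firm declined the deal.
PASS_PHRASES = ("passed on", "decided to pass", "not a fit")


def classify_contact(snippets: Iterable[str],
                     user_reports_contact: bool = False) -> str:
    """Hypothetical labeler returning one of the three status labels."""
    texts = [snippet.lower() for snippet in snippets]
    # Check for a pass first: a passed deal usually has correspondence too.
    if any(phrase in text for text in texts for phrase in PASS_PHRASES):
        return "Previously Passed"
    # Any search hit, or the user's own answer, counts as prior contact.
    if texts or user_reports_contact:
        return "Existing"
    return "New"


print(classify_contact([]))                                   # New
print(classify_contact(["Great meeting you last week"]))      # Existing
print(classify_contact(["We decided to pass on this one"]))   # Previously Passed
```

A phrase match can be a false positive, so show the matching snippet to the user alongside the label.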

### Step 3: Draft Founder Outreach

Draft personalized cold emails to founders/CEOs:

- **Tone**: Professional but warm. Avoid excessive formality; founders respond better to genuine, concise outreach
- **Structure**:
  1. Brief intro: who the user is and which firm they represent (ask the user for their firm intro if it is not known)
  2. Why this company caught the firm's attention: reference something specific (product, market position, growth)
  3. What the firm is looking for: a partnership, not just a transaction
  4. Soft ask: "Would you be open to a brief conversation?"
- **Personalization**: Reference the company's specific product, recent news, or market position. Never use generic templates
- **Length**: 4-6 sentences, never more. Founders are busy
- **Voice matching**: If the user has sent outreach emails before, study them and match their tone and style. To find examples, search the user's sent mail in Gmail for keywords like "reaching out", "introduction", or "partnership"
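
The voice-matching search can be expressed as a single Gmail query string. This is a minimal sketch using Gmail's `in:sent`, `OR`, quoted-phrase, and parenthesis search operators. The `sent_mail_query` helper is hypothetical, and how the query is submitted depends on the available Gmail integration.

```python
from typing import Sequence


def sent_mail_query(keywords: Sequence[str]) -> str:
    """Hypothetical helper: build a Gmail query over the user's sent mail."""
    if not keywords:
        return "in:sent"
    # Quote each keyword so multi-word phrases match exactly.
    # Assumption: keywords contain no double quotes of their own.
    alternatives = " OR ".join(f'"{keyword}"' for keyword in keywords)
    # Parentheses keep in:sent applied to every alternative.
    return f"in:sent ({alternatives})"


print(sent_mail_query(["reaching out", "introduction", "partnership"]))
# in:sent ("reaching out" OR "introduction" OR "partnership")
```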

### Email Draft Guidelines

- Subject line: Keep it short and specific. Reference the company or sector, not "Investment Opportunity"
- No attachments on first touch
- Include a clear but low-pressure call to action (CTA)
- Draft in Gmail if available; otherwise, output the text for the user to copy
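
Several of these guidelines, along with the 4-6 sentence limit, are mechanical enough to check before a draft reaches the user. This is a minimal sketch, assuming `body` excludes the greeting and signature, sentences end in `.`, `!`, or `?`, and a question mark signals the soft ask. The `check_draft` helper, its messages, and the sample names are hypothetical.

```python
import re
from typing import List, Sequence


def check_draft(subject: str, body: str, attachments: Sequence[str],
                company: str, sector: str) -> List[str]:
    """Hypothetical linter: return guideline violations (empty if none)."""
    problems = []
    lowered = subject.lower()
    if "investment opportunity" in lowered:
        problems.append("generic subject")
    if company.lower() not in lowered and sector.lower() not in lowered:
        problems.append("subject names neither company nor sector")
    if attachments:
        problems.append("attachment on first touch")
    # Assumption: end punctuation before whitespace or end of text closes a
    # sentence, so abbreviations such as "Inc." are overcounted.
    sentences = len(re.findall(r"[.!?]+(?=\s|$)", body))
    if not 4 <= sentences <= 6:
        problems.append(f"{sentences} sentences, expected 4-6")
    # Assumption: the soft ask is phrased as a question.
    if "?" not in body:
        problems.append("no call to action")
    return problems


# Placeholder draft for illustration only.
draft = ("I'm Alex at Example Capital. Your scheduling tool stood out to us. "
         "We look for long-term partnerships with founders. "
         "Would you be open to a brief conversation?")
print(check_draft("ExampleCo intro", draft, [], "ExampleCo", "industrial services"))  # []
```

An empty result only means the mechanical rules pass; tone and personalization still need the user's review.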

## Example Interaction

**User**: "Find me founder-owned industrial services companies in Texas doing $10-50M revenue"

**Assistant**:
1. Searches the web for industrial services companies in Texas that match the criteria
2. Presents a shortlist of 5-8 companies with key details and waits for the user to review it
3. For each, checks Gmail/Slack for prior contact
4. Drafts personalized outreach emails for the ones marked "New"
5. Presents the drafts for review and sends nothing without the user's explicit approval

## Important Notes

- Always present the shortlist for user review before drafting emails
- Never send emails without explicit user approval
- If the user's firm intro or investment criteria aren't clear, ask before drafting
- Prioritize quality over quantity: 5 well-researched targets beat 20 generic ones
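
The review and approval rules above amount to two gates, one before drafting and one before sending. This is a minimal sketch, assuming send approval is granted per company and that only "New" companies get a draft, as in the example interaction. The `SourcingSession` class and its fields and methods are hypothetical.

```python
from dataclasses import dataclass, field
from typing import Set


@dataclass
class SourcingSession:
    """Hypothetical tracker for the user's review and approval decisions."""
    shortlist_reviewed: bool = False
    context_clear: bool = False  # Firm intro and investment criteria are known
    approved_sends: Set[str] = field(default_factory=set)

    def can_draft(self, status: str) -> bool:
        # Assumption: "Existing" and "Previously Passed" go back to the user.
        return self.shortlist_reviewed and self.context_clear and status == "New"

    def can_send(self, company: str) -> bool:
        # Sending is denied unless this company was explicitly approved.
        return company in self.approved_sends


session = SourcingSession(shortlist_reviewed=True, context_clear=True)
print(session.can_draft("New"))       # True
print(session.can_send("ExampleCo"))  # False
```

Both gates default to closed, so reviewing the shortlist never implies permission to send.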
