---
name: unit-economics
description: Analyze unit economics for PE targets, including ARR cohorts, LTV/CAC, net retention, payback periods, revenue quality, and margin waterfall. Essential for software/SaaS, recurring revenue, and subscription businesses. Use when evaluating revenue quality, building a cohort analysis, or assessing customer economics. Triggers on "unit economics", "cohort analysis", "ARR analysis", "LTV CAC", "net retention", "revenue quality", or "customer economics".
---

# Unit Economics Analysis

## Workflow

### Step 1: Identify Business Model

Determine the revenue model to tailor the analysis:
- **SaaS / Subscription**: ARR, net retention, cohorts
- **Recurring services**: Contract value, renewal rates, upsell
- **Transaction / usage-based**: Revenue per transaction, volume trends, take rate (revenue as % of transaction volume)
- **Hybrid**: Break down by revenue stream and apply the matching metrics to each

### Step 2: Core Metrics

#### ARR / Revenue Quality
- **ARR bridge**: Beginning ARR + New + Expansion − Contraction − Churn = Ending ARR
- **ARR by cohort**: Vintage analysis of how each annual cohort retains and grows
- **Revenue concentration**: Top 10/20/50 customers as % of total
- **Revenue by type**: Recurring vs. non-recurring vs. professional services
- **Contract structure**: ACV distribution, multi-year %, auto-renewal %
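
The ARR bridge and revenue concentration can both be derived from two customer-level ARR snapshots. A minimal sketch, assuming each snapshot maps a customer ID to ARR; the function names and figures ($K) are hypothetical:

```python
def arr_bridge(begin, end):
    """Classify each customer's ARR change between two snapshots."""
    bridge = {"beginning": sum(begin.values()),
              "new": 0, "expansion": 0, "contraction": 0, "churn": 0}
    for customer in begin.keys() | end.keys():
        old, new = begin.get(customer, 0), end.get(customer, 0)
        if old == 0:
            bridge["new"] += new  # assumption: win-backs count as new
        elif new == 0:
            bridge["churn"] += old
        elif new > old:
            bridge["expansion"] += new - old
        else:
            bridge["contraction"] += old - new
    bridge["ending"] = (bridge["beginning"] + bridge["new"] + bridge["expansion"]
                        - bridge["contraction"] - bridge["churn"])
    return bridge


def top_n_share(arr, n):
    """Share of total ARR held by the n largest customers."""
    return sum(sorted(arr.values(), reverse=True)[:n]) / sum(arr.values())


# Hypothetical snapshots in $K
begin = {"A": 400, "B": 300, "C": 200, "D": 100}
end = {"A": 520, "B": 250, "C": 200, "E": 150}

bridge = arr_bridge(begin, end)
print(bridge["ending"], sum(end.values()))  # 1120 1120
print(top_n_share(end, 2))                  # 0.6875
```

The bridge's ending ARR should tie to the ending snapshot total, which makes it a useful reconciliation check against management's reported bridge.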

#### Customer Economics
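- **CAC (Customer Acquisition Cost)**: Total S&M spend / new customers acquired in the period
- **LTV (Lifetime Value)**: (ARPU × Gross Margin %) / Customer Churn Rate, with ARPU and churn measured over the same period (both monthly or both annual)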
- **LTV:CAC ratio**: Target >3x for healthy businesses
- **CAC payback period**: Months of gross profit needed to recover acquisition cost: CAC / (monthly ARPU × Gross Margin %)
- **Blended vs. segmented**: Show the blended figures, then break them down by customer segment (enterprise, mid-market, SMB)
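
These formulas can be applied segment by segment. A rough sketch, assuming annual ARPU, a constant annual churn rate, no discounting, and payback measured on gross profit; the function name and segment inputs are hypothetical:

```python
def customer_economics(sm_spend, new_customers, annual_arpu, gross_margin, annual_churn):
    """Return CAC, LTV, LTV:CAC, and payback for one segment."""
    cac = sm_spend / new_customers
    annual_gross_profit = annual_arpu * gross_margin
    # Assumption: constant churn, no expansion, no discounting
    ltv = annual_gross_profit / annual_churn
    return {
        "cac": cac,
        "ltv": ltv,
        "ltv_cac": ltv / cac,
        # Assumption: payback is measured on gross profit, not revenue
        "payback_months": cac / (annual_gross_profit / 12),
    }


# Hypothetical inputs: S&M spend, new customers, ARPU, gross margin, churn
segments = {
    "enterprise": customer_economics(3_200_000, 20, 120_000, 0.80, 0.10),
    "smb": customer_economics(1_000_000, 200, 6_000, 0.75, 0.30),
}
for name, m in segments.items():
    print(f"{name}: {m['ltv_cac']:.1f}x, {m['payback_months']:.1f} months")
# enterprise: 6.0x, 20.0 months
# smb: 3.0x, 13.3 months
```

In this example the enterprise segment has the better LTV:CAC but the slower payback, a trade-off that a blended figure would hide.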

#### Retention & Expansion
- **Gross retention**: % of beginning ARR retained (excludes expansion)
- **Net retention (NDR)**: % of beginning ARR retained including expansion
- **Logo churn**: % of customers lost
- **Dollar churn**: % of revenue lost (often different from logo churn)
- **Expansion rate**: Upsell + cross-sell as % of beginning ARR
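
All five metrics share the same base: customers present at the start of the period. One way to compute them, assuming customer-level ARR snapshots and counting only full cancellations as dollar churn (some definitions also include contraction); the function name and figures ($K) are hypothetical:

```python
def retention_metrics(begin, end):
    """Retention metrics for customers present in the beginning snapshot."""
    base = sum(begin.values())
    # Cap each customer at its beginning ARR so expansion is excluded
    retained = sum(min(arr, end.get(c, 0)) for c, arr in begin.items())
    # Uncapped ending ARR from the same customers; new customers are ignored
    retained_with_expansion = sum(end.get(c, 0) for c in begin)
    lost = [c for c in begin if end.get(c, 0) == 0]
    return {
        "gross_retention": retained / base,
        "net_retention": retained_with_expansion / base,
        "logo_churn": len(lost) / len(begin),
        # Assumption: dollar churn covers full cancellations only
        "dollar_churn": sum(begin[c] for c in lost) / base,
        "expansion_rate": (retained_with_expansion - retained) / base,
    }


# Hypothetical snapshots in $K; E is a new customer
begin = {"A": 400, "B": 300, "C": 200, "D": 100}
end = {"A": 520, "B": 250, "C": 200, "E": 150}

metrics = retention_metrics(begin, end)
for name, value in metrics.items():
    print(f"{name}: {value:.0%}")
# gross_retention: 85%
# net_retention: 97%
# logo_churn: 25%
# dollar_churn: 10%
# expansion_rate: 12%
```

Here logo churn (25%) exceeds dollar churn (10%) because the lost customer was the smallest account.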

#### Cohort Analysis
Build a cohort matrix showing ARR by acquisition year (rows) and years since acquisition (columns), for example:

| Cohort | Year 0 | Year 1 | Year 2 | Year 3 | Year 4 |
|--------|--------|--------|--------|--------|--------|
| 2020 | $1.0M | $1.1M | $1.2M | $1.1M | |
| 2021 | $1.5M | $1.7M | $1.8M | | |
| 2022 | $2.0M | $2.3M | | | |
| 2023 | $3.0M | | | | |

Show both absolute $ and indexed (Year 0 = 100%) views.
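
The indexed view divides each cohort's ARR by its Year 0 value. A minimal sketch using the figures from the matrix above ($M); the variable and function names are hypothetical:

```python
def index_cohorts(matrix):
    """Rebase each cohort so that Year 0 = 100, rounded to one decimal."""
    return {year: [round(100 * arr / row[0], 1) for arr in row]
            for year, row in matrix.items()}


# ARR in $M from the cohort matrix; years not yet observed are omitted
cohorts = {
    2020: [1.0, 1.1, 1.2, 1.1],
    2021: [1.5, 1.7, 1.8],
    2022: [2.0, 2.3],
    2023: [3.0],
}

indexed = index_cohorts(cohorts)
for year, row in indexed.items():
    print(year, row)
# 2020 [100.0, 110.0, 120.0, 110.0]
# 2021 [100.0, 113.3, 120.0]
# 2022 [100.0, 115.0]
# 2023 [100.0]
```

Indexing makes cohorts of different sizes comparable: Year 1 performance improves with each newer cohort, while the 2020 cohort shrinks in Year 3.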

#### Margin Waterfall
- Revenue → Gross Profit → Contribution Margin → EBITDA
- Fully loaded unit economics: what does it cost to acquire, serve, and retain a customer?
- Gross margin by revenue stream (subscription vs. services vs. other)
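
A sketch of the waterfall with gross margin split by stream. It assumes contribution margin is gross profit less variable operating costs and that all cost lines exclude depreciation and amortization; cost classification varies by company, and the names and figures ($K) are hypothetical:

```python
def margin_waterfall(streams, variable_opex, fixed_opex):
    """streams maps a revenue stream to (revenue, cost of revenue)."""
    revenue = sum(rev for rev, _ in streams.values())
    gross_profit = sum(rev - cost for rev, cost in streams.values())
    # Assumption: variable opex covers items such as commissions
    contribution = gross_profit - variable_opex
    # Assumption: all costs exclude D&A, so the remainder is EBITDA
    ebitda = contribution - fixed_opex
    return {
        "revenue": revenue,
        "gross_profit": gross_profit,
        "contribution": contribution,
        "ebitda": ebitda,
        "gross_margin_by_stream": {
            name: (rev - cost) / rev for name, (rev, cost) in streams.items()
        },
    }


# Hypothetical P&L in $K
result = margin_waterfall(
    {"subscription": (8_000, 1_600), "services": (2_000, 1_600)},
    variable_opex=2_300,
    fixed_opex=3_000,
)
print(result["gross_profit"], result["contribution"], result["ebitda"])  # 6800 4500 1500
print(result["gross_margin_by_stream"])  # {'subscription': 0.8, 'services': 0.2}
```

The blended gross margin here is 68%, which understates the subscription stream (80%) and overstates services (20%).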

### Step 3: Benchmarking

Compare unit economics to relevant benchmarks:
- **SaaS Rule of 40**: Annual revenue growth % + EBITDA margin % > 40%
- **SaaS Magic Number**: Net new ARR in the period / prior-period S&M spend > 0.75x (typically measured quarterly)
- **NDR benchmarks**: Best-in-class >120%, good >110%, concerning <100%
- **LTV:CAC**: Best-in-class >5x, good >3x, concerning <2x
- **Gross retention**: Best-in-class >95%, good >90%, concerning <85%
- **CAC payback**: Best-in-class <12mo, good <18mo, concerning >24mo
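
The thresholds above can be encoded directly. In this sketch, values that fall between "good" and "concerning" get the label `unrated`, which is an assumption because the list does not name that band; the function names and sample inputs are hypothetical:

```python
# metric: (best-in-class, good, concerning, higher_is_better)
BENCHMARKS = {
    "ndr": (1.20, 1.10, 1.00, True),
    "ltv_cac": (5, 3, 2, True),
    "gross_retention": (0.95, 0.90, 0.85, True),
    "cac_payback_months": (12, 18, 24, False),
}


def tier(metric, value):
    """Map a metric value to its benchmark tier."""
    best, good, concerning, higher_is_better = BENCHMARKS[metric]
    sign = 1 if higher_is_better else -1  # flip comparisons when lower is better
    if sign * value > sign * best:
        return "best-in-class"
    if sign * value > sign * good:
        return "good"
    if sign * value < sign * concerning:
        return "concerning"
    return "unrated"  # assumption: label for the gap between tiers


def passes_rule_of_40(growth, ebitda_margin):
    return growth + ebitda_margin > 0.40


def magic_number(net_new_arr, prior_period_sm):
    return net_new_arr / prior_period_sm


# Hypothetical inputs
print(tier("ndr", 1.14))               # good
print(tier("cac_payback_months", 20))  # unrated
print(passes_rule_of_40(0.28, 0.15))   # True
print(magic_number(900, 1_000))        # 0.9
```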

### Step 4: Revenue Quality Score

Synthesize into a revenue quality assessment:

| Factor | Score (1-5) | Notes |
|--------|-------------|-------|
| Recurring % | | |
| Net retention | | |
| Customer concentration | | |
| Cohort stability | | |
| Growth durability | | |
| Margin profile | | |
| **Overall** | | |
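
One possible way to fill in the **Overall** row is a simple average that also surfaces weak factors. This sketch assumes 5 is the strongest score, equal weights, and a flag threshold of 2; those choices, the function name, and the scores are hypothetical:

```python
def overall_score(scores, flag_at=2):
    """Return the average score and any factors at or below the flag threshold."""
    if not all(1 <= s <= 5 for s in scores.values()):
        raise ValueError("scores must be between 1 and 5")
    average = sum(scores.values()) / len(scores)  # assumption: equal weights
    flags = [factor for factor, s in scores.items() if s <= flag_at]
    return average, flags


# Hypothetical scores; assumption: 1 = weak, 5 = strong
scores = {
    "Recurring %": 5,
    "Net retention": 4,
    "Customer concentration": 2,
    "Cohort stability": 4,
    "Growth durability": 3,
    "Margin profile": 3,
}
print(overall_score(scores))  # (3.5, ['Customer concentration'])
```

Returning the flags alongside the average keeps a single weak factor from disappearing into a reasonable-looking overall score.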

### Step 5: Output

- Excel workbook with ARR bridge, cohort matrix, unit economics dashboard
- Summary slide with key metrics and benchmarks
- Red flags and areas for further diligence

## Important Notes

- Always ask for raw customer-level data if available — aggregate metrics can hide problems
- NDR above 100% can mask high gross churn if expansion is strong enough — always show both
- Cohort analysis is the single most important view for revenue quality — push for this data
- Differentiate between contracted ARR and actual recognized revenue
- For usage-based models, focus on consumption trends and expansion patterns rather than traditional ARR metrics
- Evaluate professional services revenue separately: it is not recurring, and margins are typically lower
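
The note on NDR masking churn follows from the Step 2 definitions, since all three rates share beginning ARR as the denominator. A worked sketch, where GRR stands for gross retention and companies A and B are hypothetical:

$$
\begin{aligned}
\text{NDR} &= \text{GRR} + \text{Expansion rate} \\
\text{Hypothetical A:}\quad 110\% &= 96\% + 14\% \\
\text{Hypothetical B:}\quad 110\% &= 80\% + 30\%
\end{aligned}
$$

Both report the same NDR, but against the Step 3 benchmarks A's gross retention is best-in-class while B's is concerning.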
