---
name: value-creation-plan
description: Structure post-acquisition value creation plans with revenue, cost, and operational levers mapped to an EBITDA bridge. Includes 100-day priorities, KPI targets, and accountability frameworks. Use when planning post-close execution, preparing operating partner materials, or building a board-ready value creation roadmap. Triggers on "value creation plan", "100-day plan", "post-close plan", "EBITDA bridge", "operating plan", or "value creation levers".
---

# Value Creation Plan

## Workflow

### Step 1: Baseline Assessment

Document the starting point at close:
- Current revenue, EBITDA, and margins
- Organizational structure and capabilities
- Key operational metrics by function
- Management team strengths and gaps
- Quick wins already identified during diligence

### Step 2: Value Creation Levers

Map all levers to an EBITDA bridge over the hold period:

#### Revenue Growth Levers
- **Organic growth**: Price increases, volume growth, market expansion
- **Cross-sell / upsell**: New products to existing customers
- **New market entry**: Geographic expansion, new verticals, new channels
- **Sales force effectiveness**: Hire reps, improve conversion, shorten the sales cycle
- **M&A / add-ons**: Bolt-on acquisitions to add revenue and capabilities

For each lever, document:
- Current state → Target state
- Revenue impact ($)
- Timeline to impact
- Investment required
- Confidence level (high/medium/low)
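
One way to put these fields to work is to weight each lever's revenue impact by its confidence level and rank the results. This is a minimal sketch: the `Lever` class, `rank_levers`, the `CONFIDENCE_WEIGHTS` values, and all figures are hypothetical assumptions, not calibrated inputs.

```python
from dataclasses import dataclass

# Assumption: illustrative probability weights; calibrate them per deal.
CONFIDENCE_WEIGHTS = {"high": 0.9, "medium": 0.6, "low": 0.3}


@dataclass
class Lever:
    """Hypothetical record holding the fields listed for each lever."""
    name: str
    current_state: str
    target_state: str
    revenue_impact: float  # assumed unit: annual run-rate revenue, $M
    months_to_impact: int
    investment: float      # assumed unit: one-time spend, $M
    confidence: str        # "high", "medium", or "low"

    def risk_weighted_revenue(self) -> float:
        return self.revenue_impact * CONFIDENCE_WEIGHTS[self.confidence]


def rank_levers(levers: list[Lever]) -> list[Lever]:
    """Largest risk-weighted revenue first; faster levers win ties."""
    return sorted(
        levers,
        key=lambda lever: (-lever.risk_weighted_revenue(), lever.months_to_impact),
    )


# Hypothetical inputs for illustration only.
levers = [
    Lever("New market entry", "1 region", "3 regions", 10.0, 24, 4.0, "low"),
    Lever("Cross-sell / upsell", "1 product", "2 products", 6.0, 12, 1.0, "medium"),
    Lever("Sales force effectiveness", "20 reps", "28 reps", 5.0, 9, 2.0, "high"),
]

for lever in rank_levers(levers):
    print(f"{lever.name}: ${lever.risk_weighted_revenue():.1f}M risk-weighted")
```

With these assumed weights, the lever with the largest headline impact (new market entry) ranks last because its confidence is low.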

#### Margin Expansion Levers
- **Pricing optimization**: Price increases, mix shift, bundling
- **COGS reduction**: Procurement savings, supplier consolidation, automation
- **OpEx optimization**: Overhead reduction, shared services, offshoring
- **Technology investment**: Automation, systems integration, data analytics
- **Scale leverage**: Fixed cost leverage as revenue grows
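
Scale leverage can be sized with simple arithmetic: if fixed costs stay flat while revenue grows, margin rises with no cost cuts. A minimal sketch, assuming costs split cleanly into a variable percentage of revenue and a flat fixed amount; `ebitda_margin_at` and all figures are hypothetical.

```python
def ebitda_margin_at(revenue: float, variable_cost_pct: float, fixed_costs: float) -> float:
    """EBITDA margin under an assumed variable/fixed cost split."""
    ebitda = revenue * (1 - variable_cost_pct) - fixed_costs
    return ebitda / revenue


# Hypothetical inputs ($M): variable costs at 60% of revenue, fixed costs held at 25.
margin_today = ebitda_margin_at(100.0, 0.60, 25.0)
margin_after_growth = ebitda_margin_at(120.0, 0.60, 25.0)

print(f"{margin_today:.1%} -> {margin_after_growth:.1%}")  # 15.0% -> 19.2%
```

Fixed costs usually step up at some point as volume grows, so treat the flat-cost result as an optimistic case.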

#### Strategic / Multiple Expansion Levers
- **Platform building**: Add-on acquisitions, tuck-ins
- **Recurring revenue shift**: Move from project-based to recurring/subscription revenue
- **Market positioning**: Category leadership, brand building
- **Management upgrades**: Key hires to professionalize the business
- **ESG / governance**: Board formation, reporting improvements
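
To show how much value comes from multiple expansion versus EBITDA growth, the change in enterprise value (EBITDA times the EV/EBITDA multiple) can be split into parts. This is a minimal sketch of one common three-way split; `attribute_ev_change` and the entry and exit figures are hypothetical, and debt paydown is left out.

```python
def attribute_ev_change(entry_ebitda: float, entry_multiple: float,
                        exit_ebitda: float, exit_multiple: float) -> dict[str, float]:
    """Split the EV change into three parts that sum to exit EV minus entry EV."""
    ebitda_delta = exit_ebitda - entry_ebitda
    multiple_delta = exit_multiple - entry_multiple
    return {
        # Added EBITDA valued at the entry multiple.
        "ebitda_growth": ebitda_delta * entry_multiple,
        # Higher multiple applied to entry EBITDA.
        "multiple_expansion": multiple_delta * entry_ebitda,
        # Higher multiple applied to the added EBITDA.
        "combined": ebitda_delta * multiple_delta,
    }


# Hypothetical deal ($M): EBITDA 20 at 10x on entry, 30 at 12x on exit.
attribution = attribute_ev_change(20.0, 10.0, 30.0, 12.0)
print(attribution)
# {'ebitda_growth': 100.0, 'multiple_expansion': 40.0, 'combined': 20.0}
```

The combined term is kept separate here; some teams fold it into one of the other two buckets, so state the convention used.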

### Step 3: EBITDA Bridge

Build the walk from current (base) EBITDA to target EBITDA, entering each lever's EBITDA impact ($) by year:

| Lever | Year 1 | Year 2 | Year 3 | Year 4 | Year 5 |
|-------|--------|--------|--------|--------|--------|
| Base EBITDA | | | | | |
| Organic revenue growth | | | | | |
| Pricing | | | | | |
| Add-on M&A | | | | | |
| COGS savings | | | | | |
| OpEx optimization | | | | | |
| Technology investment | | | | | |
| **Pro Forma EBITDA** | | | | | |
| **EBITDA Margin (%)** | | | | | |
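
The two bold rows follow from the rows above them plus a revenue forecast. A minimal sketch, assuming each lever cell holds the cumulative impact versus base EBITDA (not the year-over-year change) and that base EBITDA is held flat; `build_bridge`, the revenue series, and all figures are hypothetical.

```python
def build_bridge(base_ebitda: float, levers: dict[str, list[float]],
                 revenue: list[float]) -> list[tuple[float, float]]:
    """Return (pro forma EBITDA, margin) for each year of the hold period."""
    for name, impacts in levers.items():
        if len(impacts) != len(revenue):
            raise ValueError(f"{name}: expected {len(revenue)} yearly values")

    bridge = []
    for year, year_revenue in enumerate(revenue):
        # Assumption: lever values are cumulative versus base, so they add directly.
        pro_forma = base_ebitda + sum(impacts[year] for impacts in levers.values())
        bridge.append((pro_forma, pro_forma / year_revenue))
    return bridge


# Hypothetical inputs in $M, Years 1-5.
revenue = [105.0, 112.0, 125.0, 133.0, 140.0]
levers = {
    "Organic revenue growth": [1.0, 2.0, 3.0, 4.0, 5.0],
    "Pricing":                [0.5, 1.0, 1.5, 1.5, 1.5],
    "Add-on M&A":             [0.0, 0.0, 2.0, 3.0, 3.5],
    "COGS savings":           [0.5, 1.0, 1.5, 2.0, 2.0],
    "OpEx optimization":      [0.5, 1.0, 1.0, 1.0, 1.0],
    # Negative early: expensed spend arrives before the savings do.
    "Technology investment":  [-1.0, -0.5, 0.0, 0.5, 1.0],
}

bridge = build_bridge(20.0, levers, revenue)
for year, (ebitda, margin) in enumerate(bridge, start=1):
    print(f"Year {year}: ${ebitda:.1f}M at {margin:.1%}")
```

Price increases are listed under both organic growth and pricing optimization in Step 2, so enter them in only one row to avoid double counting.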

### Step 4: 100-Day Plan

Prioritize the first 100 days post-close:

**Days 1-30: Stabilize & Assess**
- Management alignment and retention (sign employment agreements, set compensation)
- Quick wins: pricing actions and obvious cost cuts
- Detailed operational assessment by function
- Customer communication plan
- Set up reporting and KPI dashboards

**Days 31-60: Plan & Initiate**
- Finalize the strategic plan and communicate it to the organization
- Launch top 3-5 value creation initiatives
- Begin add-on M&A pipeline development
- Hire for critical gaps
- Implement new reporting cadence (weekly flash, monthly review, quarterly board)

**Days 61-100: Execute & Measure**
- First results from quick-win initiatives
- First board meeting with operating metrics
- Progress report on each value creation lever
- Adjust plan based on early learnings
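
For the timeline, the three phases can be converted into calendar dates from the closing date. A minimal sketch, assuming Day 1 is the closing date itself and days are calendar days; `phase_dates` and the closing date are hypothetical.

```python
from datetime import date, timedelta

# Phase names and day ranges from the plan above.
PHASES = [
    ("Stabilize & Assess", 1, 30),
    ("Plan & Initiate", 31, 60),
    ("Execute & Measure", 61, 100),
]


def phase_dates(close: date) -> list[tuple[str, date, date]]:
    """Return (phase, first date, last date) for each phase."""
    # Assumption: Day 1 is the closing date, so Day n falls n - 1 days later.
    return [
        (name, close + timedelta(days=first - 1), close + timedelta(days=last - 1))
        for name, first, last in PHASES
    ]


schedule = phase_dates(date(2025, 1, 15))  # hypothetical closing date
for name, start, end in schedule:
    print(f"{name}: {start} to {end}")
```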

### Step 5: KPI Dashboard

Define the metrics that will track value creation:

| KPI | Current | Year 1 Target | Owner | Reporting Frequency |
|-----|---------|---------------|-------|---------------------|
| Revenue | | | CEO | Monthly |
| EBITDA | | | CFO | Monthly |
| EBITDA margin | | | CFO | Monthly |
| New customer wins | | | CRO | Weekly |
| Net retention | | | CRO | Monthly |
| Employee turnover | | | CHRO | Monthly |
| Cash conversion | | | CFO | Monthly |
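
The ratio KPIs have more than one definition in practice, so it helps to write the formulas down. A minimal sketch using one common definition for each: net retention is assumed to be revenue-based, and cash conversion is assumed to be (EBITDA - capex) / EBITDA. The function names and figures are hypothetical.

```python
def ebitda_margin(ebitda: float, revenue: float) -> float:
    return ebitda / revenue


def net_retention(opening_revenue: float, expansion: float,
                  contraction: float, churn: float) -> float:
    """Assumed definition: revenue-based, existing customers only (no new wins)."""
    return (opening_revenue + expansion - contraction - churn) / opening_revenue


def employee_turnover(departures: int, opening_headcount: int,
                      closing_headcount: int) -> float:
    """Assumed definition: departures over average headcount for the period."""
    return departures / ((opening_headcount + closing_headcount) / 2)


def cash_conversion(ebitda: float, capex: float) -> float:
    """Assumed definition: (EBITDA - capex) / EBITDA, ignoring working capital."""
    return (ebitda - capex) / ebitda


# Hypothetical inputs; monetary values in $M.
kpis = {
    "EBITDA margin": ebitda_margin(20.0, 100.0),
    "Net retention": net_retention(100.0, 12.0, 3.0, 5.0),
    "Employee turnover": employee_turnover(6, 390, 410),
    "Cash conversion": cash_conversion(20.0, 4.0),
}
for name, value in kpis.items():
    print(f"{name}: {value:.1%}")
```

Agree on each definition with the KPI owner up front, so that the Current and Year 1 Target columns are measured the same way.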

### Step 6: Output

- Word document or PowerPoint deck with:
  - Executive summary (1 page)
  - EBITDA bridge chart
  - Value creation levers detail (1 page per lever)
  - 100-day plan timeline
  - KPI dashboard
  - Accountability matrix (who owns what)
- Excel model backing the EBITDA bridge

## Important Notes

- Be realistic about timing: most PE value creation takes 12-24 months to show in the financials
- Quick wins matter for momentum and credibility, but don't lean on cost cuts at the expense of growth
- Management buy-in is critical: co-develop the plan rather than imposing it
- Track initiative-level P&L impact, not just total EBITDA, so you know which initiatives are working
- Add-on M&A is often the largest value creation lever, so start the pipeline on Day 1
- Always pressure-test assumptions with operating partners or industry experts
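
The note on initiative-level tracking matters because a total that is on plan can hide an initiative that is not. A minimal sketch, assuming plan and actual EBITDA impact are recorded per initiative; `off_track`, the 20% tolerance, and all figures are hypothetical.

```python
def off_track(plan: dict[str, float], actual: dict[str, float],
              tolerance: float = 0.20) -> list[str]:
    """List initiatives whose shortfall exceeds `tolerance` times the planned amount."""
    # Assumption: a 20% default tolerance; an initiative with no actuals counts as zero.
    return [
        name for name, planned in plan.items()
        if planned - actual.get(name, 0.0) > tolerance * abs(planned)
    ]


# Hypothetical year-to-date EBITDA impact, $M.
plan = {"Pricing": 1.0, "COGS savings": 1.0, "OpEx optimization": 0.5}
actual = {"Pricing": 1.5, "COGS savings": 0.25, "OpEx optimization": 0.75}

print(sum(plan.values()), sum(actual.values()))  # 2.5 2.5
print(off_track(plan, actual))                   # ['COGS savings']
```

In this example the totals match, yet COGS savings has delivered only a quarter of its plan.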
